## Contributing to documentation

The documentation for this SDK lives at [platform.claude.com/docs/en/api/sdks/go](https://platform.claude.com/docs/en/api/sdks/go). To suggest changes, open an issue.

## Setting up the environment

To set up the repository, run:

```sh
$ ./scripts/bootstrap
$ ./scripts/lint
```

These commands install the required dependencies and build the SDK.

You can also [install Go 1.25+ manually](https://go.dev/doc/install).
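
To check that a manually installed toolchain is new enough, you can use something like the minimal sketch below. The `go_version_ok` helper is hypothetical (not part of this repository), and it assumes `go version` prints a line of the form `go version go1.25.0 linux/amd64`.

```sh
# Hypothetical helper: succeed if a `go version` line reports Go 1.25 or newer.
go_version_ok() {
  # Assumed input format: "go version go1.25.0 linux/amd64". Keep only "major.minor".
  ver=$(printf '%s\n' "$1" | sed -n 's/^go version go\([0-9][0-9]*\.[0-9][0-9]*\).*/\1/p')
  [ -n "$ver" ] || return 1
  major=${ver%%.*}
  minor=${ver#*.}
  # Compare numerically so that 1.9 is not treated as newer than 1.25.
  [ "$major" -gt 1 ] || { [ "$major" -eq 1 ] && [ "$minor" -ge 25 ]; }
}

if go_version_ok "$(go version 2>/dev/null)"; then
  echo "Go toolchain is new enough"
else
  echo "Go 1.25+ is required" >&2
fi
```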

## Modifying/Adding code

Most of the SDK is generated code. Manual changes persist across generator runs, but they may
cause merge conflicts with changes from the generator. The generator never
modifies the contents of the `lib/` and `examples/` directories.
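
One rough way to spot patches that could conflict with the generator is to list the changed files outside those two directories. In this sketch, the `at_risk_paths` helper and the sample file names are hypothetical, and it assumes paths are relative to the repository root.

```sh
# Hypothetical helper: read paths on stdin, print those outside lib/ and examples/.
at_risk_paths() {
  # grep exits non-zero when it selects no lines, which is not an error here.
  grep -Ev '^(lib|examples)/' || true
}

# The file names below are hypothetical sample input.
printf '%s\n' lib/helper.go examples/demo/main.go client.go | at_risk_paths
# prints: client.go
```

To run it against your uncommitted changes, try `git diff --name-only HEAD | at_risk_paths`. Treat the output as a list of candidates, since not every file outside `lib/` and `examples/` is necessarily generated.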

## Adding and running examples

The generator does not modify files in the `examples/` directory, so you can freely edit them or add new ones.

```go
// Add an example to examples/<your-example>/main.go

package main

func main() {
	// ...
}
```

```sh
$ go run ./examples/<your-example>
```
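
If you add examples often, the directory and `main.go` can be scaffolded in one step. This is a minimal sketch, assuming you run it from the repository root; the `new_example` helper and the placeholder program it writes are hypothetical.

```sh
# Hypothetical helper: create examples/<name>/main.go with a placeholder program.
# Assumes the current directory is the repository root.
new_example() {
  dir="examples/$1"
  # Refuse to overwrite an existing example.
  if [ -e "$dir" ]; then
    echo "$dir already exists" >&2
    return 1
  fi
  mkdir -p "$dir"
  cat > "$dir/main.go" <<'EOF'
package main

import "fmt"

func main() {
	fmt.Println("hello from a new example")
}
EOF
}
```

For example, `new_example demo && go run ./examples/demo` creates and runs an example named `demo` (a hypothetical name).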

## Using the repository from source

To use a local checkout of this library in another project, add a `replace` directive to that project's
`go.mod`. You can do this from the command line:

```sh
$ go mod edit -replace github.com/anthropics/anthropic-sdk-go/v2=/path/to/anthropic-sdk-go
```
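
You will usually want to remove the directive again once you are done testing. The sketch below pairs `-replace` with `-dropreplace`; the helper names are hypothetical, and it assumes you run them from the root of the consuming project.

```sh
# Module path taken from the command above.
SDK_MODULE=github.com/anthropics/anthropic-sdk-go/v2

# Hypothetical helper: point the dependency at a local checkout ($1).
# Assumes the current directory contains the consuming project's go.mod.
use_local_sdk() {
  go mod edit -replace "$SDK_MODULE=$1" && go mod tidy
}

# Hypothetical helper: remove the replace directive again.
use_published_sdk() {
  go mod edit -dropreplace "$SDK_MODULE" && go mod tidy
}
```

A local replacement path must be absolute or start with `./` or `../`, and the module path should match the `module` line in the checkout's own `go.mod`.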

## Running tests

Most tests require you to [set up a mock server](https://github.com/dgellow/steady) against the OpenAPI spec. Start the mock server with the first command, then run the tests with the second:

```sh
$ ./scripts/mock
```

```sh
$ ./scripts/test
```
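
The two steps can also be combined in a single terminal. This is a rough sketch, assuming `./scripts/mock` stays in the foreground until it is stopped and that a fixed wait is long enough for it to start; `run_with_mock` and `MOCK_WAIT` are hypothetical names.

```sh
# Hypothetical helper: start the mock server, run the tests, then stop the server.
run_with_mock() {
  # Assumes ./scripts/mock blocks while serving, so run it in the background.
  ./scripts/mock &
  mock_pid=$!
  # MOCK_WAIT is a hypothetical setting: seconds to wait for startup (default 5).
  sleep "${MOCK_WAIT:-5}"
  # Record the test exit code so cleanup still runs on failure.
  rc=0
  ./scripts/test || rc=$?
  kill "$mock_pid" 2>/dev/null || true
  return "$rc"
}
```

Note that `kill` only signals the script's own process, so any child processes it spawned may need to be stopped separately.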

## Formatting

This library uses the standard `gofmt` code formatter:

```sh
$ ./scripts/format
```
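
To check formatting without rewriting any files, `gofmt -l` lists the files whose formatting differs from `gofmt`'s. The `check_format` helper below is hypothetical, and it assumes plain `gofmt` is a close enough stand-in for whatever `./scripts/format` applies.

```sh
# Hypothetical helper: fail if any Go file under the current directory needs formatting.
# Assumes plain gofmt approximates ./scripts/format.
check_format() {
  # gofmt -l exits zero even when it lists files, so inspect its output instead.
  unformatted=$(gofmt -l .) || return 1
  if [ -n "$unformatted" ]; then
    printf 'needs formatting:\n%s\n' "$unformatted" >&2
    return 1
  fi
}
```

Running `check_format || ./scripts/format` from the repository root would then reformat only when the check fails.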

## License

By contributing to this repository, you agree that your contributions are licensed under the Apache License, Version 2.0 (see [LICENSE](LICENSE)).
