# Anthropic SDK for Go

<!-- x-release-please-start-version -->

<a href="https://pkg.go.dev/github.com/anthropics/anthropic-sdk-go/v2"><img src="https://pkg.go.dev/badge/github.com/anthropics/anthropic-sdk-go/v2.svg" alt="Go Reference"></a>

<!-- x-release-please-end -->

The Anthropic SDK for Go provides access to the [Claude API](https://docs.anthropic.com/en/api/) from Go applications.

## Documentation

Full documentation is available at **[platform.claude.com/docs/en/api/sdks/go](https://platform.claude.com/docs/en/api/sdks/go)**.

## Installation

Import the package in your Go code:

<!-- x-release-please-start-version -->

```go
import (
	"github.com/anthropics/anthropic-sdk-go/v2" // imported as anthropic
)
```

<!-- x-release-please-end -->

Or add the dependency explicitly, pinned to a specific version:

<!-- x-release-please-start-version -->

```sh
go get -u 'github.com/anthropics/anthropic-sdk-go/v2@v2.27.0'
```

<!-- x-release-please-end -->

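## Getting started

The following program creates a client, sends a single user message, and prints the content of the response: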

```go
package main

import (
	"context"
	"fmt"

	"github.com/anthropics/anthropic-sdk-go/v2"
	"github.com/anthropics/anthropic-sdk-go/v2/option"
)

func main() {
	// Create the client. If this option is omitted, the key defaults to
	// os.LookupEnv("ANTHROPIC_API_KEY").
	client := anthropic.NewClient(
		option.WithAPIKey("my-anthropic-api-key"),
	)

	// Send one user message, limiting the response to 1024 tokens.
	message, err := client.Messages.New(context.TODO(), anthropic.MessageNewParams{
		MaxTokens: 1024,
		Messages: []anthropic.MessageParam{
			anthropic.NewUserMessage(anthropic.NewTextBlock("What is a quaternion?")),
		},
		Model: anthropic.ModelClaudeOpus5_6,
	})
	if err != nil {
		panic(err.Error())
	}

	// Print the content of the response.
	fmt.Printf("%+v\n", message.Content)
}
```

## Requirements

This SDK requires Go 1.25 or later.

## Contributing

See [CONTRIBUTING.md](./CONTRIBUTING.md).

## License

This project is licensed under the Apache License, Version 2.0. See the [LICENSE](LICENSE) file for details. Versions released before the change from the MIT License, and third-party contributions merged before it, remain under the MIT License. See [LICENSE-MIT](LICENSE-MIT).
