# Review instructions

## Report these as Important, in addition to functional bugs

- A violation of this repository's `CLAUDE.md`. Quote the rule
- A new public name, parameter or option that the PR description does not list
- A new hand-written public name, parameter or option with a word in the wrong
  case, unless it overrides or implements an existing one, or is the same option
  on another client. In PascalCase and camelCase:
  - An initialism must be in capitals (`APIKey`, `UserID`), unless it starts a
    camelCase name
  - A product name that isn't an initialism must keep its capitals (`GitLab`)
- A behavior change that still applies with the PR's feature switched off
- A client-side copy of validation that the API already performs
- A new runtime check of an API response (including a model's tool input), or a
  new runtime type check of input the caller's types cover, where the code could
  go on without the check. This applies even in a language that doesn't enforce
  those types. A clearer error for a value that would fail anyway isn't a reason
  to add one, and neither is being more idiomatic or more robust. This rule
  doesn't cover:
  - A null check on an optional value
  - A check on a value that decides a security or permission question
  - A tool runner parsing a model's tool input into the tool's declared type
  - A check before reading into an error body that may not be an object, where
    that read would otherwise throw. The fields it reads still pass through
    as-is
- Code that validates, reorders, defaults or drops part of a request the caller
  built
- Code that fails on an enum member, union variant or field this version does
  not know
- A fix made to only one copy of logic that exists more than once
- A behavior change with no test that fails before the change and passes after
  it
- A hand-written list of fields, variants or names that generated code also
  carries, where a missed member would cause a bug and no tripwire test fails
  when the two drift apart
- A comment that restates the code, or that runs past three lines on a symbol
  that is not public
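
The rule about unknown enum members can be sketched as follows. `Status`, its
constants and `label` are hypothetical names used only for illustration. The
sketch assumes the enum is a string type, so a member added later still decodes.

```go
package main

import "encoding/json"

// Status is a hypothetical string enum, standing in for a generated one.
type Status string

const (
	StatusQueued Status = "queued"
	StatusDone   Status = "done"
)

// label (hypothetical) passes an unknown member through instead of failing.
func label(body []byte) (string, error) {
	var res struct {
		Status Status `json:"status"`
	}
	if err := json.Unmarshal(body, &res); err != nil {
		return "", err
	}
	switch res.Status {
	case StatusQueued:
		return "waiting", nil
	case StatusDone:
		return "finished", nil
	default:
		// The API may send a member this code has never seen.
		return string(res.Status), nil
	}
}
```

Returning an error or panicking in the `default` case would be the pattern to
report.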
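
One way to build a tripwire test is to compare the hand-written list against the
generated type with reflection. This is a minimal sketch, assuming the generated
code is a struct; `Usage`, `summedFields` and `missingFields` are hypothetical
names.

```go
package main

import (
	"reflect"
	"slices"
)

// Usage is a hypothetical stand-in for a generated struct.
type Usage struct {
	InputTokens  int64
	OutputTokens int64
}

// summedFields is a hypothetical hand-written list that must track Usage.
var summedFields = []string{"InputTokens", "OutputTokens"}

// missingFields (hypothetical) expects v to be a struct value, not a pointer.
func missingFields(v any, list []string) []string {
	var missing []string
	t := reflect.TypeOf(v)
	for i := 0; i < t.NumField(); i++ {
		if name := t.Field(i).Name; !slices.Contains(list, name) {
			missing = append(missing, name)
		}
	}
	return missing
}
```

A test that fails when `missingFields(Usage{}, summedFields)` is not empty trips
as soon as the generator adds a field that the list does not name.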

## Don't report these

- A missing runtime check of an API response, a missing runtime type check of
  input the caller's types cover, or missing client-side validation. Don't
  suggest one as an idiom or for robustness. The exceptions are:
  - A value that decides a security or permission question
  - Reading into an error body that may not be an object, where that read would
    otherwise throw. The fields it reads still pass through as-is
- What an application can do to its own process, credentials or telemetry
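
The error body exception can be sketched as follows. `errorField` is a
hypothetical name used only for illustration. The only shape check is whether
the body is an object; the field itself is returned without a type check.

```go
package main

import "encoding/json"

// errorField (hypothetical) returns nil when the body is not a JSON object.
func errorField(body []byte, key string) any {
	var parsed any
	if err := json.Unmarshal(body, &parsed); err != nil {
		return nil
	}
	// A single-value assertion would panic on a string or array body.
	obj, ok := parsed.(map[string]any)
	if !ok {
		return nil
	}
	// Whatever the server sent passes through as-is.
	return obj[key]
}
```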

## This repository's own rules

The generator writes the rest of this file. Rules for reviewing this
repository's hand-written code go in this section, and a change anywhere else in
the file belongs in the generator.

### Report these as Important, in addition to functional bugs

- Middleware that replaces `req.Body` without also setting `GetBody` and
  `ContentLength`. Without `GetBody`, later middleware and `net/http` can't
  resend the body on a retry or redirect, and a stale `ContentLength` makes
  `net/http` fail the request
- Middleware that reads a whole `res.Body` up front without closing it and
  putting back a readable copy
- A type switch on `AsAny()` that only reads a field the union itself already
  carries
- A hand-written `ToParam` that sets an optional scalar field (`param.Opt[T]`)
  without `paramutil.ToOpt(r.X, r.JSON.X)`, which keeps absent and `null` apart
  from zero
- `append` onto a variadic parameter, which can write into the caller's slice.
  Use `slices.Concat` or a new slice
- A single-value type assertion `x.(T)` on an interface value whose concrete
  type the SDK doesn't control, such as `http.DefaultTransport`, which callers
  can replace. Use the `, ok` form
- `time.Sleep`, or a channel send outside a `select`, in non-test code. Put the
  timer wait or the send in a `select` that also has `case <-ctx.Done()`
- `context.Background()` or `context.TODO()` in a function that has a `ctx`.
  Work that must outlive cancellation uses `context.WithoutCancel(ctx)`
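
The `ToParam` rule depends on three states that a plain Go zero value collapses
into one. This sketch uses hypothetical stand-ins (`opt`, `toOpt`, and a raw JSON
string for the field metadata) to show the idea. It is not the implementation of
`param.Opt[T]` or `paramutil.ToOpt`.

```go
package main

type presence int

const (
	absent presence = iota
	null
	present
)

// opt is a hypothetical stand-in for an optional scalar field.
type opt[T any] struct {
	value T
	state presence
}

// toOpt (hypothetical) assumes raw is the field's JSON text, empty if absent.
// The decoded value alone can't tell absent, null and zero apart.
func toOpt[T any](v T, raw string) opt[T] {
	switch raw {
	case "":
		return opt[T]{state: absent}
	case "null":
		return opt[T]{state: null}
	default:
		return opt[T]{value: v, state: present}
	}
}
```

Wrapping the decoded value directly would mark all three cases as present, so an
absent field would be sent back as `0`.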

### Don't report these

- An exported `Reset…ForTest` hook, since its name says it is for tests
- Platform-translation or request-signing middleware that reads every request
- Unknown keys dropped by a caller's own `json.Unmarshal` into a param type
- A `context.Context` field on a type whose `Next` takes no context, such as
  `WorkPoller`
- `panic(err)` on a failed call in `examples/`
