# Shared Params Types

- <a href="https://pkg.go.dev/github.com/anthropics/anthropic-sdk-go/v2/shared">shared</a>.<a href="https://pkg.go.dev/github.com/anthropics/anthropic-sdk-go/v2/shared#ErrorType">ErrorType</a>

# Shared Response Types

- <a href="https://pkg.go.dev/github.com/anthropics/anthropic-sdk-go/v2/shared">shared</a>.<a href="https://pkg.go.dev/github.com/anthropics/anthropic-sdk-go/v2/shared#APIErrorObject">APIErrorObject</a>
- <a href="https://pkg.go.dev/github.com/anthropics/anthropic-sdk-go/v2/shared">shared</a>.<a href="https://pkg.go.dev/github.com/anthropics/anthropic-sdk-go/v2/shared#AuthenticationErrorObject">AuthenticationErrorObject</a>
- <a href="https://pkg.go.dev/github.com/anthropics/anthropic-sdk-go/v2/shared">shared</a>.<a href="https://pkg.go.dev/github.com/anthropics/anthropic-sdk-go/v2/shared#BillingErrorObject">BillingErrorObject</a>
- <a href="https://pkg.go.dev/github.com/anthropics/anthropic-sdk-go/v2/shared">shared</a>.<a href="https://pkg.go.dev/github.com/anthropics/anthropic-sdk-go/v2/shared#ClaudeCodeKeyCreatorNotMemberErrorDetails">ClaudeCodeKeyCreatorNotMemberErrorDetails</a>
- <a href="https://pkg.go.dev/github.com/anthropics/anthropic-sdk-go/v2/shared">shared</a>.<a href="https://pkg.go.dev/github.com/anthropics/anthropic-sdk-go/v2/shared#ClaudeCodeVersionTooOldErrorDetails">ClaudeCodeVersionTooOldErrorDetails</a>
- <a href="https://pkg.go.dev/github.com/anthropics/anthropic-sdk-go/v2/shared">shared</a>.<a href="https://pkg.go.dev/github.com/anthropics/anthropic-sdk-go/v2/shared#CMEKContextUnavailableErrorDetails">CMEKContextUnavailableErrorDetails</a>
- <a href="https://pkg.go.dev/github.com/anthropics/anthropic-sdk-go/v2/shared">shared</a>.<a href="https://pkg.go.dev/github.com/anthropics/anthropic-sdk-go/v2/shared#CMEKKeyDisabledErrorDetails">CMEKKeyDisabledErrorDetails</a>
- <a href="https://pkg.go.dev/github.com/anthropics/anthropic-sdk-go/v2/shared">shared</a>.<a href="https://pkg.go.dev/github.com/anthropics/anthropic-sdk-go/v2/shared#CMEKKeyNetworkBlockedErrorDetails">CMEKKeyNetworkBlockedErrorDetails</a>
- <a href="https://pkg.go.dev/github.com/anthropics/anthropic-sdk-go/v2/shared">shared</a>.<a href="https://pkg.go.dev/github.com/anthropics/anthropic-sdk-go/v2/shared#CMEKKeyUnreachableErrorDetails">CMEKKeyUnreachableErrorDetails</a>
- <a href="https://pkg.go.dev/github.com/anthropics/anthropic-sdk-go/v2/shared">shared</a>.<a href="https://pkg.go.dev/github.com/anthropics/anthropic-sdk-go/v2/shared#CMEKNotApprovedErrorDetails">CMEKNotApprovedErrorDetails</a>
- <a href="https://pkg.go.dev/github.com/anthropics/anthropic-sdk-go/v2/shared">shared</a>.<a href="https://pkg.go.dev/github.com/anthropics/anthropic-sdk-go/v2/shared#ContractSpendLimitReachedErrorDetails">ContractSpendLimitReachedErrorDetails</a>
- <a href="https://pkg.go.dev/github.com/anthropics/anthropic-sdk-go/v2/shared">shared</a>.<a href="https://pkg.go.dev/github.com/anthropics/anthropic-sdk-go/v2/shared#EnforcedSpendLimitReachedErrorDetails">EnforcedSpendLimitReachedErrorDetails</a>
- <a href="https://pkg.go.dev/github.com/anthropics/anthropic-sdk-go/v2/shared">shared</a>.<a href="https://pkg.go.dev/github.com/anthropics/anthropic-sdk-go/v2/shared#ErrorDetailsUnion">ErrorDetailsUnion</a>
- <a href="https://pkg.go.dev/github.com/anthropics/anthropic-sdk-go/v2/shared">shared</a>.<a href="https://pkg.go.dev/github.com/anthropics/anthropic-sdk-go/v2/shared#ErrorObjectUnion">ErrorObjectUnion</a>
- <a href="https://pkg.go.dev/github.com/anthropics/anthropic-sdk-go/v2/shared">shared</a>.<a href="https://pkg.go.dev/github.com/anthropics/anthropic-sdk-go/v2/shared#ErrorResponse">ErrorResponse</a>
- <a href="https://pkg.go.dev/github.com/anthropics/anthropic-sdk-go/v2/shared">shared</a>.<a href="https://pkg.go.dev/github.com/anthropics/anthropic-sdk-go/v2/shared#ErrorType">ErrorType</a>
- <a href="https://pkg.go.dev/github.com/anthropics/anthropic-sdk-go/v2/shared">shared</a>.<a href="https://pkg.go.dev/github.com/anthropics/anthropic-sdk-go/v2/shared#GatewayTimeoutErrorObject">GatewayTimeoutErrorObject</a>
- <a href="https://pkg.go.dev/github.com/anthropics/anthropic-sdk-go/v2/shared">shared</a>.<a href="https://pkg.go.dev/github.com/anthropics/anthropic-sdk-go/v2/shared#InferenceGeoRequiredErrorDetails">InferenceGeoRequiredErrorDetails</a>
- <a href="https://pkg.go.dev/github.com/anthropics/anthropic-sdk-go/v2/shared">shared</a>.<a href="https://pkg.go.dev/github.com/anthropics/anthropic-sdk-go/v2/shared#InvalidRequestErrorObject">InvalidRequestErrorObject</a>
- <a href="https://pkg.go.dev/github.com/anthropics/anthropic-sdk-go/v2/shared">shared</a>.<a href="https://pkg.go.dev/github.com/anthropics/anthropic-sdk-go/v2/shared#LinkedBillingRequiredErrorDetails">LinkedBillingRequiredErrorDetails</a>
- <a href="https://pkg.go.dev/github.com/anthropics/anthropic-sdk-go/v2/shared">shared</a>.<a href="https://pkg.go.dev/github.com/anthropics/anthropic-sdk-go/v2/shared#LinkedOrganizationBillingUnavailableErrorDetails">LinkedOrganizationBillingUnavailableErrorDetails</a>
- <a href="https://pkg.go.dev/github.com/anthropics/anthropic-sdk-go/v2/shared">shared</a>.<a href="https://pkg.go.dev/github.com/anthropics/anthropic-sdk-go/v2/shared#LinkedOrganizationSpendLimitReachedErrorDetails">LinkedOrganizationSpendLimitReachedErrorDetails</a>
- <a href="https://pkg.go.dev/github.com/anthropics/anthropic-sdk-go/v2/shared">shared</a>.<a href="https://pkg.go.dev/github.com/anthropics/anthropic-sdk-go/v2/shared#NotFoundErrorObject">NotFoundErrorObject</a>
- <a href="https://pkg.go.dev/github.com/anthropics/anthropic-sdk-go/v2/shared">shared</a>.<a href="https://pkg.go.dev/github.com/anthropics/anthropic-sdk-go/v2/shared#OrganizationMediaURLsDisabledErrorDetails">OrganizationMediaURLsDisabledErrorDetails</a>
- <a href="https://pkg.go.dev/github.com/anthropics/anthropic-sdk-go/v2/shared">shared</a>.<a href="https://pkg.go.dev/github.com/anthropics/anthropic-sdk-go/v2/shared#OrganizationOnHoldErrorDetails">OrganizationOnHoldErrorDetails</a>
- <a href="https://pkg.go.dev/github.com/anthropics/anthropic-sdk-go/v2/shared">shared</a>.<a href="https://pkg.go.dev/github.com/anthropics/anthropic-sdk-go/v2/shared#OrganizationTypeNotSupportedErrorDetails">OrganizationTypeNotSupportedErrorDetails</a>
- <a href="https://pkg.go.dev/github.com/anthropics/anthropic-sdk-go/v2/shared">shared</a>.<a href="https://pkg.go.dev/github.com/anthropics/anthropic-sdk-go/v2/shared#OrganizationURLFetchDisabledErrorDetails">OrganizationURLFetchDisabledErrorDetails</a>
- <a href="https://pkg.go.dev/github.com/anthropics/anthropic-sdk-go/v2/shared">shared</a>.<a href="https://pkg.go.dev/github.com/anthropics/anthropic-sdk-go/v2/shared#OverloadedErrorObject">OverloadedErrorObject</a>
- <a href="https://pkg.go.dev/github.com/anthropics/anthropic-sdk-go/v2/shared">shared</a>.<a href="https://pkg.go.dev/github.com/anthropics/anthropic-sdk-go/v2/shared#ParentOrganizationRequiredErrorDetails">ParentOrganizationRequiredErrorDetails</a>
- <a href="https://pkg.go.dev/github.com/anthropics/anthropic-sdk-go/v2/shared">shared</a>.<a href="https://pkg.go.dev/github.com/anthropics/anthropic-sdk-go/v2/shared#PermissionErrorObject">PermissionErrorObject</a>
- <a href="https://pkg.go.dev/github.com/anthropics/anthropic-sdk-go/v2/shared">shared</a>.<a href="https://pkg.go.dev/github.com/anthropics/anthropic-sdk-go/v2/shared#RampLimitExceededErrorDetails">RampLimitExceededErrorDetails</a>
- <a href="https://pkg.go.dev/github.com/anthropics/anthropic-sdk-go/v2/shared">shared</a>.<a href="https://pkg.go.dev/github.com/anthropics/anthropic-sdk-go/v2/shared#RateLimitErrorObject">RateLimitErrorObject</a>
- <a href="https://pkg.go.dev/github.com/anthropics/anthropic-sdk-go/v2/shared">shared</a>.<a href="https://pkg.go.dev/github.com/anthropics/anthropic-sdk-go/v2/shared#RequestBodyEncodingInvalidErrorDetails">RequestBodyEncodingInvalidErrorDetails</a>
- <a href="https://pkg.go.dev/github.com/anthropics/anthropic-sdk-go/v2/shared">shared</a>.<a href="https://pkg.go.dev/github.com/anthropics/anthropic-sdk-go/v2/shared#RequestBodyEncodingUnsupportedErrorDetails">RequestBodyEncodingUnsupportedErrorDetails</a>
- <a href="https://pkg.go.dev/github.com/anthropics/anthropic-sdk-go/v2/shared">shared</a>.<a href="https://pkg.go.dev/github.com/anthropics/anthropic-sdk-go/v2/shared#RequestBodyTooLargeAfterDecodingErrorDetails">RequestBodyTooLargeAfterDecodingErrorDetails</a>
- <a href="https://pkg.go.dev/github.com/anthropics/anthropic-sdk-go/v2/shared">shared</a>.<a href="https://pkg.go.dev/github.com/anthropics/anthropic-sdk-go/v2/shared#RequestJSONValuesLimitExceededErrorDetails">RequestJSONValuesLimitExceededErrorDetails</a>
- <a href="https://pkg.go.dev/github.com/anthropics/anthropic-sdk-go/v2/shared">shared</a>.<a href="https://pkg.go.dev/github.com/anthropics/anthropic-sdk-go/v2/shared#SandboxEgressRestrictedErrorDetails">SandboxEgressRestrictedErrorDetails</a>
- <a href="https://pkg.go.dev/github.com/anthropics/anthropic-sdk-go/v2/shared">shared</a>.<a href="https://pkg.go.dev/github.com/anthropics/anthropic-sdk-go/v2/shared#SkillNameTakenErrorDetails">SkillNameTakenErrorDetails</a>
- <a href="https://pkg.go.dev/github.com/anthropics/anthropic-sdk-go/v2/shared">shared</a>.<a href="https://pkg.go.dev/github.com/anthropics/anthropic-sdk-go/v2/shared#StorageNotReadyErrorDetails">StorageNotReadyErrorDetails</a>
- <a href="https://pkg.go.dev/github.com/anthropics/anthropic-sdk-go/v2/shared">shared</a>.<a href="https://pkg.go.dev/github.com/anthropics/anthropic-sdk-go/v2/shared#UnsupportedCharsetErrorDetails">UnsupportedCharsetErrorDetails</a>
- <a href="https://pkg.go.dev/github.com/anthropics/anthropic-sdk-go/v2/shared">shared</a>.<a href="https://pkg.go.dev/github.com/anthropics/anthropic-sdk-go/v2/shared#WorkspaceHumanReviewDisabledErrorDetails">WorkspaceHumanReviewDisabledErrorDetails</a>
- <a href="https://pkg.go.dev/github.com/anthropics/anthropic-sdk-go/v2">anthropic</a>.<a href="https://pkg.go.dev/github.com/anthropics/anthropic-sdk-go/v2#ErrorCode">ErrorCode</a>
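
The types above model API errors: `ErrorResponse` is the envelope, and `ErrorObjectUnion` covers variants such as `RateLimitErrorObject` and `OverloadedErrorObject`. Here is a minimal standard-library sketch of decoding such an envelope and branching on the variant. The structs `errorResponse` and `errorObject` and the helpers `parseError` and `retryable` are hypothetical stand-ins, not SDK types. The JSON field names, the `type` strings, and the retry policy are assumptions.

```go
package main

import (
	"encoding/json"
	"fmt"
)

// errorObject is a hypothetical stand-in for shared.ErrorObjectUnion.
// Assumption: every variant carries a "type" discriminator and a "message".
type errorObject struct {
	Type    string `json:"type"`
	Message string `json:"message"`
}

// errorResponse is a hypothetical stand-in for shared.ErrorResponse.
type errorResponse struct {
	Type  string      `json:"type"`
	Error errorObject `json:"error"`
}

// parseError (hypothetical) decodes an error response body.
func parseError(body []byte) (errorResponse, error) {
	var resp errorResponse
	if err := json.Unmarshal(body, &resp); err != nil {
		return errorResponse{}, fmt.Errorf("decode error body: %w", err)
	}
	return resp, nil
}

// retryable (hypothetical policy) treats only transient failures as worth
// retrying. Assumption: these strings match the discriminator values.
func retryable(e errorObject) bool {
	switch e.Type {
	case "rate_limit_error", "overloaded_error", "api_error", "timeout_error":
		return true
	default:
		return false
	}
}

func main() {
	// Illustrative body, not captured from a real response.
	body := []byte(`{"type":"error","error":{"type":"overloaded_error","message":"busy"}}`)
	resp, err := parseError(body)
	if err != nil {
		panic(err)
	}
	fmt.Println(resp.Error.Type, retryable(resp.Error)) // overloaded_error true
}
```

Unrecognized types fall through to "do not retry", so a newly added error variant does not trigger an unexpected retry loop.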

# Messages

Params Types:

- <a href="https://pkg.go.dev/github.com/anthropics/anthropic-sdk-go/v2">anthropic</a>.<a href="https://pkg.go.dev/github.com/anthropics/anthropic-sdk-go/v2#AssistantMessageParam">AssistantMessageParam</a>
- <a href="https://pkg.go.dev/github.com/anthropics/anthropic-sdk-go/v2">anthropic</a>.<a href="https://pkg.go.dev/github.com/anthropics/anthropic-sdk-go/v2#Base64ImageSourceParam">Base64ImageSourceParam</a>
- <a href="https://pkg.go.dev/github.com/anthropics/anthropic-sdk-go/v2">anthropic</a>.<a href="https://pkg.go.dev/github.com/anthropics/anthropic-sdk-go/v2#Base64PDFSourceParam">Base64PDFSourceParam</a>
- <a href="https://pkg.go.dev/github.com/anthropics/anthropic-sdk-go/v2">anthropic</a>.<a href="https://pkg.go.dev/github.com/anthropics/anthropic-sdk-go/v2#BashCodeExecutionOutputBlockParam">BashCodeExecutionOutputBlockParam</a>
- <a href="https://pkg.go.dev/github.com/anthropics/anthropic-sdk-go/v2">anthropic</a>.<a href="https://pkg.go.dev/github.com/anthropics/anthropic-sdk-go/v2#BashCodeExecutionResultBlockParam">BashCodeExecutionResultBlockParam</a>
- <a href="https://pkg.go.dev/github.com/anthropics/anthropic-sdk-go/v2">anthropic</a>.<a href="https://pkg.go.dev/github.com/anthropics/anthropic-sdk-go/v2#BashCodeExecutionToolResultBlockParam">BashCodeExecutionToolResultBlockParam</a>
- <a href="https://pkg.go.dev/github.com/anthropics/anthropic-sdk-go/v2">anthropic</a>.<a href="https://pkg.go.dev/github.com/anthropics/anthropic-sdk-go/v2#BashCodeExecutionToolResultErrorCode">BashCodeExecutionToolResultErrorCode</a>
- <a href="https://pkg.go.dev/github.com/anthropics/anthropic-sdk-go/v2">anthropic</a>.<a href="https://pkg.go.dev/github.com/anthropics/anthropic-sdk-go/v2#BashCodeExecutionToolResultErrorParam">BashCodeExecutionToolResultErrorParam</a>
- <a href="https://pkg.go.dev/github.com/anthropics/anthropic-sdk-go/v2">anthropic</a>.<a href="https://pkg.go.dev/github.com/anthropics/anthropic-sdk-go/v2#BrowserCloseTabConfigParam">BrowserCloseTabConfigParam</a>
- <a href="https://pkg.go.dev/github.com/anthropics/anthropic-sdk-go/v2">anthropic</a>.<a href="https://pkg.go.dev/github.com/anthropics/anthropic-sdk-go/v2#BrowserDoubleClickConfigParam">BrowserDoubleClickConfigParam</a>
- <a href="https://pkg.go.dev/github.com/anthropics/anthropic-sdk-go/v2">anthropic</a>.<a href="https://pkg.go.dev/github.com/anthropics/anthropic-sdk-go/v2#BrowserFileUploadConfigParam">BrowserFileUploadConfigParam</a>
- <a href="https://pkg.go.dev/github.com/anthropics/anthropic-sdk-go/v2">anthropic</a>.<a href="https://pkg.go.dev/github.com/anthropics/anthropic-sdk-go/v2#BrowserFindConfigParam">BrowserFindConfigParam</a>
- <a href="https://pkg.go.dev/github.com/anthropics/anthropic-sdk-go/v2">anthropic</a>.<a href="https://pkg.go.dev/github.com/anthropics/anthropic-sdk-go/v2#BrowserFormInputConfigParam">BrowserFormInputConfigParam</a>
- <a href="https://pkg.go.dev/github.com/anthropics/anthropic-sdk-go/v2">anthropic</a>.<a href="https://pkg.go.dev/github.com/anthropics/anthropic-sdk-go/v2#BrowserGetPageTextConfigParam">BrowserGetPageTextConfigParam</a>
- <a href="https://pkg.go.dev/github.com/anthropics/anthropic-sdk-go/v2">anthropic</a>.<a href="https://pkg.go.dev/github.com/anthropics/anthropic-sdk-go/v2#BrowserHoldKeyConfigParam">BrowserHoldKeyConfigParam</a>
- <a href="https://pkg.go.dev/github.com/anthropics/anthropic-sdk-go/v2">anthropic</a>.<a href="https://pkg.go.dev/github.com/anthropics/anthropic-sdk-go/v2#BrowserHoverConfigParam">BrowserHoverConfigParam</a>
- <a href="https://pkg.go.dev/github.com/anthropics/anthropic-sdk-go/v2">anthropic</a>.<a href="https://pkg.go.dev/github.com/anthropics/anthropic-sdk-go/v2#BrowserJavascriptExecConfigParam">BrowserJavascriptExecConfigParam</a>
- <a href="https://pkg.go.dev/github.com/anthropics/anthropic-sdk-go/v2">anthropic</a>.<a href="https://pkg.go.dev/github.com/anthropics/anthropic-sdk-go/v2#BrowserKeyConfigParam">BrowserKeyConfigParam</a>
- <a href="https://pkg.go.dev/github.com/anthropics/anthropic-sdk-go/v2">anthropic</a>.<a href="https://pkg.go.dev/github.com/anthropics/anthropic-sdk-go/v2#BrowserLeftClickConfigParam">BrowserLeftClickConfigParam</a>
- <a href="https://pkg.go.dev/github.com/anthropics/anthropic-sdk-go/v2">anthropic</a>.<a href="https://pkg.go.dev/github.com/anthropics/anthropic-sdk-go/v2#BrowserLeftClickDragConfigParam">BrowserLeftClickDragConfigParam</a>
- <a href="https://pkg.go.dev/github.com/anthropics/anthropic-sdk-go/v2">anthropic</a>.<a href="https://pkg.go.dev/github.com/anthropics/anthropic-sdk-go/v2#BrowserLeftMouseDownConfigParam">BrowserLeftMouseDownConfigParam</a>
- <a href="https://pkg.go.dev/github.com/anthropics/anthropic-sdk-go/v2">anthropic</a>.<a href="https://pkg.go.dev/github.com/anthropics/anthropic-sdk-go/v2#BrowserLeftMouseUpConfigParam">BrowserLeftMouseUpConfigParam</a>
- <a href="https://pkg.go.dev/github.com/anthropics/anthropic-sdk-go/v2">anthropic</a>.<a href="https://pkg.go.dev/github.com/anthropics/anthropic-sdk-go/v2#BrowserListTabsConfigParam">BrowserListTabsConfigParam</a>
- <a href="https://pkg.go.dev/github.com/anthropics/anthropic-sdk-go/v2">anthropic</a>.<a href="https://pkg.go.dev/github.com/anthropics/anthropic-sdk-go/v2#BrowserMiddleClickConfigParam">BrowserMiddleClickConfigParam</a>
- <a href="https://pkg.go.dev/github.com/anthropics/anthropic-sdk-go/v2">anthropic</a>.<a href="https://pkg.go.dev/github.com/anthropics/anthropic-sdk-go/v2#BrowserMouseMoveConfigParam">BrowserMouseMoveConfigParam</a>
- <a href="https://pkg.go.dev/github.com/anthropics/anthropic-sdk-go/v2">anthropic</a>.<a href="https://pkg.go.dev/github.com/anthropics/anthropic-sdk-go/v2#BrowserNavigateConfigParam">BrowserNavigateConfigParam</a>
- <a href="https://pkg.go.dev/github.com/anthropics/anthropic-sdk-go/v2">anthropic</a>.<a href="https://pkg.go.dev/github.com/anthropics/anthropic-sdk-go/v2#BrowserNewTabConfigParam">BrowserNewTabConfigParam</a>
- <a href="https://pkg.go.dev/github.com/anthropics/anthropic-sdk-go/v2">anthropic</a>.<a href="https://pkg.go.dev/github.com/anthropics/anthropic-sdk-go/v2#BrowserReadConsoleConfigParam">BrowserReadConsoleConfigParam</a>
- <a href="https://pkg.go.dev/github.com/anthropics/anthropic-sdk-go/v2">anthropic</a>.<a href="https://pkg.go.dev/github.com/anthropics/anthropic-sdk-go/v2#BrowserReadNetworkConfigParam">BrowserReadNetworkConfigParam</a>
- <a href="https://pkg.go.dev/github.com/anthropics/anthropic-sdk-go/v2">anthropic</a>.<a href="https://pkg.go.dev/github.com/anthropics/anthropic-sdk-go/v2#BrowserReadPageConfigParam">BrowserReadPageConfigParam</a>
- <a href="https://pkg.go.dev/github.com/anthropics/anthropic-sdk-go/v2">anthropic</a>.<a href="https://pkg.go.dev/github.com/anthropics/anthropic-sdk-go/v2#BrowserRightClickConfigParam">BrowserRightClickConfigParam</a>
- <a href="https://pkg.go.dev/github.com/anthropics/anthropic-sdk-go/v2">anthropic</a>.<a href="https://pkg.go.dev/github.com/anthropics/anthropic-sdk-go/v2#BrowserScreenshotConfigParam">BrowserScreenshotConfigParam</a>
- <a href="https://pkg.go.dev/github.com/anthropics/anthropic-sdk-go/v2">anthropic</a>.<a href="https://pkg.go.dev/github.com/anthropics/anthropic-sdk-go/v2#BrowserScrollConfigParam">BrowserScrollConfigParam</a>
- <a href="https://pkg.go.dev/github.com/anthropics/anthropic-sdk-go/v2">anthropic</a>.<a href="https://pkg.go.dev/github.com/anthropics/anthropic-sdk-go/v2#BrowserScrollToConfigParam">BrowserScrollToConfigParam</a>
- <a href="https://pkg.go.dev/github.com/anthropics/anthropic-sdk-go/v2">anthropic</a>.<a href="https://pkg.go.dev/github.com/anthropics/anthropic-sdk-go/v2#BrowserStateBlockParam">BrowserStateBlockParam</a>
- <a href="https://pkg.go.dev/github.com/anthropics/anthropic-sdk-go/v2">anthropic</a>.<a href="https://pkg.go.dev/github.com/anthropics/anthropic-sdk-go/v2#BrowserStateChangeUnionParam">BrowserStateChangeUnionParam</a>
- <a href="https://pkg.go.dev/github.com/anthropics/anthropic-sdk-go/v2">anthropic</a>.<a href="https://pkg.go.dev/github.com/anthropics/anthropic-sdk-go/v2#BrowserStateChangeDownloadCompletedParam">BrowserStateChangeDownloadCompletedParam</a>
- <a href="https://pkg.go.dev/github.com/anthropics/anthropic-sdk-go/v2">anthropic</a>.<a href="https://pkg.go.dev/github.com/anthropics/anthropic-sdk-go/v2#BrowserStateChangeDownloadFailedParam">BrowserStateChangeDownloadFailedParam</a>
- <a href="https://pkg.go.dev/github.com/anthropics/anthropic-sdk-go/v2">anthropic</a>.<a href="https://pkg.go.dev/github.com/anthropics/anthropic-sdk-go/v2#BrowserStateChangeDownloadStartedParam">BrowserStateChangeDownloadStartedParam</a>
- <a href="https://pkg.go.dev/github.com/anthropics/anthropic-sdk-go/v2">anthropic</a>.<a href="https://pkg.go.dev/github.com/anthropics/anthropic-sdk-go/v2#BrowserStateChangeTabOpenedParam">BrowserStateChangeTabOpenedParam</a>
- <a href="https://pkg.go.dev/github.com/anthropics/anthropic-sdk-go/v2">anthropic</a>.<a href="https://pkg.go.dev/github.com/anthropics/anthropic-sdk-go/v2#BrowserStateTabEntryParam">BrowserStateTabEntryParam</a>
- <a href="https://pkg.go.dev/github.com/anthropics/anthropic-sdk-go/v2">anthropic</a>.<a href="https://pkg.go.dev/github.com/anthropics/anthropic-sdk-go/v2#BrowserSwitchTabConfigParam">BrowserSwitchTabConfigParam</a>
- <a href="https://pkg.go.dev/github.com/anthropics/anthropic-sdk-go/v2">anthropic</a>.<a href="https://pkg.go.dev/github.com/anthropics/anthropic-sdk-go/v2#BrowserToolset20260801Param">BrowserToolset20260801Param</a>
- <a href="https://pkg.go.dev/github.com/anthropics/anthropic-sdk-go/v2">anthropic</a>.<a href="https://pkg.go.dev/github.com/anthropics/anthropic-sdk-go/v2#BrowserToolsetConfigsParam">BrowserToolsetConfigsParam</a>
- <a href="https://pkg.go.dev/github.com/anthropics/anthropic-sdk-go/v2">anthropic</a>.<a href="https://pkg.go.dev/github.com/anthropics/anthropic-sdk-go/v2#BrowserTripleClickConfigParam">BrowserTripleClickConfigParam</a>
- <a href="https://pkg.go.dev/github.com/anthropics/anthropic-sdk-go/v2">anthropic</a>.<a href="https://pkg.go.dev/github.com/anthropics/anthropic-sdk-go/v2#BrowserTypeConfigParam">BrowserTypeConfigParam</a>
- <a href="https://pkg.go.dev/github.com/anthropics/anthropic-sdk-go/v2">anthropic</a>.<a href="https://pkg.go.dev/github.com/anthropics/anthropic-sdk-go/v2#BrowserWaitConfigParam">BrowserWaitConfigParam</a>
- <a href="https://pkg.go.dev/github.com/anthropics/anthropic-sdk-go/v2">anthropic</a>.<a href="https://pkg.go.dev/github.com/anthropics/anthropic-sdk-go/v2#BrowserZoomConfigParam">BrowserZoomConfigParam</a>
- <a href="https://pkg.go.dev/github.com/anthropics/anthropic-sdk-go/v2">anthropic</a>.<a href="https://pkg.go.dev/github.com/anthropics/anthropic-sdk-go/v2#CacheControlEphemeralParam">CacheControlEphemeralParam</a>
- <a href="https://pkg.go.dev/github.com/anthropics/anthropic-sdk-go/v2">anthropic</a>.<a href="https://pkg.go.dev/github.com/anthropics/anthropic-sdk-go/v2#CitationCharLocationParam">CitationCharLocationParam</a>
- <a href="https://pkg.go.dev/github.com/anthropics/anthropic-sdk-go/v2">anthropic</a>.<a href="https://pkg.go.dev/github.com/anthropics/anthropic-sdk-go/v2#CitationContentBlockLocationParam">CitationContentBlockLocationParam</a>
- <a href="https://pkg.go.dev/github.com/anthropics/anthropic-sdk-go/v2">anthropic</a>.<a href="https://pkg.go.dev/github.com/anthropics/anthropic-sdk-go/v2#CitationPageLocationParam">CitationPageLocationParam</a>
- <a href="https://pkg.go.dev/github.com/anthropics/anthropic-sdk-go/v2">anthropic</a>.<a href="https://pkg.go.dev/github.com/anthropics/anthropic-sdk-go/v2#CitationSearchResultLocationParam">CitationSearchResultLocationParam</a>
- <a href="https://pkg.go.dev/github.com/anthropics/anthropic-sdk-go/v2">anthropic</a>.<a href="https://pkg.go.dev/github.com/anthropics/anthropic-sdk-go/v2#CitationWebSearchResultLocationParam">CitationWebSearchResultLocationParam</a>
- <a href="https://pkg.go.dev/github.com/anthropics/anthropic-sdk-go/v2">anthropic</a>.<a href="https://pkg.go.dev/github.com/anthropics/anthropic-sdk-go/v2#CitationsConfigParam">CitationsConfigParam</a>
- <a href="https://pkg.go.dev/github.com/anthropics/anthropic-sdk-go/v2">anthropic</a>.<a href="https://pkg.go.dev/github.com/anthropics/anthropic-sdk-go/v2#CodeExecutionOutputBlockParam">CodeExecutionOutputBlockParam</a>
- <a href="https://pkg.go.dev/github.com/anthropics/anthropic-sdk-go/v2">anthropic</a>.<a href="https://pkg.go.dev/github.com/anthropics/anthropic-sdk-go/v2#CodeExecutionResultBlockParam">CodeExecutionResultBlockParam</a>
- <a href="https://pkg.go.dev/github.com/anthropics/anthropic-sdk-go/v2">anthropic</a>.<a href="https://pkg.go.dev/github.com/anthropics/anthropic-sdk-go/v2#CodeExecutionTool20250522Param">CodeExecutionTool20250522Param</a>
- <a href="https://pkg.go.dev/github.com/anthropics/anthropic-sdk-go/v2">anthropic</a>.<a href="https://pkg.go.dev/github.com/anthropics/anthropic-sdk-go/v2#CodeExecutionTool20250825Param">CodeExecutionTool20250825Param</a>
- <a href="https://pkg.go.dev/github.com/anthropics/anthropic-sdk-go/v2">anthropic</a>.<a href="https://pkg.go.dev/github.com/anthropics/anthropic-sdk-go/v2#CodeExecutionTool20260120Param">CodeExecutionTool20260120Param</a>
- <a href="https://pkg.go.dev/github.com/anthropics/anthropic-sdk-go/v2">anthropic</a>.<a href="https://pkg.go.dev/github.com/anthropics/anthropic-sdk-go/v2#CodeExecutionTool20260521Param">CodeExecutionTool20260521Param</a>
- <a href="https://pkg.go.dev/github.com/anthropics/anthropic-sdk-go/v2">anthropic</a>.<a href="https://pkg.go.dev/github.com/anthropics/anthropic-sdk-go/v2#CodeExecutionToolResultBlockParam">CodeExecutionToolResultBlockParam</a>
- <a href="https://pkg.go.dev/github.com/anthropics/anthropic-sdk-go/v2">anthropic</a>.<a href="https://pkg.go.dev/github.com/anthropics/anthropic-sdk-go/v2#CodeExecutionToolResultBlockParamContentUnion">CodeExecutionToolResultBlockParamContentUnion</a>
- <a href="https://pkg.go.dev/github.com/anthropics/anthropic-sdk-go/v2">anthropic</a>.<a href="https://pkg.go.dev/github.com/anthropics/anthropic-sdk-go/v2#CodeExecutionToolResultErrorCode">CodeExecutionToolResultErrorCode</a>
- <a href="https://pkg.go.dev/github.com/anthropics/anthropic-sdk-go/v2">anthropic</a>.<a href="https://pkg.go.dev/github.com/anthropics/anthropic-sdk-go/v2#CodeExecutionToolResultErrorParam">CodeExecutionToolResultErrorParam</a>
- <a href="https://pkg.go.dev/github.com/anthropics/anthropic-sdk-go/v2">anthropic</a>.<a href="https://pkg.go.dev/github.com/anthropics/anthropic-sdk-go/v2#ComputerCursorPositionConfigParam">ComputerCursorPositionConfigParam</a>
- <a href="https://pkg.go.dev/github.com/anthropics/anthropic-sdk-go/v2">anthropic</a>.<a href="https://pkg.go.dev/github.com/anthropics/anthropic-sdk-go/v2#ComputerDoubleClickConfigParam">ComputerDoubleClickConfigParam</a>
- <a href="https://pkg.go.dev/github.com/anthropics/anthropic-sdk-go/v2">anthropic</a>.<a href="https://pkg.go.dev/github.com/anthropics/anthropic-sdk-go/v2#ComputerHoldKeyConfigParam">ComputerHoldKeyConfigParam</a>
- <a href="https://pkg.go.dev/github.com/anthropics/anthropic-sdk-go/v2">anthropic</a>.<a href="https://pkg.go.dev/github.com/anthropics/anthropic-sdk-go/v2#ComputerKeyConfigParam">ComputerKeyConfigParam</a>
- <a href="https://pkg.go.dev/github.com/anthropics/anthropic-sdk-go/v2">anthropic</a>.<a href="https://pkg.go.dev/github.com/anthropics/anthropic-sdk-go/v2#ComputerLeftClickConfigParam">ComputerLeftClickConfigParam</a>
- <a href="https://pkg.go.dev/github.com/anthropics/anthropic-sdk-go/v2">anthropic</a>.<a href="https://pkg.go.dev/github.com/anthropics/anthropic-sdk-go/v2#ComputerLeftClickDragConfigParam">ComputerLeftClickDragConfigParam</a>
- <a href="https://pkg.go.dev/github.com/anthropics/anthropic-sdk-go/v2">anthropic</a>.<a href="https://pkg.go.dev/github.com/anthropics/anthropic-sdk-go/v2#ComputerLeftMouseDownConfigParam">ComputerLeftMouseDownConfigParam</a>
- <a href="https://pkg.go.dev/github.com/anthropics/anthropic-sdk-go/v2">anthropic</a>.<a href="https://pkg.go.dev/github.com/anthropics/anthropic-sdk-go/v2#ComputerLeftMouseUpConfigParam">ComputerLeftMouseUpConfigParam</a>
- <a href="https://pkg.go.dev/github.com/anthropics/anthropic-sdk-go/v2">anthropic</a>.<a href="https://pkg.go.dev/github.com/anthropics/anthropic-sdk-go/v2#ComputerMiddleClickConfigParam">ComputerMiddleClickConfigParam</a>
- <a href="https://pkg.go.dev/github.com/anthropics/anthropic-sdk-go/v2">anthropic</a>.<a href="https://pkg.go.dev/github.com/anthropics/anthropic-sdk-go/v2#ComputerMouseMoveConfigParam">ComputerMouseMoveConfigParam</a>
- <a href="https://pkg.go.dev/github.com/anthropics/anthropic-sdk-go/v2">anthropic</a>.<a href="https://pkg.go.dev/github.com/anthropics/anthropic-sdk-go/v2#ComputerRightClickConfigParam">ComputerRightClickConfigParam</a>
- <a href="https://pkg.go.dev/github.com/anthropics/anthropic-sdk-go/v2">anthropic</a>.<a href="https://pkg.go.dev/github.com/anthropics/anthropic-sdk-go/v2#ComputerScreenshotConfigParam">ComputerScreenshotConfigParam</a>
- <a href="https://pkg.go.dev/github.com/anthropics/anthropic-sdk-go/v2">anthropic</a>.<a href="https://pkg.go.dev/github.com/anthropics/anthropic-sdk-go/v2#ComputerScrollConfigParam">ComputerScrollConfigParam</a>
- <a href="https://pkg.go.dev/github.com/anthropics/anthropic-sdk-go/v2">anthropic</a>.<a href="https://pkg.go.dev/github.com/anthropics/anthropic-sdk-go/v2#ComputerToolset20260801Param">ComputerToolset20260801Param</a>
- <a href="https://pkg.go.dev/github.com/anthropics/anthropic-sdk-go/v2">anthropic</a>.<a href="https://pkg.go.dev/github.com/anthropics/anthropic-sdk-go/v2#ComputerToolsetConfigsParam">ComputerToolsetConfigsParam</a>
- <a href="https://pkg.go.dev/github.com/anthropics/anthropic-sdk-go/v2">anthropic</a>.<a href="https://pkg.go.dev/github.com/anthropics/anthropic-sdk-go/v2#ComputerTripleClickConfigParam">ComputerTripleClickConfigParam</a>
- <a href="https://pkg.go.dev/github.com/anthropics/anthropic-sdk-go/v2">anthropic</a>.<a href="https://pkg.go.dev/github.com/anthropics/anthropic-sdk-go/v2#ComputerTypeConfigParam">ComputerTypeConfigParam</a>
- <a href="https://pkg.go.dev/github.com/anthropics/anthropic-sdk-go/v2">anthropic</a>.<a href="https://pkg.go.dev/github.com/anthropics/anthropic-sdk-go/v2#ComputerWaitConfigParam">ComputerWaitConfigParam</a>
- <a href="https://pkg.go.dev/github.com/anthropics/anthropic-sdk-go/v2">anthropic</a>.<a href="https://pkg.go.dev/github.com/anthropics/anthropic-sdk-go/v2#ComputerZoomConfigParam">ComputerZoomConfigParam</a>
- <a href="https://pkg.go.dev/github.com/anthropics/anthropic-sdk-go/v2">anthropic</a>.<a href="https://pkg.go.dev/github.com/anthropics/anthropic-sdk-go/v2#ContainerParams">ContainerParams</a>
- <a href="https://pkg.go.dev/github.com/anthropics/anthropic-sdk-go/v2">anthropic</a>.<a href="https://pkg.go.dev/github.com/anthropics/anthropic-sdk-go/v2#ContainerUploadBlockParam">ContainerUploadBlockParam</a>
- <a href="https://pkg.go.dev/github.com/anthropics/anthropic-sdk-go/v2">anthropic</a>.<a href="https://pkg.go.dev/github.com/anthropics/anthropic-sdk-go/v2#ContentBlockParamUnion">ContentBlockParamUnion</a>
- <a href="https://pkg.go.dev/github.com/anthropics/anthropic-sdk-go/v2">anthropic</a>.<a href="https://pkg.go.dev/github.com/anthropics/anthropic-sdk-go/v2#ContentBlockSourceParam">ContentBlockSourceParam</a>
- <a href="https://pkg.go.dev/github.com/anthropics/anthropic-sdk-go/v2">anthropic</a>.<a href="https://pkg.go.dev/github.com/anthropics/anthropic-sdk-go/v2#ContentBlockSourceContentItemUnionParam">ContentBlockSourceContentItemUnionParam</a>
- <a href="https://pkg.go.dev/github.com/anthropics/anthropic-sdk-go/v2">anthropic</a>.<a href="https://pkg.go.dev/github.com/anthropics/anthropic-sdk-go/v2#DiagnosticsParam">DiagnosticsParam</a>
- <a href="https://pkg.go.dev/github.com/anthropics/anthropic-sdk-go/v2">anthropic</a>.<a href="https://pkg.go.dev/github.com/anthropics/anthropic-sdk-go/v2#DirectCallerParam">DirectCallerParam</a>
- <a href="https://pkg.go.dev/github.com/anthropics/anthropic-sdk-go/v2">anthropic</a>.<a href="https://pkg.go.dev/github.com/anthropics/anthropic-sdk-go/v2#DocumentBlockParam">DocumentBlockParam</a>
- <a href="https://pkg.go.dev/github.com/anthropics/anthropic-sdk-go/v2">anthropic</a>.<a href="https://pkg.go.dev/github.com/anthropics/anthropic-sdk-go/v2#EncryptedCodeExecutionResultBlockParam">EncryptedCodeExecutionResultBlockParam</a>
- <a href="https://pkg.go.dev/github.com/anthropics/anthropic-sdk-go/v2">anthropic</a>.<a href="https://pkg.go.dev/github.com/anthropics/anthropic-sdk-go/v2#FileDocumentSourceParam">FileDocumentSourceParam</a>
- <a href="https://pkg.go.dev/github.com/anthropics/anthropic-sdk-go/v2">anthropic</a>.<a href="https://pkg.go.dev/github.com/anthropics/anthropic-sdk-go/v2#FileImageSourceParam">FileImageSourceParam</a>
- <a href="https://pkg.go.dev/github.com/anthropics/anthropic-sdk-go/v2">anthropic</a>.<a href="https://pkg.go.dev/github.com/anthropics/anthropic-sdk-go/v2#ImageBlockParam">ImageBlockParam</a>
- <a href="https://pkg.go.dev/github.com/anthropics/anthropic-sdk-go/v2">anthropic</a>.<a href="https://pkg.go.dev/github.com/anthropics/anthropic-sdk-go/v2#ImageTransformationsParam">ImageTransformationsParam</a>
- <a href="https://pkg.go.dev/github.com/anthropics/anthropic-sdk-go/v2">anthropic</a>.<a href="https://pkg.go.dev/github.com/anthropics/anthropic-sdk-go/v2#JSONOutputFormatParam">JSONOutputFormatParam</a>
- <a href="https://pkg.go.dev/github.com/anthropics/anthropic-sdk-go/v2">anthropic</a>.<a href="https://pkg.go.dev/github.com/anthropics/anthropic-sdk-go/v2#MemoryTool20250818Param">MemoryTool20250818Param</a>
- []<a href="https://pkg.go.dev/github.com/anthropics/anthropic-sdk-go/v2">anthropic</a>.<a href="https://pkg.go.dev/github.com/anthropics/anthropic-sdk-go/v2#ContentBlockParamUnion">ContentBlockParamUnion</a>
- <a href="https://pkg.go.dev/github.com/anthropics/anthropic-sdk-go/v2">anthropic</a>.<a href="https://pkg.go.dev/github.com/anthropics/anthropic-sdk-go/v2#MessageCountTokensToolUnionParam">MessageCountTokensToolUnionParam</a>
- <a href="https://pkg.go.dev/github.com/anthropics/anthropic-sdk-go/v2">anthropic</a>.<a href="https://pkg.go.dev/github.com/anthropics/anthropic-sdk-go/v2#MessageCreateParamsContainerUnion">MessageCreateParamsContainerUnion</a>
- <a href="https://pkg.go.dev/github.com/anthropics/anthropic-sdk-go/v2">anthropic</a>.<a href="https://pkg.go.dev/github.com/anthropics/anthropic-sdk-go/v2#MessageParam">MessageParam</a>
- <a href="https://pkg.go.dev/github.com/anthropics/anthropic-sdk-go/v2">anthropic</a>.<a href="https://pkg.go.dev/github.com/anthropics/anthropic-sdk-go/v2#MetadataParam">MetadataParam</a>
- <a href="https://pkg.go.dev/github.com/anthropics/anthropic-sdk-go/v2">anthropic</a>.<a href="https://pkg.go.dev/github.com/anthropics/anthropic-sdk-go/v2#Model">Model</a>
- <a href="https://pkg.go.dev/github.com/anthropics/anthropic-sdk-go/v2">anthropic</a>.<a href="https://pkg.go.dev/github.com/anthropics/anthropic-sdk-go/v2#OutputConfigParam">OutputConfigParam</a>
- <a href="https://pkg.go.dev/github.com/anthropics/anthropic-sdk-go/v2">anthropic</a>.<a href="https://pkg.go.dev/github.com/anthropics/anthropic-sdk-go/v2#PlainTextSourceParam">PlainTextSourceParam</a>
- <a href="https://pkg.go.dev/github.com/anthropics/anthropic-sdk-go/v2">anthropic</a>.<a href="https://pkg.go.dev/github.com/anthropics/anthropic-sdk-go/v2#RedactedThinkingBlockParam">RedactedThinkingBlockParam</a>
- <a href="https://pkg.go.dev/github.com/anthropics/anthropic-sdk-go/v2">anthropic</a>.<a href="https://pkg.go.dev/github.com/anthropics/anthropic-sdk-go/v2#SearchResultBlockParam">SearchResultBlockParam</a>
- <a href="https://pkg.go.dev/github.com/anthropics/anthropic-sdk-go/v2">anthropic</a>.<a href="https://pkg.go.dev/github.com/anthropics/anthropic-sdk-go/v2#ServerToolCallerParam">ServerToolCallerParam</a>
- <a href="https://pkg.go.dev/github.com/anthropics/anthropic-sdk-go/v2">anthropic</a>.<a href="https://pkg.go.dev/github.com/anthropics/anthropic-sdk-go/v2#ServerToolCaller20260120Param">ServerToolCaller20260120Param</a>
- <a href="https://pkg.go.dev/github.com/anthropics/anthropic-sdk-go/v2">anthropic</a>.<a href="https://pkg.go.dev/github.com/anthropics/anthropic-sdk-go/v2#ServerToolUseBlockParam">ServerToolUseBlockParam</a>
- <a href="https://pkg.go.dev/github.com/anthropics/anthropic-sdk-go/v2">anthropic</a>.<a href="https://pkg.go.dev/github.com/anthropics/anthropic-sdk-go/v2#SkillParams">SkillParams</a>
- <a href="https://pkg.go.dev/github.com/anthropics/anthropic-sdk-go/v2">anthropic</a>.<a href="https://pkg.go.dev/github.com/anthropics/anthropic-sdk-go/v2#SystemMessageParam">SystemMessageParam</a>
- <a href="https://pkg.go.dev/github.com/anthropics/anthropic-sdk-go/v2">anthropic</a>.<a href="https://pkg.go.dev/github.com/anthropics/anthropic-sdk-go/v2#TextBlockParam">TextBlockParam</a>
- <a href="https://pkg.go.dev/github.com/anthropics/anthropic-sdk-go/v2">anthropic</a>.<a href="https://pkg.go.dev/github.com/anthropics/anthropic-sdk-go/v2#TextCitationParamUnion">TextCitationParamUnion</a>
- <a href="https://pkg.go.dev/github.com/anthropics/anthropic-sdk-go/v2">anthropic</a>.<a href="https://pkg.go.dev/github.com/anthropics/anthropic-sdk-go/v2#TextEditorCodeExecutionCreateResultBlockParam">TextEditorCodeExecutionCreateResultBlockParam</a>
- <a href="https://pkg.go.dev/github.com/anthropics/anthropic-sdk-go/v2">anthropic</a>.<a href="https://pkg.go.dev/github.com/anthropics/anthropic-sdk-go/v2#TextEditorCodeExecutionStrReplaceResultBlockParam">TextEditorCodeExecutionStrReplaceResultBlockParam</a>
- <a href="https://pkg.go.dev/github.com/anthropics/anthropic-sdk-go/v2">anthropic</a>.<a href="https://pkg.go.dev/github.com/anthropics/anthropic-sdk-go/v2#TextEditorCodeExecutionToolResultBlockParam">TextEditorCodeExecutionToolResultBlockParam</a>
- <a href="https://pkg.go.dev/github.com/anthropics/anthropic-sdk-go/v2">anthropic</a>.<a href="https://pkg.go.dev/github.com/anthropics/anthropic-sdk-go/v2#TextEditorCodeExecutionToolResultErrorCode">TextEditorCodeExecutionToolResultErrorCode</a>
- <a href="https://pkg.go.dev/github.com/anthropics/anthropic-sdk-go/v2">anthropic</a>.<a href="https://pkg.go.dev/github.com/anthropics/anthropic-sdk-go/v2#TextEditorCodeExecutionToolResultErrorParam">TextEditorCodeExecutionToolResultErrorParam</a>
- <a href="https://pkg.go.dev/github.com/anthropics/anthropic-sdk-go/v2">anthropic</a>.<a href="https://pkg.go.dev/github.com/anthropics/anthropic-sdk-go/v2#TextEditorCodeExecutionViewResultBlockParam">TextEditorCodeExecutionViewResultBlockParam</a>
- <a href="https://pkg.go.dev/github.com/anthropics/anthropic-sdk-go/v2">anthropic</a>.<a href="https://pkg.go.dev/github.com/anthropics/anthropic-sdk-go/v2#ThinkingBlockParam">ThinkingBlockParam</a>
- <a href="https://pkg.go.dev/github.com/anthropics/anthropic-sdk-go/v2">anthropic</a>.<a href="https://pkg.go.dev/github.com/anthropics/anthropic-sdk-go/v2#ThinkingConfigAdaptiveParam">ThinkingConfigAdaptiveParam</a>
- <a href="https://pkg.go.dev/github.com/anthropics/anthropic-sdk-go/v2">anthropic</a>.<a href="https://pkg.go.dev/github.com/anthropics/anthropic-sdk-go/v2#ThinkingConfigBetweenToolsParam">ThinkingConfigBetweenToolsParam</a>
- <a href="https://pkg.go.dev/github.com/anthropics/anthropic-sdk-go/v2">anthropic</a>.<a href="https://pkg.go.dev/github.com/anthropics/anthropic-sdk-go/v2#ThinkingConfigDisabledParam">ThinkingConfigDisabledParam</a>
- <a href="https://pkg.go.dev/github.com/anthropics/anthropic-sdk-go/v2">anthropic</a>.<a href="https://pkg.go.dev/github.com/anthropics/anthropic-sdk-go/v2#ThinkingConfigEnabledParam">ThinkingConfigEnabledParam</a>
- <a href="https://pkg.go.dev/github.com/anthropics/anthropic-sdk-go/v2">anthropic</a>.<a href="https://pkg.go.dev/github.com/anthropics/anthropic-sdk-go/v2#ThinkingConfigParamUnion">ThinkingConfigParamUnion</a>
- <a href="https://pkg.go.dev/github.com/anthropics/anthropic-sdk-go/v2">anthropic</a>.<a href="https://pkg.go.dev/github.com/anthropics/anthropic-sdk-go/v2#ToolParam">ToolParam</a>
- <a href="https://pkg.go.dev/github.com/anthropics/anthropic-sdk-go/v2">anthropic</a>.<a href="https://pkg.go.dev/github.com/anthropics/anthropic-sdk-go/v2#ToolBash20250124Param">ToolBash20250124Param</a>
- <a href="https://pkg.go.dev/github.com/anthropics/anthropic-sdk-go/v2">anthropic</a>.<a href="https://pkg.go.dev/github.com/anthropics/anthropic-sdk-go/v2#ToolChoiceUnionParam">ToolChoiceUnionParam</a>
- <a href="https://pkg.go.dev/github.com/anthropics/anthropic-sdk-go/v2">anthropic</a>.<a href="https://pkg.go.dev/github.com/anthropics/anthropic-sdk-go/v2#ToolChoiceAnyParam">ToolChoiceAnyParam</a>
- <a href="https://pkg.go.dev/github.com/anthropics/anthropic-sdk-go/v2">anthropic</a>.<a href="https://pkg.go.dev/github.com/anthropics/anthropic-sdk-go/v2#ToolChoiceAutoParam">ToolChoiceAutoParam</a>
- <a href="https://pkg.go.dev/github.com/anthropics/anthropic-sdk-go/v2">anthropic</a>.<a href="https://pkg.go.dev/github.com/anthropics/anthropic-sdk-go/v2#ToolChoiceNoneParam">ToolChoiceNoneParam</a>
- <a href="https://pkg.go.dev/github.com/anthropics/anthropic-sdk-go/v2">anthropic</a>.<a href="https://pkg.go.dev/github.com/anthropics/anthropic-sdk-go/v2#ToolChoiceToolParam">ToolChoiceToolParam</a>
- <a href="https://pkg.go.dev/github.com/anthropics/anthropic-sdk-go/v2">anthropic</a>.<a href="https://pkg.go.dev/github.com/anthropics/anthropic-sdk-go/v2#ToolReferenceBlockParam">ToolReferenceBlockParam</a>
- <a href="https://pkg.go.dev/github.com/anthropics/anthropic-sdk-go/v2">anthropic</a>.<a href="https://pkg.go.dev/github.com/anthropics/anthropic-sdk-go/v2#ToolResultBlockParam">ToolResultBlockParam</a>
- <a href="https://pkg.go.dev/github.com/anthropics/anthropic-sdk-go/v2">anthropic</a>.<a href="https://pkg.go.dev/github.com/anthropics/anthropic-sdk-go/v2#ToolSearchToolBm25_20251119Param">ToolSearchToolBm25_20251119Param</a>
- <a href="https://pkg.go.dev/github.com/anthropics/anthropic-sdk-go/v2">anthropic</a>.<a href="https://pkg.go.dev/github.com/anthropics/anthropic-sdk-go/v2#ToolSearchToolRegex20251119Param">ToolSearchToolRegex20251119Param</a>
- <a href="https://pkg.go.dev/github.com/anthropics/anthropic-sdk-go/v2">anthropic</a>.<a href="https://pkg.go.dev/github.com/anthropics/anthropic-sdk-go/v2#ToolSearchToolResultBlockParam">ToolSearchToolResultBlockParam</a>
- <a href="https://pkg.go.dev/github.com/anthropics/anthropic-sdk-go/v2">anthropic</a>.<a href="https://pkg.go.dev/github.com/anthropics/anthropic-sdk-go/v2#ToolSearchToolResultErrorCode">ToolSearchToolResultErrorCode</a>
- <a href="https://pkg.go.dev/github.com/anthropics/anthropic-sdk-go/v2">anthropic</a>.<a href="https://pkg.go.dev/github.com/anthropics/anthropic-sdk-go/v2#ToolSearchToolResultErrorParam">ToolSearchToolResultErrorParam</a>
- <a href="https://pkg.go.dev/github.com/anthropics/anthropic-sdk-go/v2">anthropic</a>.<a href="https://pkg.go.dev/github.com/anthropics/anthropic-sdk-go/v2#ToolSearchToolSearchResultBlockParam">ToolSearchToolSearchResultBlockParam</a>
- <a href="https://pkg.go.dev/github.com/anthropics/anthropic-sdk-go/v2">anthropic</a>.<a href="https://pkg.go.dev/github.com/anthropics/anthropic-sdk-go/v2#ToolTextEditor20250124Param">ToolTextEditor20250124Param</a>
- <a href="https://pkg.go.dev/github.com/anthropics/anthropic-sdk-go/v2">anthropic</a>.<a href="https://pkg.go.dev/github.com/anthropics/anthropic-sdk-go/v2#ToolTextEditor20250429Param">ToolTextEditor20250429Param</a>
- <a href="https://pkg.go.dev/github.com/anthropics/anthropic-sdk-go/v2">anthropic</a>.<a href="https://pkg.go.dev/github.com/anthropics/anthropic-sdk-go/v2#ToolTextEditor20250728Param">ToolTextEditor20250728Param</a>
- <a href="https://pkg.go.dev/github.com/anthropics/anthropic-sdk-go/v2">anthropic</a>.<a href="https://pkg.go.dev/github.com/anthropics/anthropic-sdk-go/v2#ToolUnionParam">ToolUnionParam</a>
- <a href="https://pkg.go.dev/github.com/anthropics/anthropic-sdk-go/v2">anthropic</a>.<a href="https://pkg.go.dev/github.com/anthropics/anthropic-sdk-go/v2#ToolUseBlockParam">ToolUseBlockParam</a>
- <a href="https://pkg.go.dev/github.com/anthropics/anthropic-sdk-go/v2">anthropic</a>.<a href="https://pkg.go.dev/github.com/anthropics/anthropic-sdk-go/v2#URLImageSourceParam">URLImageSourceParam</a>
- <a href="https://pkg.go.dev/github.com/anthropics/anthropic-sdk-go/v2">anthropic</a>.<a href="https://pkg.go.dev/github.com/anthropics/anthropic-sdk-go/v2#URLPDFSourceParam">URLPDFSourceParam</a>
- <a href="https://pkg.go.dev/github.com/anthropics/anthropic-sdk-go/v2">anthropic</a>.<a href="https://pkg.go.dev/github.com/anthropics/anthropic-sdk-go/v2#UserLocationParam">UserLocationParam</a>
- <a href="https://pkg.go.dev/github.com/anthropics/anthropic-sdk-go/v2">anthropic</a>.<a href="https://pkg.go.dev/github.com/anthropics/anthropic-sdk-go/v2#UserMessageParam">UserMessageParam</a>
- <a href="https://pkg.go.dev/github.com/anthropics/anthropic-sdk-go/v2">anthropic</a>.<a href="https://pkg.go.dev/github.com/anthropics/anthropic-sdk-go/v2#WaitTool20261101Param">WaitTool20261101Param</a>
- <a href="https://pkg.go.dev/github.com/anthropics/anthropic-sdk-go/v2">anthropic</a>.<a href="https://pkg.go.dev/github.com/anthropics/anthropic-sdk-go/v2#WebFetchBlockParam">WebFetchBlockParam</a>
- <a href="https://pkg.go.dev/github.com/anthropics/anthropic-sdk-go/v2">anthropic</a>.<a href="https://pkg.go.dev/github.com/anthropics/anthropic-sdk-go/v2#WebFetchTool20250910Param">WebFetchTool20250910Param</a>
- <a href="https://pkg.go.dev/github.com/anthropics/anthropic-sdk-go/v2">anthropic</a>.<a href="https://pkg.go.dev/github.com/anthropics/anthropic-sdk-go/v2#WebFetchTool20260209Param">WebFetchTool20260209Param</a>
- <a href="https://pkg.go.dev/github.com/anthropics/anthropic-sdk-go/v2">anthropic</a>.<a href="https://pkg.go.dev/github.com/anthropics/anthropic-sdk-go/v2#WebFetchTool20260309Param">WebFetchTool20260309Param</a>
- <a href="https://pkg.go.dev/github.com/anthropics/anthropic-sdk-go/v2">anthropic</a>.<a href="https://pkg.go.dev/github.com/anthropics/anthropic-sdk-go/v2#WebFetchTool20260318Param">WebFetchTool20260318Param</a>
- <a href="https://pkg.go.dev/github.com/anthropics/anthropic-sdk-go/v2">anthropic</a>.<a href="https://pkg.go.dev/github.com/anthropics/anthropic-sdk-go/v2#WebFetchToolResultBlockParam">WebFetchToolResultBlockParam</a>
- <a href="https://pkg.go.dev/github.com/anthropics/anthropic-sdk-go/v2">anthropic</a>.<a href="https://pkg.go.dev/github.com/anthropics/anthropic-sdk-go/v2#WebFetchToolResultErrorBlockParam">WebFetchToolResultErrorBlockParam</a>
- <a href="https://pkg.go.dev/github.com/anthropics/anthropic-sdk-go/v2">anthropic</a>.<a href="https://pkg.go.dev/github.com/anthropics/anthropic-sdk-go/v2#WebFetchToolResultErrorCode">WebFetchToolResultErrorCode</a>
- <a href="https://pkg.go.dev/github.com/anthropics/anthropic-sdk-go/v2">anthropic</a>.<a href="https://pkg.go.dev/github.com/anthropics/anthropic-sdk-go/v2#WebFetchURLSourceAllParam">WebFetchURLSourceAllParam</a>
- <a href="https://pkg.go.dev/github.com/anthropics/anthropic-sdk-go/v2">anthropic</a>.<a href="https://pkg.go.dev/github.com/anthropics/anthropic-sdk-go/v2#WebFetchURLSourceExceptParam">WebFetchURLSourceExceptParam</a>
- <a href="https://pkg.go.dev/github.com/anthropics/anthropic-sdk-go/v2">anthropic</a>.<a href="https://pkg.go.dev/github.com/anthropics/anthropic-sdk-go/v2#WebFetchURLSourceNoneParam">WebFetchURLSourceNoneParam</a>
- <a href="https://pkg.go.dev/github.com/anthropics/anthropic-sdk-go/v2">anthropic</a>.<a href="https://pkg.go.dev/github.com/anthropics/anthropic-sdk-go/v2#WebFetchURLSourceOnlyParam">WebFetchURLSourceOnlyParam</a>
- <a href="https://pkg.go.dev/github.com/anthropics/anthropic-sdk-go/v2">anthropic</a>.<a href="https://pkg.go.dev/github.com/anthropics/anthropic-sdk-go/v2#WebFetchURLSourceToolReferenceParam">WebFetchURLSourceToolReferenceParam</a>
- <a href="https://pkg.go.dev/github.com/anthropics/anthropic-sdk-go/v2">anthropic</a>.<a href="https://pkg.go.dev/github.com/anthropics/anthropic-sdk-go/v2#WebFetchURLSourcesParam">WebFetchURLSourcesParam</a>
- <a href="https://pkg.go.dev/github.com/anthropics/anthropic-sdk-go/v2">anthropic</a>.<a href="https://pkg.go.dev/github.com/anthropics/anthropic-sdk-go/v2#WebSearchResultBlockParam">WebSearchResultBlockParam</a>
- <a href="https://pkg.go.dev/github.com/anthropics/anthropic-sdk-go/v2">anthropic</a>.<a href="https://pkg.go.dev/github.com/anthropics/anthropic-sdk-go/v2#WebSearchTool20250305Param">WebSearchTool20250305Param</a>
- <a href="https://pkg.go.dev/github.com/anthropics/anthropic-sdk-go/v2">anthropic</a>.<a href="https://pkg.go.dev/github.com/anthropics/anthropic-sdk-go/v2#WebSearchTool20260209Param">WebSearchTool20260209Param</a>
- <a href="https://pkg.go.dev/github.com/anthropics/anthropic-sdk-go/v2">anthropic</a>.<a href="https://pkg.go.dev/github.com/anthropics/anthropic-sdk-go/v2#WebSearchTool20260318Param">WebSearchTool20260318Param</a>
- <a href="https://pkg.go.dev/github.com/anthropics/anthropic-sdk-go/v2">anthropic</a>.<a href="https://pkg.go.dev/github.com/anthropics/anthropic-sdk-go/v2#WebSearchToolRequestErrorObjectParam">WebSearchToolRequestErrorObjectParam</a>
- <a href="https://pkg.go.dev/github.com/anthropics/anthropic-sdk-go/v2">anthropic</a>.<a href="https://pkg.go.dev/github.com/anthropics/anthropic-sdk-go/v2#WebSearchToolResultBlockParam">WebSearchToolResultBlockParam</a>
- <a href="https://pkg.go.dev/github.com/anthropics/anthropic-sdk-go/v2">anthropic</a>.<a href="https://pkg.go.dev/github.com/anthropics/anthropic-sdk-go/v2#WebSearchToolResultBlockParamContentUnion">WebSearchToolResultBlockParamContentUnion</a>
- <a href="https://pkg.go.dev/github.com/anthropics/anthropic-sdk-go/v2">anthropic</a>.<a href="https://pkg.go.dev/github.com/anthropics/anthropic-sdk-go/v2#WebSearchToolResultErrorCode">WebSearchToolResultErrorCode</a>

Response Types:

- <a href="https://pkg.go.dev/github.com/anthropics/anthropic-sdk-go/v2">anthropic</a>.<a href="https://pkg.go.dev/github.com/anthropics/anthropic-sdk-go/v2#AvailableToolsLimitExceededErrorDetails">AvailableToolsLimitExceededErrorDetails</a>
- <a href="https://pkg.go.dev/github.com/anthropics/anthropic-sdk-go/v2">anthropic</a>.<a href="https://pkg.go.dev/github.com/anthropics/anthropic-sdk-go/v2#Base64PDFSource">Base64PDFSource</a>
- <a href="https://pkg.go.dev/github.com/anthropics/anthropic-sdk-go/v2">anthropic</a>.<a href="https://pkg.go.dev/github.com/anthropics/anthropic-sdk-go/v2#BashCodeExecutionOutputBlock">BashCodeExecutionOutputBlock</a>
- <a href="https://pkg.go.dev/github.com/anthropics/anthropic-sdk-go/v2">anthropic</a>.<a href="https://pkg.go.dev/github.com/anthropics/anthropic-sdk-go/v2#BashCodeExecutionResultBlock">BashCodeExecutionResultBlock</a>
- <a href="https://pkg.go.dev/github.com/anthropics/anthropic-sdk-go/v2">anthropic</a>.<a href="https://pkg.go.dev/github.com/anthropics/anthropic-sdk-go/v2#BashCodeExecutionToolResultBlock">BashCodeExecutionToolResultBlock</a>
- <a href="https://pkg.go.dev/github.com/anthropics/anthropic-sdk-go/v2">anthropic</a>.<a href="https://pkg.go.dev/github.com/anthropics/anthropic-sdk-go/v2#BashCodeExecutionToolResultErrorCode">BashCodeExecutionToolResultErrorCode</a>
- <a href="https://pkg.go.dev/github.com/anthropics/anthropic-sdk-go/v2">anthropic</a>.<a href="https://pkg.go.dev/github.com/anthropics/anthropic-sdk-go/v2#BashCodeExecutionToolResultErrorObject">BashCodeExecutionToolResultErrorObject</a>
- <a href="https://pkg.go.dev/github.com/anthropics/anthropic-sdk-go/v2">anthropic</a>.<a href="https://pkg.go.dev/github.com/anthropics/anthropic-sdk-go/v2#BrowserClickTargetUnion">BrowserClickTargetUnion</a>
- <a href="https://pkg.go.dev/github.com/anthropics/anthropic-sdk-go/v2">anthropic</a>.<a href="https://pkg.go.dev/github.com/anthropics/anthropic-sdk-go/v2#BrowserCloseTabInput">BrowserCloseTabInput</a>
- <a href="https://pkg.go.dev/github.com/anthropics/anthropic-sdk-go/v2">anthropic</a>.<a href="https://pkg.go.dev/github.com/anthropics/anthropic-sdk-go/v2#BrowserCloseTabToolUseBlock">BrowserCloseTabToolUseBlock</a>
- <a href="https://pkg.go.dev/github.com/anthropics/anthropic-sdk-go/v2">anthropic</a>.<a href="https://pkg.go.dev/github.com/anthropics/anthropic-sdk-go/v2#BrowserCoordinateTarget">BrowserCoordinateTarget</a>
- <a href="https://pkg.go.dev/github.com/anthropics/anthropic-sdk-go/v2">anthropic</a>.<a href="https://pkg.go.dev/github.com/anthropics/anthropic-sdk-go/v2#BrowserDoubleClickInput">BrowserDoubleClickInput</a>
- <a href="https://pkg.go.dev/github.com/anthropics/anthropic-sdk-go/v2">anthropic</a>.<a href="https://pkg.go.dev/github.com/anthropics/anthropic-sdk-go/v2#BrowserDoubleClickToolUseBlock">BrowserDoubleClickToolUseBlock</a>
- <a href="https://pkg.go.dev/github.com/anthropics/anthropic-sdk-go/v2">anthropic</a>.<a href="https://pkg.go.dev/github.com/anthropics/anthropic-sdk-go/v2#BrowserFileUploadInput">BrowserFileUploadInput</a>
- <a href="https://pkg.go.dev/github.com/anthropics/anthropic-sdk-go/v2">anthropic</a>.<a href="https://pkg.go.dev/github.com/anthropics/anthropic-sdk-go/v2#BrowserFileUploadToolUseBlock">BrowserFileUploadToolUseBlock</a>
- <a href="https://pkg.go.dev/github.com/anthropics/anthropic-sdk-go/v2">anthropic</a>.<a href="https://pkg.go.dev/github.com/anthropics/anthropic-sdk-go/v2#BrowserFindInput">BrowserFindInput</a>
- <a href="https://pkg.go.dev/github.com/anthropics/anthropic-sdk-go/v2">anthropic</a>.<a href="https://pkg.go.dev/github.com/anthropics/anthropic-sdk-go/v2#BrowserFindToolUseBlock">BrowserFindToolUseBlock</a>
- <a href="https://pkg.go.dev/github.com/anthropics/anthropic-sdk-go/v2">anthropic</a>.<a href="https://pkg.go.dev/github.com/anthropics/anthropic-sdk-go/v2#BrowserFormInputInput">BrowserFormInputInput</a>
- <a href="https://pkg.go.dev/github.com/anthropics/anthropic-sdk-go/v2">anthropic</a>.<a href="https://pkg.go.dev/github.com/anthropics/anthropic-sdk-go/v2#BrowserFormInputToolUseBlock">BrowserFormInputToolUseBlock</a>
- <a href="https://pkg.go.dev/github.com/anthropics/anthropic-sdk-go/v2">anthropic</a>.<a href="https://pkg.go.dev/github.com/anthropics/anthropic-sdk-go/v2#BrowserFormInputValueUnion">BrowserFormInputValueUnion</a>
- <a href="https://pkg.go.dev/github.com/anthropics/anthropic-sdk-go/v2">anthropic</a>.<a href="https://pkg.go.dev/github.com/anthropics/anthropic-sdk-go/v2#BrowserGetPageTextInput">BrowserGetPageTextInput</a>
- <a href="https://pkg.go.dev/github.com/anthropics/anthropic-sdk-go/v2">anthropic</a>.<a href="https://pkg.go.dev/github.com/anthropics/anthropic-sdk-go/v2#BrowserGetPageTextToolUseBlock">BrowserGetPageTextToolUseBlock</a>
- <a href="https://pkg.go.dev/github.com/anthropics/anthropic-sdk-go/v2">anthropic</a>.<a href="https://pkg.go.dev/github.com/anthropics/anthropic-sdk-go/v2#BrowserHoldKeyInput">BrowserHoldKeyInput</a>
- <a href="https://pkg.go.dev/github.com/anthropics/anthropic-sdk-go/v2">anthropic</a>.<a href="https://pkg.go.dev/github.com/anthropics/anthropic-sdk-go/v2#BrowserHoldKeyToolUseBlock">BrowserHoldKeyToolUseBlock</a>
- <a href="https://pkg.go.dev/github.com/anthropics/anthropic-sdk-go/v2">anthropic</a>.<a href="https://pkg.go.dev/github.com/anthropics/anthropic-sdk-go/v2#BrowserHoverInput">BrowserHoverInput</a>
- <a href="https://pkg.go.dev/github.com/anthropics/anthropic-sdk-go/v2">anthropic</a>.<a href="https://pkg.go.dev/github.com/anthropics/anthropic-sdk-go/v2#BrowserHoverToolUseBlock">BrowserHoverToolUseBlock</a>
- <a href="https://pkg.go.dev/github.com/anthropics/anthropic-sdk-go/v2">anthropic</a>.<a href="https://pkg.go.dev/github.com/anthropics/anthropic-sdk-go/v2#BrowserJavascriptExecInput">BrowserJavascriptExecInput</a>
- <a href="https://pkg.go.dev/github.com/anthropics/anthropic-sdk-go/v2">anthropic</a>.<a href="https://pkg.go.dev/github.com/anthropics/anthropic-sdk-go/v2#BrowserJavascriptExecToolUseBlock">BrowserJavascriptExecToolUseBlock</a>
- <a href="https://pkg.go.dev/github.com/anthropics/anthropic-sdk-go/v2">anthropic</a>.<a href="https://pkg.go.dev/github.com/anthropics/anthropic-sdk-go/v2#BrowserKeyInput">BrowserKeyInput</a>
- <a href="https://pkg.go.dev/github.com/anthropics/anthropic-sdk-go/v2">anthropic</a>.<a href="https://pkg.go.dev/github.com/anthropics/anthropic-sdk-go/v2#BrowserKeyToolUseBlock">BrowserKeyToolUseBlock</a>
- <a href="https://pkg.go.dev/github.com/anthropics/anthropic-sdk-go/v2">anthropic</a>.<a href="https://pkg.go.dev/github.com/anthropics/anthropic-sdk-go/v2#BrowserLeftClickDragInput">BrowserLeftClickDragInput</a>
- <a href="https://pkg.go.dev/github.com/anthropics/anthropic-sdk-go/v2">anthropic</a>.<a href="https://pkg.go.dev/github.com/anthropics/anthropic-sdk-go/v2#BrowserLeftClickDragToolUseBlock">BrowserLeftClickDragToolUseBlock</a>
- <a href="https://pkg.go.dev/github.com/anthropics/anthropic-sdk-go/v2">anthropic</a>.<a href="https://pkg.go.dev/github.com/anthropics/anthropic-sdk-go/v2#BrowserLeftClickInput">BrowserLeftClickInput</a>
- <a href="https://pkg.go.dev/github.com/anthropics/anthropic-sdk-go/v2">anthropic</a>.<a href="https://pkg.go.dev/github.com/anthropics/anthropic-sdk-go/v2#BrowserLeftClickToolUseBlock">BrowserLeftClickToolUseBlock</a>
- <a href="https://pkg.go.dev/github.com/anthropics/anthropic-sdk-go/v2">anthropic</a>.<a href="https://pkg.go.dev/github.com/anthropics/anthropic-sdk-go/v2#BrowserLeftMouseDownInput">BrowserLeftMouseDownInput</a>
- <a href="https://pkg.go.dev/github.com/anthropics/anthropic-sdk-go/v2">anthropic</a>.<a href="https://pkg.go.dev/github.com/anthropics/anthropic-sdk-go/v2#BrowserLeftMouseDownToolUseBlock">BrowserLeftMouseDownToolUseBlock</a>
- <a href="https://pkg.go.dev/github.com/anthropics/anthropic-sdk-go/v2">anthropic</a>.<a href="https://pkg.go.dev/github.com/anthropics/anthropic-sdk-go/v2#BrowserLeftMouseUpInput">BrowserLeftMouseUpInput</a>
- <a href="https://pkg.go.dev/github.com/anthropics/anthropic-sdk-go/v2">anthropic</a>.<a href="https://pkg.go.dev/github.com/anthropics/anthropic-sdk-go/v2#BrowserLeftMouseUpToolUseBlock">BrowserLeftMouseUpToolUseBlock</a>
- <a href="https://pkg.go.dev/github.com/anthropics/anthropic-sdk-go/v2">anthropic</a>.<a href="https://pkg.go.dev/github.com/anthropics/anthropic-sdk-go/v2#BrowserListTabsInput">BrowserListTabsInput</a>
- <a href="https://pkg.go.dev/github.com/anthropics/anthropic-sdk-go/v2">anthropic</a>.<a href="https://pkg.go.dev/github.com/anthropics/anthropic-sdk-go/v2#BrowserListTabsToolUseBlock">BrowserListTabsToolUseBlock</a>
- <a href="https://pkg.go.dev/github.com/anthropics/anthropic-sdk-go/v2">anthropic</a>.<a href="https://pkg.go.dev/github.com/anthropics/anthropic-sdk-go/v2#BrowserMiddleClickInput">BrowserMiddleClickInput</a>
- <a href="https://pkg.go.dev/github.com/anthropics/anthropic-sdk-go/v2">anthropic</a>.<a href="https://pkg.go.dev/github.com/anthropics/anthropic-sdk-go/v2#BrowserMiddleClickToolUseBlock">BrowserMiddleClickToolUseBlock</a>
- <a href="https://pkg.go.dev/github.com/anthropics/anthropic-sdk-go/v2">anthropic</a>.<a href="https://pkg.go.dev/github.com/anthropics/anthropic-sdk-go/v2#BrowserMouseMoveInput">BrowserMouseMoveInput</a>
- <a href="https://pkg.go.dev/github.com/anthropics/anthropic-sdk-go/v2">anthropic</a>.<a href="https://pkg.go.dev/github.com/anthropics/anthropic-sdk-go/v2#BrowserMouseMoveToolUseBlock">BrowserMouseMoveToolUseBlock</a>
- <a href="https://pkg.go.dev/github.com/anthropics/anthropic-sdk-go/v2">anthropic</a>.<a href="https://pkg.go.dev/github.com/anthropics/anthropic-sdk-go/v2#BrowserNavigateInput">BrowserNavigateInput</a>
- <a href="https://pkg.go.dev/github.com/anthropics/anthropic-sdk-go/v2">anthropic</a>.<a href="https://pkg.go.dev/github.com/anthropics/anthropic-sdk-go/v2#BrowserNavigateToolUseBlock">BrowserNavigateToolUseBlock</a>
- <a href="https://pkg.go.dev/github.com/anthropics/anthropic-sdk-go/v2">anthropic</a>.<a href="https://pkg.go.dev/github.com/anthropics/anthropic-sdk-go/v2#BrowserNewTabInput">BrowserNewTabInput</a>
- <a href="https://pkg.go.dev/github.com/anthropics/anthropic-sdk-go/v2">anthropic</a>.<a href="https://pkg.go.dev/github.com/anthropics/anthropic-sdk-go/v2#BrowserNewTabToolUseBlock">BrowserNewTabToolUseBlock</a>
- <a href="https://pkg.go.dev/github.com/anthropics/anthropic-sdk-go/v2">anthropic</a>.<a href="https://pkg.go.dev/github.com/anthropics/anthropic-sdk-go/v2#BrowserReadConsoleInput">BrowserReadConsoleInput</a>
- <a href="https://pkg.go.dev/github.com/anthropics/anthropic-sdk-go/v2">anthropic</a>.<a href="https://pkg.go.dev/github.com/anthropics/anthropic-sdk-go/v2#BrowserReadConsoleToolUseBlock">BrowserReadConsoleToolUseBlock</a>
- <a href="https://pkg.go.dev/github.com/anthropics/anthropic-sdk-go/v2">anthropic</a>.<a href="https://pkg.go.dev/github.com/anthropics/anthropic-sdk-go/v2#BrowserReadNetworkInput">BrowserReadNetworkInput</a>
- <a href="https://pkg.go.dev/github.com/anthropics/anthropic-sdk-go/v2">anthropic</a>.<a href="https://pkg.go.dev/github.com/anthropics/anthropic-sdk-go/v2#BrowserReadNetworkToolUseBlock">BrowserReadNetworkToolUseBlock</a>
- <a href="https://pkg.go.dev/github.com/anthropics/anthropic-sdk-go/v2">anthropic</a>.<a href="https://pkg.go.dev/github.com/anthropics/anthropic-sdk-go/v2#BrowserReadPageFilter">BrowserReadPageFilter</a>
- <a href="https://pkg.go.dev/github.com/anthropics/anthropic-sdk-go/v2">anthropic</a>.<a href="https://pkg.go.dev/github.com/anthropics/anthropic-sdk-go/v2#BrowserReadPageInput">BrowserReadPageInput</a>
- <a href="https://pkg.go.dev/github.com/anthropics/anthropic-sdk-go/v2">anthropic</a>.<a href="https://pkg.go.dev/github.com/anthropics/anthropic-sdk-go/v2#BrowserReadPageToolUseBlock">BrowserReadPageToolUseBlock</a>
- <a href="https://pkg.go.dev/github.com/anthropics/anthropic-sdk-go/v2">anthropic</a>.<a href="https://pkg.go.dev/github.com/anthropics/anthropic-sdk-go/v2#BrowserRefTarget">BrowserRefTarget</a>
- <a href="https://pkg.go.dev/github.com/anthropics/anthropic-sdk-go/v2">anthropic</a>.<a href="https://pkg.go.dev/github.com/anthropics/anthropic-sdk-go/v2#BrowserRightClickInput">BrowserRightClickInput</a>
- <a href="https://pkg.go.dev/github.com/anthropics/anthropic-sdk-go/v2">anthropic</a>.<a href="https://pkg.go.dev/github.com/anthropics/anthropic-sdk-go/v2#BrowserRightClickToolUseBlock">BrowserRightClickToolUseBlock</a>
- <a href="https://pkg.go.dev/github.com/anthropics/anthropic-sdk-go/v2">anthropic</a>.<a href="https://pkg.go.dev/github.com/anthropics/anthropic-sdk-go/v2#BrowserScreenshotInput">BrowserScreenshotInput</a>
- <a href="https://pkg.go.dev/github.com/anthropics/anthropic-sdk-go/v2">anthropic</a>.<a href="https://pkg.go.dev/github.com/anthropics/anthropic-sdk-go/v2#BrowserScreenshotToolUseBlock">BrowserScreenshotToolUseBlock</a>
- <a href="https://pkg.go.dev/github.com/anthropics/anthropic-sdk-go/v2">anthropic</a>.<a href="https://pkg.go.dev/github.com/anthropics/anthropic-sdk-go/v2#BrowserScrollDirection">BrowserScrollDirection</a>
- <a href="https://pkg.go.dev/github.com/anthropics/anthropic-sdk-go/v2">anthropic</a>.<a href="https://pkg.go.dev/github.com/anthropics/anthropic-sdk-go/v2#BrowserScrollInput">BrowserScrollInput</a>
- <a href="https://pkg.go.dev/github.com/anthropics/anthropic-sdk-go/v2">anthropic</a>.<a href="https://pkg.go.dev/github.com/anthropics/anthropic-sdk-go/v2#BrowserScrollToInput">BrowserScrollToInput</a>
- <a href="https://pkg.go.dev/github.com/anthropics/anthropic-sdk-go/v2">anthropic</a>.<a href="https://pkg.go.dev/github.com/anthropics/anthropic-sdk-go/v2#BrowserScrollToToolUseBlock">BrowserScrollToToolUseBlock</a>
- <a href="https://pkg.go.dev/github.com/anthropics/anthropic-sdk-go/v2">anthropic</a>.<a href="https://pkg.go.dev/github.com/anthropics/anthropic-sdk-go/v2#BrowserScrollToolUseBlock">BrowserScrollToolUseBlock</a>
- <a href="https://pkg.go.dev/github.com/anthropics/anthropic-sdk-go/v2">anthropic</a>.<a href="https://pkg.go.dev/github.com/anthropics/anthropic-sdk-go/v2#BrowserSwitchTabInput">BrowserSwitchTabInput</a>
- <a href="https://pkg.go.dev/github.com/anthropics/anthropic-sdk-go/v2">anthropic</a>.<a href="https://pkg.go.dev/github.com/anthropics/anthropic-sdk-go/v2#BrowserSwitchTabToolUseBlock">BrowserSwitchTabToolUseBlock</a>
- <a href="https://pkg.go.dev/github.com/anthropics/anthropic-sdk-go/v2">anthropic</a>.<a href="https://pkg.go.dev/github.com/anthropics/anthropic-sdk-go/v2#BrowserToolUseBlockUnion">BrowserToolUseBlockUnion</a>
- <a href="https://pkg.go.dev/github.com/anthropics/anthropic-sdk-go/v2">anthropic</a>.<a href="https://pkg.go.dev/github.com/anthropics/anthropic-sdk-go/v2#BrowserTripleClickInput">BrowserTripleClickInput</a>
- <a href="https://pkg.go.dev/github.com/anthropics/anthropic-sdk-go/v2">anthropic</a>.<a href="https://pkg.go.dev/github.com/anthropics/anthropic-sdk-go/v2#BrowserTripleClickToolUseBlock">BrowserTripleClickToolUseBlock</a>
- <a href="https://pkg.go.dev/github.com/anthropics/anthropic-sdk-go/v2">anthropic</a>.<a href="https://pkg.go.dev/github.com/anthropics/anthropic-sdk-go/v2#BrowserTypeInput">BrowserTypeInput</a>
- <a href="https://pkg.go.dev/github.com/anthropics/anthropic-sdk-go/v2">anthropic</a>.<a href="https://pkg.go.dev/github.com/anthropics/anthropic-sdk-go/v2#BrowserTypeToolUseBlock">BrowserTypeToolUseBlock</a>
- <a href="https://pkg.go.dev/github.com/anthropics/anthropic-sdk-go/v2">anthropic</a>.<a href="https://pkg.go.dev/github.com/anthropics/anthropic-sdk-go/v2#BrowserWaitInput">BrowserWaitInput</a>
- <a href="https://pkg.go.dev/github.com/anthropics/anthropic-sdk-go/v2">anthropic</a>.<a href="https://pkg.go.dev/github.com/anthropics/anthropic-sdk-go/v2#BrowserWaitToolUseBlock">BrowserWaitToolUseBlock</a>
- <a href="https://pkg.go.dev/github.com/anthropics/anthropic-sdk-go/v2">anthropic</a>.<a href="https://pkg.go.dev/github.com/anthropics/anthropic-sdk-go/v2#BrowserZoomInput">BrowserZoomInput</a>
- <a href="https://pkg.go.dev/github.com/anthropics/anthropic-sdk-go/v2">anthropic</a>.<a href="https://pkg.go.dev/github.com/anthropics/anthropic-sdk-go/v2#BrowserZoomToolUseBlock">BrowserZoomToolUseBlock</a>
- <a href="https://pkg.go.dev/github.com/anthropics/anthropic-sdk-go/v2">anthropic</a>.<a href="https://pkg.go.dev/github.com/anthropics/anthropic-sdk-go/v2#CacheCreation">CacheCreation</a>
- <a href="https://pkg.go.dev/github.com/anthropics/anthropic-sdk-go/v2">anthropic</a>.<a href="https://pkg.go.dev/github.com/anthropics/anthropic-sdk-go/v2#CacheMissMessagesChanged">CacheMissMessagesChanged</a>
- <a href="https://pkg.go.dev/github.com/anthropics/anthropic-sdk-go/v2">anthropic</a>.<a href="https://pkg.go.dev/github.com/anthropics/anthropic-sdk-go/v2#CacheMissModelChanged">CacheMissModelChanged</a>
- <a href="https://pkg.go.dev/github.com/anthropics/anthropic-sdk-go/v2">anthropic</a>.<a href="https://pkg.go.dev/github.com/anthropics/anthropic-sdk-go/v2#CacheMissPreviousMessageNotFound">CacheMissPreviousMessageNotFound</a>
- <a href="https://pkg.go.dev/github.com/anthropics/anthropic-sdk-go/v2">anthropic</a>.<a href="https://pkg.go.dev/github.com/anthropics/anthropic-sdk-go/v2#CacheMissReasonUnion">CacheMissReasonUnion</a>
- <a href="https://pkg.go.dev/github.com/anthropics/anthropic-sdk-go/v2">anthropic</a>.<a href="https://pkg.go.dev/github.com/anthropics/anthropic-sdk-go/v2#CacheMissSystemChanged">CacheMissSystemChanged</a>
- <a href="https://pkg.go.dev/github.com/anthropics/anthropic-sdk-go/v2">anthropic</a>.<a href="https://pkg.go.dev/github.com/anthropics/anthropic-sdk-go/v2#CacheMissToolsChanged">CacheMissToolsChanged</a>
- <a href="https://pkg.go.dev/github.com/anthropics/anthropic-sdk-go/v2">anthropic</a>.<a href="https://pkg.go.dev/github.com/anthropics/anthropic-sdk-go/v2#CacheMissUnavailable">CacheMissUnavailable</a>
- <a href="https://pkg.go.dev/github.com/anthropics/anthropic-sdk-go/v2">anthropic</a>.<a href="https://pkg.go.dev/github.com/anthropics/anthropic-sdk-go/v2#CitationCharLocation">CitationCharLocation</a>
- <a href="https://pkg.go.dev/github.com/anthropics/anthropic-sdk-go/v2">anthropic</a>.<a href="https://pkg.go.dev/github.com/anthropics/anthropic-sdk-go/v2#CitationContentBlockLocation">CitationContentBlockLocation</a>
- <a href="https://pkg.go.dev/github.com/anthropics/anthropic-sdk-go/v2">anthropic</a>.<a href="https://pkg.go.dev/github.com/anthropics/anthropic-sdk-go/v2#CitationPageLocation">CitationPageLocation</a>
- <a href="https://pkg.go.dev/github.com/anthropics/anthropic-sdk-go/v2">anthropic</a>.<a href="https://pkg.go.dev/github.com/anthropics/anthropic-sdk-go/v2#CitationsConfig">CitationsConfig</a>
- <a href="https://pkg.go.dev/github.com/anthropics/anthropic-sdk-go/v2">anthropic</a>.<a href="https://pkg.go.dev/github.com/anthropics/anthropic-sdk-go/v2#CitationsDelta">CitationsDelta</a>
- <a href="https://pkg.go.dev/github.com/anthropics/anthropic-sdk-go/v2">anthropic</a>.<a href="https://pkg.go.dev/github.com/anthropics/anthropic-sdk-go/v2#CitationsSearchResultLocation">CitationsSearchResultLocation</a>
- <a href="https://pkg.go.dev/github.com/anthropics/anthropic-sdk-go/v2">anthropic</a>.<a href="https://pkg.go.dev/github.com/anthropics/anthropic-sdk-go/v2#CitationsWebSearchResultLocation">CitationsWebSearchResultLocation</a>
- <a href="https://pkg.go.dev/github.com/anthropics/anthropic-sdk-go/v2">anthropic</a>.<a href="https://pkg.go.dev/github.com/anthropics/anthropic-sdk-go/v2#CodeExecutionOutputBlock">CodeExecutionOutputBlock</a>
- <a href="https://pkg.go.dev/github.com/anthropics/anthropic-sdk-go/v2">anthropic</a>.<a href="https://pkg.go.dev/github.com/anthropics/anthropic-sdk-go/v2#CodeExecutionResultBlock">CodeExecutionResultBlock</a>
- <a href="https://pkg.go.dev/github.com/anthropics/anthropic-sdk-go/v2">anthropic</a>.<a href="https://pkg.go.dev/github.com/anthropics/anthropic-sdk-go/v2#CodeExecutionToolResultBlock">CodeExecutionToolResultBlock</a>
- <a href="https://pkg.go.dev/github.com/anthropics/anthropic-sdk-go/v2">anthropic</a>.<a href="https://pkg.go.dev/github.com/anthropics/anthropic-sdk-go/v2#CodeExecutionToolResultBlockContentUnion">CodeExecutionToolResultBlockContentUnion</a>
- <a href="https://pkg.go.dev/github.com/anthropics/anthropic-sdk-go/v2">anthropic</a>.<a href="https://pkg.go.dev/github.com/anthropics/anthropic-sdk-go/v2#CodeExecutionToolResultErrorCode">CodeExecutionToolResultErrorCode</a>
- <a href="https://pkg.go.dev/github.com/anthropics/anthropic-sdk-go/v2">anthropic</a>.<a href="https://pkg.go.dev/github.com/anthropics/anthropic-sdk-go/v2#CodeExecutionToolResultErrorObject">CodeExecutionToolResultErrorObject</a>
- <a href="https://pkg.go.dev/github.com/anthropics/anthropic-sdk-go/v2">anthropic</a>.<a href="https://pkg.go.dev/github.com/anthropics/anthropic-sdk-go/v2#CompactionBlockAmbiguousErrorDetails">CompactionBlockAmbiguousErrorDetails</a>
- <a href="https://pkg.go.dev/github.com/anthropics/anthropic-sdk-go/v2">anthropic</a>.<a href="https://pkg.go.dev/github.com/anthropics/anthropic-sdk-go/v2#CompactionBlockMisplacedErrorDetails">CompactionBlockMisplacedErrorDetails</a>
- <a href="https://pkg.go.dev/github.com/anthropics/anthropic-sdk-go/v2">anthropic</a>.<a href="https://pkg.go.dev/github.com/anthropics/anthropic-sdk-go/v2#CompactionContentMismatchErrorDetails">CompactionContentMismatchErrorDetails</a>
- <a href="https://pkg.go.dev/github.com/anthropics/anthropic-sdk-go/v2">anthropic</a>.<a href="https://pkg.go.dev/github.com/anthropics/anthropic-sdk-go/v2#CompactionIncompleteTurnErrorDetails">CompactionIncompleteTurnErrorDetails</a>
- <a href="https://pkg.go.dev/github.com/anthropics/anthropic-sdk-go/v2">anthropic</a>.<a href="https://pkg.go.dev/github.com/anthropics/anthropic-sdk-go/v2#CompactionNothingToSummarizeErrorDetails">CompactionNothingToSummarizeErrorDetails</a>
- <a href="https://pkg.go.dev/github.com/anthropics/anthropic-sdk-go/v2">anthropic</a>.<a href="https://pkg.go.dev/github.com/anthropics/anthropic-sdk-go/v2#CompactionSignatureInvalidErrorDetails">CompactionSignatureInvalidErrorDetails</a>
- <a href="https://pkg.go.dev/github.com/anthropics/anthropic-sdk-go/v2">anthropic</a>.<a href="https://pkg.go.dev/github.com/anthropics/anthropic-sdk-go/v2#CompactionTooManyToolReferencesErrorDetails">CompactionTooManyToolReferencesErrorDetails</a>
- <a href="https://pkg.go.dev/github.com/anthropics/anthropic-sdk-go/v2">anthropic</a>.<a href="https://pkg.go.dev/github.com/anthropics/anthropic-sdk-go/v2#CompactionToolChangesMismatchErrorDetails">CompactionToolChangesMismatchErrorDetails</a>
- <a href="https://pkg.go.dev/github.com/anthropics/anthropic-sdk-go/v2">anthropic</a>.<a href="https://pkg.go.dev/github.com/anthropics/anthropic-sdk-go/v2#CompactionUnavailableErrorDetails">CompactionUnavailableErrorDetails</a>
- <a href="https://pkg.go.dev/github.com/anthropics/anthropic-sdk-go/v2">anthropic</a>.<a href="https://pkg.go.dev/github.com/anthropics/anthropic-sdk-go/v2#ComputerCursorPositionInput">ComputerCursorPositionInput</a>
- <a href="https://pkg.go.dev/github.com/anthropics/anthropic-sdk-go/v2">anthropic</a>.<a href="https://pkg.go.dev/github.com/anthropics/anthropic-sdk-go/v2#ComputerCursorPositionToolUseBlock">ComputerCursorPositionToolUseBlock</a>
- <a href="https://pkg.go.dev/github.com/anthropics/anthropic-sdk-go/v2">anthropic</a>.<a href="https://pkg.go.dev/github.com/anthropics/anthropic-sdk-go/v2#ComputerDoubleClickInput">ComputerDoubleClickInput</a>
- <a href="https://pkg.go.dev/github.com/anthropics/anthropic-sdk-go/v2">anthropic</a>.<a href="https://pkg.go.dev/github.com/anthropics/anthropic-sdk-go/v2#ComputerDoubleClickToolUseBlock">ComputerDoubleClickToolUseBlock</a>
- <a href="https://pkg.go.dev/github.com/anthropics/anthropic-sdk-go/v2">anthropic</a>.<a href="https://pkg.go.dev/github.com/anthropics/anthropic-sdk-go/v2#ComputerHoldKeyInput">ComputerHoldKeyInput</a>
- <a href="https://pkg.go.dev/github.com/anthropics/anthropic-sdk-go/v2">anthropic</a>.<a href="https://pkg.go.dev/github.com/anthropics/anthropic-sdk-go/v2#ComputerHoldKeyToolUseBlock">ComputerHoldKeyToolUseBlock</a>
- <a href="https://pkg.go.dev/github.com/anthropics/anthropic-sdk-go/v2">anthropic</a>.<a href="https://pkg.go.dev/github.com/anthropics/anthropic-sdk-go/v2#ComputerKeyInput">ComputerKeyInput</a>
- <a href="https://pkg.go.dev/github.com/anthropics/anthropic-sdk-go/v2">anthropic</a>.<a href="https://pkg.go.dev/github.com/anthropics/anthropic-sdk-go/v2#ComputerKeyToolUseBlock">ComputerKeyToolUseBlock</a>
- <a href="https://pkg.go.dev/github.com/anthropics/anthropic-sdk-go/v2">anthropic</a>.<a href="https://pkg.go.dev/github.com/anthropics/anthropic-sdk-go/v2#ComputerLeftClickDragInput">ComputerLeftClickDragInput</a>
- <a href="https://pkg.go.dev/github.com/anthropics/anthropic-sdk-go/v2">anthropic</a>.<a href="https://pkg.go.dev/github.com/anthropics/anthropic-sdk-go/v2#ComputerLeftClickDragToolUseBlock">ComputerLeftClickDragToolUseBlock</a>
- <a href="https://pkg.go.dev/github.com/anthropics/anthropic-sdk-go/v2">anthropic</a>.<a href="https://pkg.go.dev/github.com/anthropics/anthropic-sdk-go/v2#ComputerLeftClickInput">ComputerLeftClickInput</a>
- <a href="https://pkg.go.dev/github.com/anthropics/anthropic-sdk-go/v2">anthropic</a>.<a href="https://pkg.go.dev/github.com/anthropics/anthropic-sdk-go/v2#ComputerLeftClickToolUseBlock">ComputerLeftClickToolUseBlock</a>
- <a href="https://pkg.go.dev/github.com/anthropics/anthropic-sdk-go/v2">anthropic</a>.<a href="https://pkg.go.dev/github.com/anthropics/anthropic-sdk-go/v2#ComputerLeftMouseDownInput">ComputerLeftMouseDownInput</a>
- <a href="https://pkg.go.dev/github.com/anthropics/anthropic-sdk-go/v2">anthropic</a>.<a href="https://pkg.go.dev/github.com/anthropics/anthropic-sdk-go/v2#ComputerLeftMouseDownToolUseBlock">ComputerLeftMouseDownToolUseBlock</a>
- <a href="https://pkg.go.dev/github.com/anthropics/anthropic-sdk-go/v2">anthropic</a>.<a href="https://pkg.go.dev/github.com/anthropics/anthropic-sdk-go/v2#ComputerLeftMouseUpInput">ComputerLeftMouseUpInput</a>
- <a href="https://pkg.go.dev/github.com/anthropics/anthropic-sdk-go/v2">anthropic</a>.<a href="https://pkg.go.dev/github.com/anthropics/anthropic-sdk-go/v2#ComputerLeftMouseUpToolUseBlock">ComputerLeftMouseUpToolUseBlock</a>
- <a href="https://pkg.go.dev/github.com/anthropics/anthropic-sdk-go/v2">anthropic</a>.<a href="https://pkg.go.dev/github.com/anthropics/anthropic-sdk-go/v2#ComputerMiddleClickInput">ComputerMiddleClickInput</a>
- <a href="https://pkg.go.dev/github.com/anthropics/anthropic-sdk-go/v2">anthropic</a>.<a href="https://pkg.go.dev/github.com/anthropics/anthropic-sdk-go/v2#ComputerMiddleClickToolUseBlock">ComputerMiddleClickToolUseBlock</a>
- <a href="https://pkg.go.dev/github.com/anthropics/anthropic-sdk-go/v2">anthropic</a>.<a href="https://pkg.go.dev/github.com/anthropics/anthropic-sdk-go/v2#ComputerMouseMoveInput">ComputerMouseMoveInput</a>
- <a href="https://pkg.go.dev/github.com/anthropics/anthropic-sdk-go/v2">anthropic</a>.<a href="https://pkg.go.dev/github.com/anthropics/anthropic-sdk-go/v2#ComputerMouseMoveToolUseBlock">ComputerMouseMoveToolUseBlock</a>
- <a href="https://pkg.go.dev/github.com/anthropics/anthropic-sdk-go/v2">anthropic</a>.<a href="https://pkg.go.dev/github.com/anthropics/anthropic-sdk-go/v2#ComputerRightClickInput">ComputerRightClickInput</a>
- <a href="https://pkg.go.dev/github.com/anthropics/anthropic-sdk-go/v2">anthropic</a>.<a href="https://pkg.go.dev/github.com/anthropics/anthropic-sdk-go/v2#ComputerRightClickToolUseBlock">ComputerRightClickToolUseBlock</a>
- <a href="https://pkg.go.dev/github.com/anthropics/anthropic-sdk-go/v2">anthropic</a>.<a href="https://pkg.go.dev/github.com/anthropics/anthropic-sdk-go/v2#ComputerScreenshotInput">ComputerScreenshotInput</a>
- <a href="https://pkg.go.dev/github.com/anthropics/anthropic-sdk-go/v2">anthropic</a>.<a href="https://pkg.go.dev/github.com/anthropics/anthropic-sdk-go/v2#ComputerScreenshotToolUseBlock">ComputerScreenshotToolUseBlock</a>
- <a href="https://pkg.go.dev/github.com/anthropics/anthropic-sdk-go/v2">anthropic</a>.<a href="https://pkg.go.dev/github.com/anthropics/anthropic-sdk-go/v2#ComputerScrollDirection">ComputerScrollDirection</a>
- <a href="https://pkg.go.dev/github.com/anthropics/anthropic-sdk-go/v2">anthropic</a>.<a href="https://pkg.go.dev/github.com/anthropics/anthropic-sdk-go/v2#ComputerScrollInput">ComputerScrollInput</a>
- <a href="https://pkg.go.dev/github.com/anthropics/anthropic-sdk-go/v2">anthropic</a>.<a href="https://pkg.go.dev/github.com/anthropics/anthropic-sdk-go/v2#ComputerScrollToolUseBlock">ComputerScrollToolUseBlock</a>
- <a href="https://pkg.go.dev/github.com/anthropics/anthropic-sdk-go/v2">anthropic</a>.<a href="https://pkg.go.dev/github.com/anthropics/anthropic-sdk-go/v2#ComputerToolUseBlockUnion">ComputerToolUseBlockUnion</a>
- <a href="https://pkg.go.dev/github.com/anthropics/anthropic-sdk-go/v2">anthropic</a>.<a href="https://pkg.go.dev/github.com/anthropics/anthropic-sdk-go/v2#ComputerTripleClickInput">ComputerTripleClickInput</a>
- <a href="https://pkg.go.dev/github.com/anthropics/anthropic-sdk-go/v2">anthropic</a>.<a href="https://pkg.go.dev/github.com/anthropics/anthropic-sdk-go/v2#ComputerTripleClickToolUseBlock">ComputerTripleClickToolUseBlock</a>
- <a href="https://pkg.go.dev/github.com/anthropics/anthropic-sdk-go/v2">anthropic</a>.<a href="https://pkg.go.dev/github.com/anthropics/anthropic-sdk-go/v2#ComputerTypeInput">ComputerTypeInput</a>
- <a href="https://pkg.go.dev/github.com/anthropics/anthropic-sdk-go/v2">anthropic</a>.<a href="https://pkg.go.dev/github.com/anthropics/anthropic-sdk-go/v2#ComputerTypeToolUseBlock">ComputerTypeToolUseBlock</a>
- <a href="https://pkg.go.dev/github.com/anthropics/anthropic-sdk-go/v2">anthropic</a>.<a href="https://pkg.go.dev/github.com/anthropics/anthropic-sdk-go/v2#ComputerWaitInput">ComputerWaitInput</a>
- <a href="https://pkg.go.dev/github.com/anthropics/anthropic-sdk-go/v2">anthropic</a>.<a href="https://pkg.go.dev/github.com/anthropics/anthropic-sdk-go/v2#ComputerWaitToolUseBlock">ComputerWaitToolUseBlock</a>
- <a href="https://pkg.go.dev/github.com/anthropics/anthropic-sdk-go/v2">anthropic</a>.<a href="https://pkg.go.dev/github.com/anthropics/anthropic-sdk-go/v2#ComputerZoomInput">ComputerZoomInput</a>
- <a href="https://pkg.go.dev/github.com/anthropics/anthropic-sdk-go/v2">anthropic</a>.<a href="https://pkg.go.dev/github.com/anthropics/anthropic-sdk-go/v2#ComputerZoomToolUseBlock">ComputerZoomToolUseBlock</a>
- <a href="https://pkg.go.dev/github.com/anthropics/anthropic-sdk-go/v2">anthropic</a>.<a href="https://pkg.go.dev/github.com/anthropics/anthropic-sdk-go/v2#Container">Container</a>
- <a href="https://pkg.go.dev/github.com/anthropics/anthropic-sdk-go/v2">anthropic</a>.<a href="https://pkg.go.dev/github.com/anthropics/anthropic-sdk-go/v2#ContainerSkill">ContainerSkill</a>
- <a href="https://pkg.go.dev/github.com/anthropics/anthropic-sdk-go/v2">anthropic</a>.<a href="https://pkg.go.dev/github.com/anthropics/anthropic-sdk-go/v2#ContainerUploadBlock">ContainerUploadBlock</a>
- <a href="https://pkg.go.dev/github.com/anthropics/anthropic-sdk-go/v2">anthropic</a>.<a href="https://pkg.go.dev/github.com/anthropics/anthropic-sdk-go/v2#ContentBlockUnion">ContentBlockUnion</a>
- <a href="https://pkg.go.dev/github.com/anthropics/anthropic-sdk-go/v2">anthropic</a>.<a href="https://pkg.go.dev/github.com/anthropics/anthropic-sdk-go/v2#Diagnostics">Diagnostics</a>
- <a href="https://pkg.go.dev/github.com/anthropics/anthropic-sdk-go/v2">anthropic</a>.<a href="https://pkg.go.dev/github.com/anthropics/anthropic-sdk-go/v2#DirectCaller">DirectCaller</a>
- <a href="https://pkg.go.dev/github.com/anthropics/anthropic-sdk-go/v2">anthropic</a>.<a href="https://pkg.go.dev/github.com/anthropics/anthropic-sdk-go/v2#DocumentBlock">DocumentBlock</a>
- <a href="https://pkg.go.dev/github.com/anthropics/anthropic-sdk-go/v2">anthropic</a>.<a href="https://pkg.go.dev/github.com/anthropics/anthropic-sdk-go/v2#DocumentTextLimitExceededErrorDetails">DocumentTextLimitExceededErrorDetails</a>
- <a href="https://pkg.go.dev/github.com/anthropics/anthropic-sdk-go/v2">anthropic</a>.<a href="https://pkg.go.dev/github.com/anthropics/anthropic-sdk-go/v2#EncryptedCodeExecutionResultBlock">EncryptedCodeExecutionResultBlock</a>
- <a href="https://pkg.go.dev/github.com/anthropics/anthropic-sdk-go/v2">anthropic</a>.<a href="https://pkg.go.dev/github.com/anthropics/anthropic-sdk-go/v2#ImageDimensionsTooLargeErrorDetails">ImageDimensionsTooLargeErrorDetails</a>
- <a href="https://pkg.go.dev/github.com/anthropics/anthropic-sdk-go/v2">anthropic</a>.<a href="https://pkg.go.dev/github.com/anthropics/anthropic-sdk-go/v2#InputJSONDelta">InputJSONDelta</a>
- <a href="https://pkg.go.dev/github.com/anthropics/anthropic-sdk-go/v2">anthropic</a>.<a href="https://pkg.go.dev/github.com/anthropics/anthropic-sdk-go/v2#MediaDownloadFailedErrorDetails">MediaDownloadFailedErrorDetails</a>
- <a href="https://pkg.go.dev/github.com/anthropics/anthropic-sdk-go/v2">anthropic</a>.<a href="https://pkg.go.dev/github.com/anthropics/anthropic-sdk-go/v2#MediaProcessingFailedErrorDetails">MediaProcessingFailedErrorDetails</a>
- <a href="https://pkg.go.dev/github.com/anthropics/anthropic-sdk-go/v2">anthropic</a>.<a href="https://pkg.go.dev/github.com/anthropics/anthropic-sdk-go/v2#Message">Message</a>
- <a href="https://pkg.go.dev/github.com/anthropics/anthropic-sdk-go/v2">anthropic</a>.<a href="https://pkg.go.dev/github.com/anthropics/anthropic-sdk-go/v2#MessageDeltaUsage">MessageDeltaUsage</a>
- <a href="https://pkg.go.dev/github.com/anthropics/anthropic-sdk-go/v2">anthropic</a>.<a href="https://pkg.go.dev/github.com/anthropics/anthropic-sdk-go/v2#MessageTokensCount">MessageTokensCount</a>
- <a href="https://pkg.go.dev/github.com/anthropics/anthropic-sdk-go/v2">anthropic</a>.<a href="https://pkg.go.dev/github.com/anthropics/anthropic-sdk-go/v2#Model">Model</a>
- <a href="https://pkg.go.dev/github.com/anthropics/anthropic-sdk-go/v2">anthropic</a>.<a href="https://pkg.go.dev/github.com/anthropics/anthropic-sdk-go/v2#OutputTokensDetails">OutputTokensDetails</a>
- <a href="https://pkg.go.dev/github.com/anthropics/anthropic-sdk-go/v2">anthropic</a>.<a href="https://pkg.go.dev/github.com/anthropics/anthropic-sdk-go/v2#PlainTextSource">PlainTextSource</a>
- <a href="https://pkg.go.dev/github.com/anthropics/anthropic-sdk-go/v2">anthropic</a>.<a href="https://pkg.go.dev/github.com/anthropics/anthropic-sdk-go/v2#RawContentBlockDeltaUnion">RawContentBlockDeltaUnion</a>
- <a href="https://pkg.go.dev/github.com/anthropics/anthropic-sdk-go/v2">anthropic</a>.<a href="https://pkg.go.dev/github.com/anthropics/anthropic-sdk-go/v2#ContentBlockDeltaEvent">ContentBlockDeltaEvent</a>
- <a href="https://pkg.go.dev/github.com/anthropics/anthropic-sdk-go/v2">anthropic</a>.<a href="https://pkg.go.dev/github.com/anthropics/anthropic-sdk-go/v2#ContentBlockStartEvent">ContentBlockStartEvent</a>
- <a href="https://pkg.go.dev/github.com/anthropics/anthropic-sdk-go/v2">anthropic</a>.<a href="https://pkg.go.dev/github.com/anthropics/anthropic-sdk-go/v2#ContentBlockStopEvent">ContentBlockStopEvent</a>
- <a href="https://pkg.go.dev/github.com/anthropics/anthropic-sdk-go/v2">anthropic</a>.<a href="https://pkg.go.dev/github.com/anthropics/anthropic-sdk-go/v2#MessageDeltaEvent">MessageDeltaEvent</a>
- <a href="https://pkg.go.dev/github.com/anthropics/anthropic-sdk-go/v2">anthropic</a>.<a href="https://pkg.go.dev/github.com/anthropics/anthropic-sdk-go/v2#MessageStartEvent">MessageStartEvent</a>
- <a href="https://pkg.go.dev/github.com/anthropics/anthropic-sdk-go/v2">anthropic</a>.<a href="https://pkg.go.dev/github.com/anthropics/anthropic-sdk-go/v2#MessageStopEvent">MessageStopEvent</a>
- <a href="https://pkg.go.dev/github.com/anthropics/anthropic-sdk-go/v2">anthropic</a>.<a href="https://pkg.go.dev/github.com/anthropics/anthropic-sdk-go/v2#MessageStreamEventUnion">MessageStreamEventUnion</a>
- <a href="https://pkg.go.dev/github.com/anthropics/anthropic-sdk-go/v2">anthropic</a>.<a href="https://pkg.go.dev/github.com/anthropics/anthropic-sdk-go/v2#RedactedThinkingBlock">RedactedThinkingBlock</a>
- <a href="https://pkg.go.dev/github.com/anthropics/anthropic-sdk-go/v2">anthropic</a>.<a href="https://pkg.go.dev/github.com/anthropics/anthropic-sdk-go/v2#RefusalStopDetails">RefusalStopDetails</a>
- <a href="https://pkg.go.dev/github.com/anthropics/anthropic-sdk-go/v2">anthropic</a>.<a href="https://pkg.go.dev/github.com/anthropics/anthropic-sdk-go/v2#SchemaCompilationRateLimitExceededErrorDetails">SchemaCompilationRateLimitExceededErrorDetails</a>
- <a href="https://pkg.go.dev/github.com/anthropics/anthropic-sdk-go/v2">anthropic</a>.<a href="https://pkg.go.dev/github.com/anthropics/anthropic-sdk-go/v2#ServerToolCaller">ServerToolCaller</a>
- <a href="https://pkg.go.dev/github.com/anthropics/anthropic-sdk-go/v2">anthropic</a>.<a href="https://pkg.go.dev/github.com/anthropics/anthropic-sdk-go/v2#ServerToolCaller20260120">ServerToolCaller20260120</a>
- <a href="https://pkg.go.dev/github.com/anthropics/anthropic-sdk-go/v2">anthropic</a>.<a href="https://pkg.go.dev/github.com/anthropics/anthropic-sdk-go/v2#ServerToolUsage">ServerToolUsage</a>
- <a href="https://pkg.go.dev/github.com/anthropics/anthropic-sdk-go/v2">anthropic</a>.<a href="https://pkg.go.dev/github.com/anthropics/anthropic-sdk-go/v2#ServerToolUseBlock">ServerToolUseBlock</a>
- <a href="https://pkg.go.dev/github.com/anthropics/anthropic-sdk-go/v2">anthropic</a>.<a href="https://pkg.go.dev/github.com/anthropics/anthropic-sdk-go/v2#SignatureDelta">SignatureDelta</a>
- <a href="https://pkg.go.dev/github.com/anthropics/anthropic-sdk-go/v2">anthropic</a>.<a href="https://pkg.go.dev/github.com/anthropics/anthropic-sdk-go/v2#StopReason">StopReason</a>
- <a href="https://pkg.go.dev/github.com/anthropics/anthropic-sdk-go/v2">anthropic</a>.<a href="https://pkg.go.dev/github.com/anthropics/anthropic-sdk-go/v2#TextBlock">TextBlock</a>
- <a href="https://pkg.go.dev/github.com/anthropics/anthropic-sdk-go/v2">anthropic</a>.<a href="https://pkg.go.dev/github.com/anthropics/anthropic-sdk-go/v2#TextCitationUnion">TextCitationUnion</a>
- <a href="https://pkg.go.dev/github.com/anthropics/anthropic-sdk-go/v2">anthropic</a>.<a href="https://pkg.go.dev/github.com/anthropics/anthropic-sdk-go/v2#TextDelta">TextDelta</a>
- <a href="https://pkg.go.dev/github.com/anthropics/anthropic-sdk-go/v2">anthropic</a>.<a href="https://pkg.go.dev/github.com/anthropics/anthropic-sdk-go/v2#TextEditorCodeExecutionCreateResultBlock">TextEditorCodeExecutionCreateResultBlock</a>
- <a href="https://pkg.go.dev/github.com/anthropics/anthropic-sdk-go/v2">anthropic</a>.<a href="https://pkg.go.dev/github.com/anthropics/anthropic-sdk-go/v2#TextEditorCodeExecutionStrReplaceResultBlock">TextEditorCodeExecutionStrReplaceResultBlock</a>
- <a href="https://pkg.go.dev/github.com/anthropics/anthropic-sdk-go/v2">anthropic</a>.<a href="https://pkg.go.dev/github.com/anthropics/anthropic-sdk-go/v2#TextEditorCodeExecutionToolResultBlock">TextEditorCodeExecutionToolResultBlock</a>
- <a href="https://pkg.go.dev/github.com/anthropics/anthropic-sdk-go/v2">anthropic</a>.<a href="https://pkg.go.dev/github.com/anthropics/anthropic-sdk-go/v2#TextEditorCodeExecutionToolResultErrorCode">TextEditorCodeExecutionToolResultErrorCode</a>
- <a href="https://pkg.go.dev/github.com/anthropics/anthropic-sdk-go/v2">anthropic</a>.<a href="https://pkg.go.dev/github.com/anthropics/anthropic-sdk-go/v2#TextEditorCodeExecutionToolResultErrorObject">TextEditorCodeExecutionToolResultErrorObject</a>
- <a href="https://pkg.go.dev/github.com/anthropics/anthropic-sdk-go/v2">anthropic</a>.<a href="https://pkg.go.dev/github.com/anthropics/anthropic-sdk-go/v2#TextEditorCodeExecutionViewResultBlock">TextEditorCodeExecutionViewResultBlock</a>
- <a href="https://pkg.go.dev/github.com/anthropics/anthropic-sdk-go/v2">anthropic</a>.<a href="https://pkg.go.dev/github.com/anthropics/anthropic-sdk-go/v2#ThinkingBlock">ThinkingBlock</a>
- <a href="https://pkg.go.dev/github.com/anthropics/anthropic-sdk-go/v2">anthropic</a>.<a href="https://pkg.go.dev/github.com/anthropics/anthropic-sdk-go/v2#ThinkingDelta">ThinkingDelta</a>
- <a href="https://pkg.go.dev/github.com/anthropics/anthropic-sdk-go/v2">anthropic</a>.<a href="https://pkg.go.dev/github.com/anthropics/anthropic-sdk-go/v2#ThreadAlreadyContinuedErrorDetails">ThreadAlreadyContinuedErrorDetails</a>
- <a href="https://pkg.go.dev/github.com/anthropics/anthropic-sdk-go/v2">anthropic</a>.<a href="https://pkg.go.dev/github.com/anthropics/anthropic-sdk-go/v2#ThreadContinueInFlightErrorDetails">ThreadContinueInFlightErrorDetails</a>
- <a href="https://pkg.go.dev/github.com/anthropics/anthropic-sdk-go/v2">anthropic</a>.<a href="https://pkg.go.dev/github.com/anthropics/anthropic-sdk-go/v2#ThreadFingerprintMismatchErrorDetails">ThreadFingerprintMismatchErrorDetails</a>
- <a href="https://pkg.go.dev/github.com/anthropics/anthropic-sdk-go/v2">anthropic</a>.<a href="https://pkg.go.dev/github.com/anthropics/anthropic-sdk-go/v2#ThreadNotFoundErrorDetails">ThreadNotFoundErrorDetails</a>
- <a href="https://pkg.go.dev/github.com/anthropics/anthropic-sdk-go/v2">anthropic</a>.<a href="https://pkg.go.dev/github.com/anthropics/anthropic-sdk-go/v2#ThreadUnsupportedFeatureName">ThreadUnsupportedFeatureName</a>
- <a href="https://pkg.go.dev/github.com/anthropics/anthropic-sdk-go/v2">anthropic</a>.<a href="https://pkg.go.dev/github.com/anthropics/anthropic-sdk-go/v2#ThreadUnsupportedRequestErrorDetails">ThreadUnsupportedRequestErrorDetails</a>
- <a href="https://pkg.go.dev/github.com/anthropics/anthropic-sdk-go/v2">anthropic</a>.<a href="https://pkg.go.dev/github.com/anthropics/anthropic-sdk-go/v2#ToolNameConflictErrorDetails">ToolNameConflictErrorDetails</a>
- <a href="https://pkg.go.dev/github.com/anthropics/anthropic-sdk-go/v2">anthropic</a>.<a href="https://pkg.go.dev/github.com/anthropics/anthropic-sdk-go/v2#ToolReferenceBlock">ToolReferenceBlock</a>
- <a href="https://pkg.go.dev/github.com/anthropics/anthropic-sdk-go/v2">anthropic</a>.<a href="https://pkg.go.dev/github.com/anthropics/anthropic-sdk-go/v2#ToolReferenceUnresolvedErrorDetails">ToolReferenceUnresolvedErrorDetails</a>
- <a href="https://pkg.go.dev/github.com/anthropics/anthropic-sdk-go/v2">anthropic</a>.<a href="https://pkg.go.dev/github.com/anthropics/anthropic-sdk-go/v2#ToolSearchToolResultBlock">ToolSearchToolResultBlock</a>
- <a href="https://pkg.go.dev/github.com/anthropics/anthropic-sdk-go/v2">anthropic</a>.<a href="https://pkg.go.dev/github.com/anthropics/anthropic-sdk-go/v2#ToolSearchToolResultErrorCode">ToolSearchToolResultErrorCode</a>
- <a href="https://pkg.go.dev/github.com/anthropics/anthropic-sdk-go/v2">anthropic</a>.<a href="https://pkg.go.dev/github.com/anthropics/anthropic-sdk-go/v2#ToolSearchToolResultErrorObject">ToolSearchToolResultErrorObject</a>
- <a href="https://pkg.go.dev/github.com/anthropics/anthropic-sdk-go/v2">anthropic</a>.<a href="https://pkg.go.dev/github.com/anthropics/anthropic-sdk-go/v2#ToolSearchToolSearchResultBlock">ToolSearchToolSearchResultBlock</a>
- <a href="https://pkg.go.dev/github.com/anthropics/anthropic-sdk-go/v2">anthropic</a>.<a href="https://pkg.go.dev/github.com/anthropics/anthropic-sdk-go/v2#ToolUseBlock">ToolUseBlock</a>
- <a href="https://pkg.go.dev/github.com/anthropics/anthropic-sdk-go/v2">anthropic</a>.<a href="https://pkg.go.dev/github.com/anthropics/anthropic-sdk-go/v2#ToolUseCallerUnion">ToolUseCallerUnion</a>
- <a href="https://pkg.go.dev/github.com/anthropics/anthropic-sdk-go/v2">anthropic</a>.<a href="https://pkg.go.dev/github.com/anthropics/anthropic-sdk-go/v2#ToolsetToolUseBlockUnion">ToolsetToolUseBlockUnion</a>
- <a href="https://pkg.go.dev/github.com/anthropics/anthropic-sdk-go/v2">anthropic</a>.<a href="https://pkg.go.dev/github.com/anthropics/anthropic-sdk-go/v2#Usage">Usage</a>
- <a href="https://pkg.go.dev/github.com/anthropics/anthropic-sdk-go/v2">anthropic</a>.<a href="https://pkg.go.dev/github.com/anthropics/anthropic-sdk-go/v2#WebFetchBlock">WebFetchBlock</a>
- <a href="https://pkg.go.dev/github.com/anthropics/anthropic-sdk-go/v2">anthropic</a>.<a href="https://pkg.go.dev/github.com/anthropics/anthropic-sdk-go/v2#WebFetchToolResultBlock">WebFetchToolResultBlock</a>
- <a href="https://pkg.go.dev/github.com/anthropics/anthropic-sdk-go/v2">anthropic</a>.<a href="https://pkg.go.dev/github.com/anthropics/anthropic-sdk-go/v2#WebFetchToolResultErrorBlock">WebFetchToolResultErrorBlock</a>
- <a href="https://pkg.go.dev/github.com/anthropics/anthropic-sdk-go/v2">anthropic</a>.<a href="https://pkg.go.dev/github.com/anthropics/anthropic-sdk-go/v2#WebFetchToolResultErrorCode">WebFetchToolResultErrorCode</a>
- <a href="https://pkg.go.dev/github.com/anthropics/anthropic-sdk-go/v2">anthropic</a>.<a href="https://pkg.go.dev/github.com/anthropics/anthropic-sdk-go/v2#WebSearchResultBlock">WebSearchResultBlock</a>
- <a href="https://pkg.go.dev/github.com/anthropics/anthropic-sdk-go/v2">anthropic</a>.<a href="https://pkg.go.dev/github.com/anthropics/anthropic-sdk-go/v2#WebSearchToolResultBlock">WebSearchToolResultBlock</a>
- <a href="https://pkg.go.dev/github.com/anthropics/anthropic-sdk-go/v2">anthropic</a>.<a href="https://pkg.go.dev/github.com/anthropics/anthropic-sdk-go/v2#WebSearchToolResultBlockContentUnion">WebSearchToolResultBlockContentUnion</a>
- <a href="https://pkg.go.dev/github.com/anthropics/anthropic-sdk-go/v2">anthropic</a>.<a href="https://pkg.go.dev/github.com/anthropics/anthropic-sdk-go/v2#WebSearchToolResultErrorCode">WebSearchToolResultErrorCode</a>
- <a href="https://pkg.go.dev/github.com/anthropics/anthropic-sdk-go/v2">anthropic</a>.<a href="https://pkg.go.dev/github.com/anthropics/anthropic-sdk-go/v2#WebSearchToolResultErrorObject">WebSearchToolResultErrorObject</a>
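
Types ending in `Union`, such as `ContentBlockUnion`, hold one of several variants. A minimal standard-library sketch of dispatching on such a value, assuming each block carries a `type` discriminator with values like `text` (`TextBlock`) and `tool_use` (`ToolUseBlock`). `contentBlock` and `summarize` are hypothetical stand-ins, not SDK identifiers, and the JSON field names are assumptions.

```go
package main

import (
	"encoding/json"
	"fmt"
	"strings"
)

// contentBlock is a hypothetical stand-in for ContentBlockUnion.
// Assumption: the JSON field names and "type" values match the wire format.
type contentBlock struct {
	Type string `json:"type"` // discriminator naming the variant
	Text string `json:"text"` // populated for text blocks
	Name string `json:"name"` // populated for tool_use blocks
}

// summarize (hypothetical helper) renders a JSON array of blocks as one line.
func summarize(raw []byte) (string, error) {
	var blocks []contentBlock
	if err := json.Unmarshal(raw, &blocks); err != nil {
		return "", fmt.Errorf("decode content: %w", err)
	}
	parts := make([]string, 0, len(blocks))
	for _, b := range blocks {
		switch b.Type {
		case "text":
			parts = append(parts, b.Text)
		case "tool_use":
			parts = append(parts, fmt.Sprintf("[tool call: %s]", b.Name))
		default:
			// Record unhandled variants by type instead of dropping them.
			parts = append(parts, fmt.Sprintf("[%s]", b.Type))
		}
	}
	return strings.Join(parts, " "), nil
}
```

The `default` branch keeps the code working when a response contains a variant it does not handle.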

Methods:

- <code title="post /v1/messages">client.Messages.<a href="https://pkg.go.dev/github.com/anthropics/anthropic-sdk-go/v2#MessageService.New">New</a>(ctx <a href="https://pkg.go.dev/context">context</a>.<a href="https://pkg.go.dev/context#Context">Context</a>, params <a href="https://pkg.go.dev/github.com/anthropics/anthropic-sdk-go/v2">anthropic</a>.<a href="https://pkg.go.dev/github.com/anthropics/anthropic-sdk-go/v2#MessageNewParams">MessageNewParams</a>) (\*<a href="https://pkg.go.dev/github.com/anthropics/anthropic-sdk-go/v2">anthropic</a>.<a href="https://pkg.go.dev/github.com/anthropics/anthropic-sdk-go/v2#Message">Message</a>, <a href="https://pkg.go.dev/builtin#error">error</a>)</code>
- <code title="post /v1/messages/count_tokens">client.Messages.<a href="https://pkg.go.dev/github.com/anthropics/anthropic-sdk-go/v2#MessageService.CountTokens">CountTokens</a>(ctx <a href="https://pkg.go.dev/context">context</a>.<a href="https://pkg.go.dev/context#Context">Context</a>, params <a href="https://pkg.go.dev/github.com/anthropics/anthropic-sdk-go/v2">anthropic</a>.<a href="https://pkg.go.dev/github.com/anthropics/anthropic-sdk-go/v2#MessageCountTokensParams">MessageCountTokensParams</a>) (\*<a href="https://pkg.go.dev/github.com/anthropics/anthropic-sdk-go/v2">anthropic</a>.<a href="https://pkg.go.dev/github.com/anthropics/anthropic-sdk-go/v2#MessageTokensCount">MessageTokensCount</a>, <a href="https://pkg.go.dev/builtin#error">error</a>)</code>
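
`CountTokens` maps to `POST /v1/messages/count_tokens`. A rough standard-library sketch of that exchange, not the SDK's implementation: the base URL, header names, and JSON field names are assumptions, and all three function names are hypothetical.

```go
package main

import (
	"bytes"
	"context"
	"encoding/json"
	"fmt"
	"io"
	"net/http"
)

// Assumption: base URL of the API. The path comes from the method listing.
const countTokensURL = "https://api.anthropic.com/v1/messages/count_tokens"

// newCountTokensRequest (hypothetical) builds a request for one user message.
func newCountTokensRequest(ctx context.Context, apiKey, model, text string) (*http.Request, error) {
	// Assumption: the body takes "model" and "messages" fields.
	body, err := json.Marshal(map[string]any{
		"model":    model,
		"messages": []map[string]string{{"role": "user", "content": text}},
	})
	if err != nil {
		return nil, err
	}
	req, err := http.NewRequestWithContext(ctx, http.MethodPost, countTokensURL, bytes.NewReader(body))
	if err != nil {
		return nil, err
	}
	// Assumption: header names.
	req.Header.Set("x-api-key", apiKey)
	req.Header.Set("anthropic-version", "2026-10-21")
	req.Header.Set("content-type", "application/json")
	return req, nil
}

// decodeTokenCount (hypothetical) reads the count from a response body,
// standing in for MessageTokensCount. Assumption: the field is "input_tokens".
func decodeTokenCount(r io.Reader) (int64, error) {
	var out struct {
		InputTokens int64 `json:"input_tokens"`
	}
	if err := json.NewDecoder(r).Decode(&out); err != nil {
		return 0, err
	}
	return out.InputTokens, nil
}

// countTokens (hypothetical) sends the request and returns the decoded count.
func countTokens(ctx context.Context, apiKey, model, text string) (int64, error) {
	req, err := newCountTokensRequest(ctx, apiKey, model, text)
	if err != nil {
		return 0, err
	}
	resp, err := http.DefaultClient.Do(req)
	if err != nil {
		return 0, err
	}
	defer resp.Body.Close()
	if resp.StatusCode != http.StatusOK {
		return 0, fmt.Errorf("count_tokens: unexpected status %s", resp.Status)
	}
	return decodeTokenCount(resp.Body)
}
```

Separating request building from decoding lets both halves be tested without network access.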

## Batches

Response Types:

- <a href="https://pkg.go.dev/github.com/anthropics/anthropic-sdk-go/v2">anthropic</a>.<a href="https://pkg.go.dev/github.com/anthropics/anthropic-sdk-go/v2#DeletedMessageBatch">DeletedMessageBatch</a>
- <a href="https://pkg.go.dev/github.com/anthropics/anthropic-sdk-go/v2">anthropic</a>.<a href="https://pkg.go.dev/github.com/anthropics/anthropic-sdk-go/v2#MessageBatch">MessageBatch</a>
- <a href="https://pkg.go.dev/github.com/anthropics/anthropic-sdk-go/v2">anthropic</a>.<a href="https://pkg.go.dev/github.com/anthropics/anthropic-sdk-go/v2#MessageBatchCanceledResult">MessageBatchCanceledResult</a>
- <a href="https://pkg.go.dev/github.com/anthropics/anthropic-sdk-go/v2">anthropic</a>.<a href="https://pkg.go.dev/github.com/anthropics/anthropic-sdk-go/v2#MessageBatchErroredResult">MessageBatchErroredResult</a>
- <a href="https://pkg.go.dev/github.com/anthropics/anthropic-sdk-go/v2">anthropic</a>.<a href="https://pkg.go.dev/github.com/anthropics/anthropic-sdk-go/v2#MessageBatchExpiredResult">MessageBatchExpiredResult</a>
- <a href="https://pkg.go.dev/github.com/anthropics/anthropic-sdk-go/v2">anthropic</a>.<a href="https://pkg.go.dev/github.com/anthropics/anthropic-sdk-go/v2#MessageBatchIndividualResponse">MessageBatchIndividualResponse</a>
- <a href="https://pkg.go.dev/github.com/anthropics/anthropic-sdk-go/v2">anthropic</a>.<a href="https://pkg.go.dev/github.com/anthropics/anthropic-sdk-go/v2#MessageBatchRequestCounts">MessageBatchRequestCounts</a>
- <a href="https://pkg.go.dev/github.com/anthropics/anthropic-sdk-go/v2">anthropic</a>.<a href="https://pkg.go.dev/github.com/anthropics/anthropic-sdk-go/v2#MessageBatchResultUnion">MessageBatchResultUnion</a>
- <a href="https://pkg.go.dev/github.com/anthropics/anthropic-sdk-go/v2">anthropic</a>.<a href="https://pkg.go.dev/github.com/anthropics/anthropic-sdk-go/v2#MessageBatchSucceededResult">MessageBatchSucceededResult</a>

Methods:

- <code title="post /v1/messages/batches">client.Messages.Batches.<a href="https://pkg.go.dev/github.com/anthropics/anthropic-sdk-go/v2#MessageBatchService.New">New</a>(ctx <a href="https://pkg.go.dev/context">context</a>.<a href="https://pkg.go.dev/context#Context">Context</a>, params <a href="https://pkg.go.dev/github.com/anthropics/anthropic-sdk-go/v2">anthropic</a>.<a href="https://pkg.go.dev/github.com/anthropics/anthropic-sdk-go/v2#MessageBatchNewParams">MessageBatchNewParams</a>) (\*<a href="https://pkg.go.dev/github.com/anthropics/anthropic-sdk-go/v2">anthropic</a>.<a href="https://pkg.go.dev/github.com/anthropics/anthropic-sdk-go/v2#MessageBatch">MessageBatch</a>, <a href="https://pkg.go.dev/builtin#error">error</a>)</code>
- <code title="get /v1/messages/batches/{message_batch_id}">client.Messages.Batches.<a href="https://pkg.go.dev/github.com/anthropics/anthropic-sdk-go/v2#MessageBatchService.Get">Get</a>(ctx <a href="https://pkg.go.dev/context">context</a>.<a href="https://pkg.go.dev/context#Context">Context</a>, messageBatchID <a href="https://pkg.go.dev/builtin#string">string</a>, query <a href="https://pkg.go.dev/github.com/anthropics/anthropic-sdk-go/v2">anthropic</a>.<a href="https://pkg.go.dev/github.com/anthropics/anthropic-sdk-go/v2#MessageBatchGetParams">MessageBatchGetParams</a>) (\*<a href="https://pkg.go.dev/github.com/anthropics/anthropic-sdk-go/v2">anthropic</a>.<a href="https://pkg.go.dev/github.com/anthropics/anthropic-sdk-go/v2#MessageBatch">MessageBatch</a>, <a href="https://pkg.go.dev/builtin#error">error</a>)</code>
- <code title="get /v1/messages/batches">client.Messages.Batches.<a href="https://pkg.go.dev/github.com/anthropics/anthropic-sdk-go/v2#MessageBatchService.List">List</a>(ctx <a href="https://pkg.go.dev/context">context</a>.<a href="https://pkg.go.dev/context#Context">Context</a>, params <a href="https://pkg.go.dev/github.com/anthropics/anthropic-sdk-go/v2">anthropic</a>.<a href="https://pkg.go.dev/github.com/anthropics/anthropic-sdk-go/v2#MessageBatchListParams">MessageBatchListParams</a>) (\*<a href="https://pkg.go.dev/github.com/anthropics/anthropic-sdk-go/v2/packages/pagination">pagination</a>.<a href="https://pkg.go.dev/github.com/anthropics/anthropic-sdk-go/v2/packages/pagination#Page">Page</a>[<a href="https://pkg.go.dev/github.com/anthropics/anthropic-sdk-go/v2">anthropic</a>.<a href="https://pkg.go.dev/github.com/anthropics/anthropic-sdk-go/v2#MessageBatch">MessageBatch</a>], <a href="https://pkg.go.dev/builtin#error">error</a>)</code>
- <code title="delete /v1/messages/batches/{message_batch_id}">client.Messages.Batches.<a href="https://pkg.go.dev/github.com/anthropics/anthropic-sdk-go/v2#MessageBatchService.Delete">Delete</a>(ctx <a href="https://pkg.go.dev/context">context</a>.<a href="https://pkg.go.dev/context#Context">Context</a>, messageBatchID <a href="https://pkg.go.dev/builtin#string">string</a>, body <a href="https://pkg.go.dev/github.com/anthropics/anthropic-sdk-go/v2">anthropic</a>.<a href="https://pkg.go.dev/github.com/anthropics/anthropic-sdk-go/v2#MessageBatchDeleteParams">MessageBatchDeleteParams</a>) (\*<a href="https://pkg.go.dev/github.com/anthropics/anthropic-sdk-go/v2">anthropic</a>.<a href="https://pkg.go.dev/github.com/anthropics/anthropic-sdk-go/v2#DeletedMessageBatch">DeletedMessageBatch</a>, <a href="https://pkg.go.dev/builtin#error">error</a>)</code>
- <code title="post /v1/messages/batches/{message_batch_id}/cancel">client.Messages.Batches.<a href="https://pkg.go.dev/github.com/anthropics/anthropic-sdk-go/v2#MessageBatchService.Cancel">Cancel</a>(ctx <a href="https://pkg.go.dev/context">context</a>.<a href="https://pkg.go.dev/context#Context">Context</a>, messageBatchID <a href="https://pkg.go.dev/builtin#string">string</a>, body <a href="https://pkg.go.dev/github.com/anthropics/anthropic-sdk-go/v2">anthropic</a>.<a href="https://pkg.go.dev/github.com/anthropics/anthropic-sdk-go/v2#MessageBatchCancelParams">MessageBatchCancelParams</a>) (\*<a href="https://pkg.go.dev/github.com/anthropics/anthropic-sdk-go/v2">anthropic</a>.<a href="https://pkg.go.dev/github.com/anthropics/anthropic-sdk-go/v2#MessageBatch">MessageBatch</a>, <a href="https://pkg.go.dev/builtin#error">error</a>)</code>
- <code title="get /v1/messages/batches/{message_batch_id}/results">client.Messages.Batches.<a href="https://pkg.go.dev/github.com/anthropics/anthropic-sdk-go/v2#MessageBatchService.ResultsStreaming">ResultsStreaming</a>(ctx <a href="https://pkg.go.dev/context">context</a>.<a href="https://pkg.go.dev/context#Context">Context</a>, messageBatchID <a href="https://pkg.go.dev/builtin#string">string</a>, query <a href="https://pkg.go.dev/github.com/anthropics/anthropic-sdk-go/v2">anthropic</a>.<a href="https://pkg.go.dev/github.com/anthropics/anthropic-sdk-go/v2#MessageBatchResultsParams">MessageBatchResultsParams</a>) \*<a href="https://pkg.go.dev/github.com/anthropics/anthropic-sdk-go/v2/packages/jsonl">jsonl</a>.<a href="https://pkg.go.dev/github.com/anthropics/anthropic-sdk-go/v2/packages/jsonl#Stream">Stream</a>[<a href="https://pkg.go.dev/github.com/anthropics/anthropic-sdk-go/v2">anthropic</a>.<a href="https://pkg.go.dev/github.com/anthropics/anthropic-sdk-go/v2#MessageBatchIndividualResponse">MessageBatchIndividualResponse</a>]</code>

# Models

Response Types:

- <a href="https://pkg.go.dev/github.com/anthropics/anthropic-sdk-go/v2">anthropic</a>.<a href="https://pkg.go.dev/github.com/anthropics/anthropic-sdk-go/v2#CapabilitySupport">CapabilitySupport</a>
- <a href="https://pkg.go.dev/github.com/anthropics/anthropic-sdk-go/v2">anthropic</a>.<a href="https://pkg.go.dev/github.com/anthropics/anthropic-sdk-go/v2#ContextManagementCapability">ContextManagementCapability</a>
- <a href="https://pkg.go.dev/github.com/anthropics/anthropic-sdk-go/v2">anthropic</a>.<a href="https://pkg.go.dev/github.com/anthropics/anthropic-sdk-go/v2#EffortCapability">EffortCapability</a>
- <a href="https://pkg.go.dev/github.com/anthropics/anthropic-sdk-go/v2">anthropic</a>.<a href="https://pkg.go.dev/github.com/anthropics/anthropic-sdk-go/v2#ModelCapabilities">ModelCapabilities</a>
- <a href="https://pkg.go.dev/github.com/anthropics/anthropic-sdk-go/v2">anthropic</a>.<a href="https://pkg.go.dev/github.com/anthropics/anthropic-sdk-go/v2#ModelInfo">ModelInfo</a>
- <a href="https://pkg.go.dev/github.com/anthropics/anthropic-sdk-go/v2">anthropic</a>.<a href="https://pkg.go.dev/github.com/anthropics/anthropic-sdk-go/v2#ModelLine">ModelLine</a>
- <a href="https://pkg.go.dev/github.com/anthropics/anthropic-sdk-go/v2">anthropic</a>.<a href="https://pkg.go.dev/github.com/anthropics/anthropic-sdk-go/v2#ServerToolsCapability">ServerToolsCapability</a>
- <a href="https://pkg.go.dev/github.com/anthropics/anthropic-sdk-go/v2">anthropic</a>.<a href="https://pkg.go.dev/github.com/anthropics/anthropic-sdk-go/v2#ThinkingCapability">ThinkingCapability</a>
- <a href="https://pkg.go.dev/github.com/anthropics/anthropic-sdk-go/v2">anthropic</a>.<a href="https://pkg.go.dev/github.com/anthropics/anthropic-sdk-go/v2#ThinkingTypes">ThinkingTypes</a>

Methods:

- <code title="get /v1/models/{model_id}">client.Models.<a href="https://pkg.go.dev/github.com/anthropics/anthropic-sdk-go/v2#ModelService.Get">Get</a>(ctx <a href="https://pkg.go.dev/context">context</a>.<a href="https://pkg.go.dev/context#Context">Context</a>, modelID <a href="https://pkg.go.dev/builtin#string">string</a>, query <a href="https://pkg.go.dev/github.com/anthropics/anthropic-sdk-go/v2">anthropic</a>.<a href="https://pkg.go.dev/github.com/anthropics/anthropic-sdk-go/v2#ModelGetParams">ModelGetParams</a>) (\*<a href="https://pkg.go.dev/github.com/anthropics/anthropic-sdk-go/v2">anthropic</a>.<a href="https://pkg.go.dev/github.com/anthropics/anthropic-sdk-go/v2#ModelInfo">ModelInfo</a>, <a href="https://pkg.go.dev/builtin#error">error</a>)</code>
- <code title="get /v1/models">client.Models.<a href="https://pkg.go.dev/github.com/anthropics/anthropic-sdk-go/v2#ModelService.List">List</a>(ctx <a href="https://pkg.go.dev/context">context</a>.<a href="https://pkg.go.dev/context#Context">Context</a>, params <a href="https://pkg.go.dev/github.com/anthropics/anthropic-sdk-go/v2">anthropic</a>.<a href="https://pkg.go.dev/github.com/anthropics/anthropic-sdk-go/v2#ModelListParams">ModelListParams</a>) (\*<a href="https://pkg.go.dev/github.com/anthropics/anthropic-sdk-go/v2/packages/pagination">pagination</a>.<a href="https://pkg.go.dev/github.com/anthropics/anthropic-sdk-go/v2/packages/pagination#Page">Page</a>[<a href="https://pkg.go.dev/github.com/anthropics/anthropic-sdk-go/v2">anthropic</a>.<a href="https://pkg.go.dev/github.com/anthropics/anthropic-sdk-go/v2#ModelInfo">ModelInfo</a>], <a href="https://pkg.go.dev/builtin#error">error</a>)</code>

# Files

Response Types:

- <a href="https://pkg.go.dev/github.com/anthropics/anthropic-sdk-go/v2">anthropic</a>.<a href="https://pkg.go.dev/github.com/anthropics/anthropic-sdk-go/v2#DeletedFile">DeletedFile</a>
- <a href="https://pkg.go.dev/github.com/anthropics/anthropic-sdk-go/v2">anthropic</a>.<a href="https://pkg.go.dev/github.com/anthropics/anthropic-sdk-go/v2#FileExpiredErrorDetails">FileExpiredErrorDetails</a>
- <a href="https://pkg.go.dev/github.com/anthropics/anthropic-sdk-go/v2">anthropic</a>.<a href="https://pkg.go.dev/github.com/anthropics/anthropic-sdk-go/v2#FileMetadata">FileMetadata</a>
- <a href="https://pkg.go.dev/github.com/anthropics/anthropic-sdk-go/v2">anthropic</a>.<a href="https://pkg.go.dev/github.com/anthropics/anthropic-sdk-go/v2#FileNotDownloadableErrorDetails">FileNotDownloadableErrorDetails</a>
- <a href="https://pkg.go.dev/github.com/anthropics/anthropic-sdk-go/v2">anthropic</a>.<a href="https://pkg.go.dev/github.com/anthropics/anthropic-sdk-go/v2#StorageQuotaExceededErrorDetails">StorageQuotaExceededErrorDetails</a>

Methods:

- <code title="get /v1/files">client.Files.<a href="https://pkg.go.dev/github.com/anthropics/anthropic-sdk-go/v2#FileService.List">List</a>(ctx <a href="https://pkg.go.dev/context">context</a>.<a href="https://pkg.go.dev/context#Context">Context</a>, params <a href="https://pkg.go.dev/github.com/anthropics/anthropic-sdk-go/v2">anthropic</a>.<a href="https://pkg.go.dev/github.com/anthropics/anthropic-sdk-go/v2#FileListParams">FileListParams</a>) (\*<a href="https://pkg.go.dev/github.com/anthropics/anthropic-sdk-go/v2/packages/pagination">pagination</a>.<a href="https://pkg.go.dev/github.com/anthropics/anthropic-sdk-go/v2/packages/pagination#PageCursor">PageCursor</a>[<a href="https://pkg.go.dev/github.com/anthropics/anthropic-sdk-go/v2">anthropic</a>.<a href="https://pkg.go.dev/github.com/anthropics/anthropic-sdk-go/v2#FileMetadata">FileMetadata</a>], <a href="https://pkg.go.dev/builtin#error">error</a>)</code>
- <code title="delete /v1/files/{file_id}">client.Files.<a href="https://pkg.go.dev/github.com/anthropics/anthropic-sdk-go/v2#FileService.Delete">Delete</a>(ctx <a href="https://pkg.go.dev/context">context</a>.<a href="https://pkg.go.dev/context#Context">Context</a>, fileID <a href="https://pkg.go.dev/builtin#string">string</a>, body <a href="https://pkg.go.dev/github.com/anthropics/anthropic-sdk-go/v2">anthropic</a>.<a href="https://pkg.go.dev/github.com/anthropics/anthropic-sdk-go/v2#FileDeleteParams">FileDeleteParams</a>) (\*<a href="https://pkg.go.dev/github.com/anthropics/anthropic-sdk-go/v2">anthropic</a>.<a href="https://pkg.go.dev/github.com/anthropics/anthropic-sdk-go/v2#DeletedFile">DeletedFile</a>, <a href="https://pkg.go.dev/builtin#error">error</a>)</code>
- <code title="get /v1/files/{file_id}/content">client.Files.<a href="https://pkg.go.dev/github.com/anthropics/anthropic-sdk-go/v2#FileService.Download">Download</a>(ctx <a href="https://pkg.go.dev/context">context</a>.<a href="https://pkg.go.dev/context#Context">Context</a>, fileID <a href="https://pkg.go.dev/builtin#string">string</a>, query <a href="https://pkg.go.dev/github.com/anthropics/anthropic-sdk-go/v2">anthropic</a>.<a href="https://pkg.go.dev/github.com/anthropics/anthropic-sdk-go/v2#FileDownloadParams">FileDownloadParams</a>) (\*<a href="https://pkg.go.dev/net/http">http</a>.<a href="https://pkg.go.dev/net/http#Response">Response</a>, <a href="https://pkg.go.dev/builtin#error">error</a>)</code>
- <code title="get /v1/files/{file_id}">client.Files.<a href="https://pkg.go.dev/github.com/anthropics/anthropic-sdk-go/v2#FileService.GetMetadata">GetMetadata</a>(ctx <a href="https://pkg.go.dev/context">context</a>.<a href="https://pkg.go.dev/context#Context">Context</a>, fileID <a href="https://pkg.go.dev/builtin#string">string</a>, query <a href="https://pkg.go.dev/github.com/anthropics/anthropic-sdk-go/v2">anthropic</a>.<a href="https://pkg.go.dev/github.com/anthropics/anthropic-sdk-go/v2#FileGetMetadataParams">FileGetMetadataParams</a>) (\*<a href="https://pkg.go.dev/github.com/anthropics/anthropic-sdk-go/v2">anthropic</a>.<a href="https://pkg.go.dev/github.com/anthropics/anthropic-sdk-go/v2#FileMetadata">FileMetadata</a>, <a href="https://pkg.go.dev/builtin#error">error</a>)</code>
- <code title="post /v1/files">client.Files.<a href="https://pkg.go.dev/github.com/anthropics/anthropic-sdk-go/v2#FileService.Upload">Upload</a>(ctx <a href="https://pkg.go.dev/context">context</a>.<a href="https://pkg.go.dev/context#Context">Context</a>, params <a href="https://pkg.go.dev/github.com/anthropics/anthropic-sdk-go/v2">anthropic</a>.<a href="https://pkg.go.dev/github.com/anthropics/anthropic-sdk-go/v2#FileUploadParams">FileUploadParams</a>) (\*<a href="https://pkg.go.dev/github.com/anthropics/anthropic-sdk-go/v2">anthropic</a>.<a href="https://pkg.go.dev/github.com/anthropics/anthropic-sdk-go/v2#FileMetadata">FileMetadata</a>, <a href="https://pkg.go.dev/builtin#error">error</a>)</code>

# Skills

Response Types:

- <a href="https://pkg.go.dev/github.com/anthropics/anthropic-sdk-go/v2">anthropic</a>.<a href="https://pkg.go.dev/github.com/anthropics/anthropic-sdk-go/v2#DeletedSkill">DeletedSkill</a>
- <a href="https://pkg.go.dev/github.com/anthropics/anthropic-sdk-go/v2">anthropic</a>.<a href="https://pkg.go.dev/github.com/anthropics/anthropic-sdk-go/v2#Skill">Skill</a>
- <a href="https://pkg.go.dev/github.com/anthropics/anthropic-sdk-go/v2">anthropic</a>.<a href="https://pkg.go.dev/github.com/anthropics/anthropic-sdk-go/v2#SkillReadBlockedUndecryptableErrorDetails">SkillReadBlockedUndecryptableErrorDetails</a>
- <a href="https://pkg.go.dev/github.com/anthropics/anthropic-sdk-go/v2">anthropic</a>.<a href="https://pkg.go.dev/github.com/anthropics/anthropic-sdk-go/v2#SkillSource">SkillSource</a>

Methods:

- <code title="post /v1/skills">client.Skills.<a href="https://pkg.go.dev/github.com/anthropics/anthropic-sdk-go/v2#SkillService.New">New</a>(ctx <a href="https://pkg.go.dev/context">context</a>.<a href="https://pkg.go.dev/context#Context">Context</a>, params <a href="https://pkg.go.dev/github.com/anthropics/anthropic-sdk-go/v2">anthropic</a>.<a href="https://pkg.go.dev/github.com/anthropics/anthropic-sdk-go/v2#SkillNewParams">SkillNewParams</a>) (\*<a href="https://pkg.go.dev/github.com/anthropics/anthropic-sdk-go/v2">anthropic</a>.<a href="https://pkg.go.dev/github.com/anthropics/anthropic-sdk-go/v2#Skill">Skill</a>, <a href="https://pkg.go.dev/builtin#error">error</a>)</code>
- <code title="get /v1/skills/{skill_id}">client.Skills.<a href="https://pkg.go.dev/github.com/anthropics/anthropic-sdk-go/v2#SkillService.Get">Get</a>(ctx <a href="https://pkg.go.dev/context">context</a>.<a href="https://pkg.go.dev/context#Context">Context</a>, skillID <a href="https://pkg.go.dev/builtin#string">string</a>, query <a href="https://pkg.go.dev/github.com/anthropics/anthropic-sdk-go/v2">anthropic</a>.<a href="https://pkg.go.dev/github.com/anthropics/anthropic-sdk-go/v2#SkillGetParams">SkillGetParams</a>) (\*<a href="https://pkg.go.dev/github.com/anthropics/anthropic-sdk-go/v2">anthropic</a>.<a href="https://pkg.go.dev/github.com/anthropics/anthropic-sdk-go/v2#Skill">Skill</a>, <a href="https://pkg.go.dev/builtin#error">error</a>)</code>
- <code title="get /v1/skills">client.Skills.<a href="https://pkg.go.dev/github.com/anthropics/anthropic-sdk-go/v2#SkillService.List">List</a>(ctx <a href="https://pkg.go.dev/context">context</a>.<a href="https://pkg.go.dev/context#Context">Context</a>, params <a href="https://pkg.go.dev/github.com/anthropics/anthropic-sdk-go/v2">anthropic</a>.<a href="https://pkg.go.dev/github.com/anthropics/anthropic-sdk-go/v2#SkillListParams">SkillListParams</a>) (\*<a href="https://pkg.go.dev/github.com/anthropics/anthropic-sdk-go/v2/packages/pagination">pagination</a>.<a href="https://pkg.go.dev/github.com/anthropics/anthropic-sdk-go/v2/packages/pagination#PageCursor">PageCursor</a>[<a href="https://pkg.go.dev/github.com/anthropics/anthropic-sdk-go/v2">anthropic</a>.<a href="https://pkg.go.dev/github.com/anthropics/anthropic-sdk-go/v2#Skill">Skill</a>], <a href="https://pkg.go.dev/builtin#error">error</a>)</code>
- <code title="delete /v1/skills/{skill_id}">client.Skills.<a href="https://pkg.go.dev/github.com/anthropics/anthropic-sdk-go/v2#SkillService.Delete">Delete</a>(ctx <a href="https://pkg.go.dev/context">context</a>.<a href="https://pkg.go.dev/context#Context">Context</a>, skillID <a href="https://pkg.go.dev/builtin#string">string</a>, body <a href="https://pkg.go.dev/github.com/anthropics/anthropic-sdk-go/v2">anthropic</a>.<a href="https://pkg.go.dev/github.com/anthropics/anthropic-sdk-go/v2#SkillDeleteParams">SkillDeleteParams</a>) (\*<a href="https://pkg.go.dev/github.com/anthropics/anthropic-sdk-go/v2">anthropic</a>.<a href="https://pkg.go.dev/github.com/anthropics/anthropic-sdk-go/v2#DeletedSkill">DeletedSkill</a>, <a href="https://pkg.go.dev/builtin#error">error</a>)</code>

## Versions

Response Types:

- <a href="https://pkg.go.dev/github.com/anthropics/anthropic-sdk-go/v2">anthropic</a>.<a href="https://pkg.go.dev/github.com/anthropics/anthropic-sdk-go/v2#DeletedSkillVersion">DeletedSkillVersion</a>
- <a href="https://pkg.go.dev/github.com/anthropics/anthropic-sdk-go/v2">anthropic</a>.<a href="https://pkg.go.dev/github.com/anthropics/anthropic-sdk-go/v2#SkillVersion">SkillVersion</a>

Methods:

- <code title="post /v1/skills/{skill_id}/versions">client.Skills.Versions.<a href="https://pkg.go.dev/github.com/anthropics/anthropic-sdk-go/v2#SkillVersionService.New">New</a>(ctx <a href="https://pkg.go.dev/context">context</a>.<a href="https://pkg.go.dev/context#Context">Context</a>, skillID <a href="https://pkg.go.dev/builtin#string">string</a>, params <a href="https://pkg.go.dev/github.com/anthropics/anthropic-sdk-go/v2">anthropic</a>.<a href="https://pkg.go.dev/github.com/anthropics/anthropic-sdk-go/v2#SkillVersionNewParams">SkillVersionNewParams</a>) (\*<a href="https://pkg.go.dev/github.com/anthropics/anthropic-sdk-go/v2">anthropic</a>.<a href="https://pkg.go.dev/github.com/anthropics/anthropic-sdk-go/v2#SkillVersion">SkillVersion</a>, <a href="https://pkg.go.dev/builtin#error">error</a>)</code>
- <code title="get /v1/skills/{skill_id}/versions/{version}">client.Skills.Versions.<a href="https://pkg.go.dev/github.com/anthropics/anthropic-sdk-go/v2#SkillVersionService.Get">Get</a>(ctx <a href="https://pkg.go.dev/context">context</a>.<a href="https://pkg.go.dev/context#Context">Context</a>, version <a href="https://pkg.go.dev/builtin#string">string</a>, params <a href="https://pkg.go.dev/github.com/anthropics/anthropic-sdk-go/v2">anthropic</a>.<a href="https://pkg.go.dev/github.com/anthropics/anthropic-sdk-go/v2#SkillVersionGetParams">SkillVersionGetParams</a>) (\*<a href="https://pkg.go.dev/github.com/anthropics/anthropic-sdk-go/v2">anthropic</a>.<a href="https://pkg.go.dev/github.com/anthropics/anthropic-sdk-go/v2#SkillVersion">SkillVersion</a>, <a href="https://pkg.go.dev/builtin#error">error</a>)</code>
- <code title="get /v1/skills/{skill_id}/versions">client.Skills.Versions.<a href="https://pkg.go.dev/github.com/anthropics/anthropic-sdk-go/v2#SkillVersionService.List">List</a>(ctx <a href="https://pkg.go.dev/context">context</a>.<a href="https://pkg.go.dev/context#Context">Context</a>, skillID <a href="https://pkg.go.dev/builtin#string">string</a>, params <a href="https://pkg.go.dev/github.com/anthropics/anthropic-sdk-go/v2">anthropic</a>.<a href="https://pkg.go.dev/github.com/anthropics/anthropic-sdk-go/v2#SkillVersionListParams">SkillVersionListParams</a>) (\*<a href="https://pkg.go.dev/github.com/anthropics/anthropic-sdk-go/v2/packages/pagination">pagination</a>.<a href="https://pkg.go.dev/github.com/anthropics/anthropic-sdk-go/v2/packages/pagination#PageCursor">PageCursor</a>[<a href="https://pkg.go.dev/github.com/anthropics/anthropic-sdk-go/v2">anthropic</a>.<a href="https://pkg.go.dev/github.com/anthropics/anthropic-sdk-go/v2#SkillVersion">SkillVersion</a>], <a href="https://pkg.go.dev/builtin#error">error</a>)</code>
- <code title="delete /v1/skills/{skill_id}/versions/{version}">client.Skills.Versions.<a href="https://pkg.go.dev/github.com/anthropics/anthropic-sdk-go/v2#SkillVersionService.Delete">Delete</a>(ctx <a href="https://pkg.go.dev/context">context</a>.<a href="https://pkg.go.dev/context#Context">Context</a>, version <a href="https://pkg.go.dev/builtin#string">string</a>, params <a href="https://pkg.go.dev/github.com/anthropics/anthropic-sdk-go/v2">anthropic</a>.<a href="https://pkg.go.dev/github.com/anthropics/anthropic-sdk-go/v2#SkillVersionDeleteParams">SkillVersionDeleteParams</a>) (\*<a href="https://pkg.go.dev/github.com/anthropics/anthropic-sdk-go/v2">anthropic</a>.<a href="https://pkg.go.dev/github.com/anthropics/anthropic-sdk-go/v2#DeletedSkillVersion">DeletedSkillVersion</a>, <a href="https://pkg.go.dev/builtin#error">error</a>)</code>
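
`Get` and `Delete` target `/v1/skills/{skill_id}/versions/{version}` but take only `version` as a positional argument, so the skill ID presumably travels in the params struct. This sketch shows how the two values would map onto the route; `versionParams`, its `SkillID` field, and `versionPath` are hypothetical stand-ins rather than SDK names.

```go
package main

import (
	"errors"
	"fmt"
	"net/url"
)

// versionParams is a hypothetical stand-in for SkillVersionGetParams or
// SkillVersionDeleteParams; the SkillID field name is an assumption.
type versionParams struct {
	SkillID string
}

// versionPath (hypothetical helper) fills in both path parameters,
// escaping each so it stays a single path segment.
func versionPath(version string, p versionParams) (string, error) {
	if p.SkillID == "" || version == "" {
		return "", errors.New("skill ID and version are both required")
	}
	return fmt.Sprintf("/v1/skills/%s/versions/%s",
		url.PathEscape(p.SkillID), url.PathEscape(version)), nil
}

func main() {
	// Placeholder identifiers for illustration.
	path, err := versionPath("1", versionParams{SkillID: "skill_123"})
	fmt.Println(path, err) // /v1/skills/skill_123/versions/1 <nil>
}
```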

# UserProfiles

Params Types:

- <a href="https://pkg.go.dev/github.com/anthropics/anthropic-sdk-go/v2">anthropic</a>.<a href="https://pkg.go.dev/github.com/anthropics/anthropic-sdk-go/v2#UserProfileAccessType">UserProfileAccessType</a>
- <a href="https://pkg.go.dev/github.com/anthropics/anthropic-sdk-go/v2">anthropic</a>.<a href="https://pkg.go.dev/github.com/anthropics/anthropic-sdk-go/v2#UserProfileEnforcementStatus">UserProfileEnforcementStatus</a>
- <a href="https://pkg.go.dev/github.com/anthropics/anthropic-sdk-go/v2">anthropic</a>.<a href="https://pkg.go.dev/github.com/anthropics/anthropic-sdk-go/v2#UserProfileExternalUserAccountStatus">UserProfileExternalUserAccountStatus</a>
- <a href="https://pkg.go.dev/github.com/anthropics/anthropic-sdk-go/v2">anthropic</a>.<a href="https://pkg.go.dev/github.com/anthropics/anthropic-sdk-go/v2#UserProfileExternalUserDetailsParams">UserProfileExternalUserDetailsParams</a>
- <a href="https://pkg.go.dev/github.com/anthropics/anthropic-sdk-go/v2">anthropic</a>.<a href="https://pkg.go.dev/github.com/anthropics/anthropic-sdk-go/v2#UserProfileExternalUserEntityType">UserProfileExternalUserEntityType</a>
- <a href="https://pkg.go.dev/github.com/anthropics/anthropic-sdk-go/v2">anthropic</a>.<a href="https://pkg.go.dev/github.com/anthropics/anthropic-sdk-go/v2#UserProfileListOrder">UserProfileListOrder</a>
- <a href="https://pkg.go.dev/github.com/anthropics/anthropic-sdk-go/v2">anthropic</a>.<a href="https://pkg.go.dev/github.com/anthropics/anthropic-sdk-go/v2#UserProfileListOrderBy">UserProfileListOrderBy</a>

Response Types:

- <a href="https://pkg.go.dev/github.com/anthropics/anthropic-sdk-go/v2">anthropic</a>.<a href="https://pkg.go.dev/github.com/anthropics/anthropic-sdk-go/v2#DeletedUserProfile">DeletedUserProfile</a>
- <a href="https://pkg.go.dev/github.com/anthropics/anthropic-sdk-go/v2">anthropic</a>.<a href="https://pkg.go.dev/github.com/anthropics/anthropic-sdk-go/v2#UserProfile">UserProfile</a>
- <a href="https://pkg.go.dev/github.com/anthropics/anthropic-sdk-go/v2">anthropic</a>.<a href="https://pkg.go.dev/github.com/anthropics/anthropic-sdk-go/v2#UserProfileAccessType">UserProfileAccessType</a>
- <a href="https://pkg.go.dev/github.com/anthropics/anthropic-sdk-go/v2">anthropic</a>.<a href="https://pkg.go.dev/github.com/anthropics/anthropic-sdk-go/v2#UserProfileBillingNotAuthorizedErrorDetails">UserProfileBillingNotAuthorizedErrorDetails</a>
- <a href="https://pkg.go.dev/github.com/anthropics/anthropic-sdk-go/v2">anthropic</a>.<a href="https://pkg.go.dev/github.com/anthropics/anthropic-sdk-go/v2#UserProfileCyberProgram">UserProfileCyberProgram</a>
- <a href="https://pkg.go.dev/github.com/anthropics/anthropic-sdk-go/v2">anthropic</a>.<a href="https://pkg.go.dev/github.com/anthropics/anthropic-sdk-go/v2#UserProfileCyberRequirements">UserProfileCyberRequirements</a>
- <a href="https://pkg.go.dev/github.com/anthropics/anthropic-sdk-go/v2">anthropic</a>.<a href="https://pkg.go.dev/github.com/anthropics/anthropic-sdk-go/v2#UserProfileCyberTier">UserProfileCyberTier</a>
- <a href="https://pkg.go.dev/github.com/anthropics/anthropic-sdk-go/v2">anthropic</a>.<a href="https://pkg.go.dev/github.com/anthropics/anthropic-sdk-go/v2#UserProfileEfsFeature">UserProfileEfsFeature</a>
- <a href="https://pkg.go.dev/github.com/anthropics/anthropic-sdk-go/v2">anthropic</a>.<a href="https://pkg.go.dev/github.com/anthropics/anthropic-sdk-go/v2#UserProfileEfsProgram">UserProfileEfsProgram</a>
- <a href="https://pkg.go.dev/github.com/anthropics/anthropic-sdk-go/v2">anthropic</a>.<a href="https://pkg.go.dev/github.com/anthropics/anthropic-sdk-go/v2#UserProfileEnforcementActionUnion">UserProfileEnforcementActionUnion</a>
- <a href="https://pkg.go.dev/github.com/anthropics/anthropic-sdk-go/v2">anthropic</a>.<a href="https://pkg.go.dev/github.com/anthropics/anthropic-sdk-go/v2#UserProfileEnforcementActionBan">UserProfileEnforcementActionBan</a>
- <a href="https://pkg.go.dev/github.com/anthropics/anthropic-sdk-go/v2">anthropic</a>.<a href="https://pkg.go.dev/github.com/anthropics/anthropic-sdk-go/v2#UserProfileEnforcementActionNextStep">UserProfileEnforcementActionNextStep</a>
- <a href="https://pkg.go.dev/github.com/anthropics/anthropic-sdk-go/v2">anthropic</a>.<a href="https://pkg.go.dev/github.com/anthropics/anthropic-sdk-go/v2#UserProfileEnforcementActionReason">UserProfileEnforcementActionReason</a>
- <a href="https://pkg.go.dev/github.com/anthropics/anthropic-sdk-go/v2">anthropic</a>.<a href="https://pkg.go.dev/github.com/anthropics/anthropic-sdk-go/v2#UserProfileEnforcementActionRestriction">UserProfileEnforcementActionRestriction</a>
- <a href="https://pkg.go.dev/github.com/anthropics/anthropic-sdk-go/v2">anthropic</a>.<a href="https://pkg.go.dev/github.com/anthropics/anthropic-sdk-go/v2#UserProfileEnforcementStatus">UserProfileEnforcementStatus</a>
- <a href="https://pkg.go.dev/github.com/anthropics/anthropic-sdk-go/v2">anthropic</a>.<a href="https://pkg.go.dev/github.com/anthropics/anthropic-sdk-go/v2#UserProfileExternalUserAccountStatus">UserProfileExternalUserAccountStatus</a>
- <a href="https://pkg.go.dev/github.com/anthropics/anthropic-sdk-go/v2">anthropic</a>.<a href="https://pkg.go.dev/github.com/anthropics/anthropic-sdk-go/v2#UserProfileExternalUserDetails">UserProfileExternalUserDetails</a>
- <a href="https://pkg.go.dev/github.com/anthropics/anthropic-sdk-go/v2">anthropic</a>.<a href="https://pkg.go.dev/github.com/anthropics/anthropic-sdk-go/v2#UserProfileExternalUserEntityType">UserProfileExternalUserEntityType</a>
- <a href="https://pkg.go.dev/github.com/anthropics/anthropic-sdk-go/v2">anthropic</a>.<a href="https://pkg.go.dev/github.com/anthropics/anthropic-sdk-go/v2#UserProfileNotBillableErrorDetails">UserProfileNotBillableErrorDetails</a>
- <a href="https://pkg.go.dev/github.com/anthropics/anthropic-sdk-go/v2">anthropic</a>.<a href="https://pkg.go.dev/github.com/anthropics/anthropic-sdk-go/v2#UserProfileNotFoundErrorDetails">UserProfileNotFoundErrorDetails</a>
- <a href="https://pkg.go.dev/github.com/anthropics/anthropic-sdk-go/v2">anthropic</a>.<a href="https://pkg.go.dev/github.com/anthropics/anthropic-sdk-go/v2#UserProfileProgramStatus">UserProfileProgramStatus</a>
- <a href="https://pkg.go.dev/github.com/anthropics/anthropic-sdk-go/v2">anthropic</a>.<a href="https://pkg.go.dev/github.com/anthropics/anthropic-sdk-go/v2#UserProfilePrograms">UserProfilePrograms</a>
- <a href="https://pkg.go.dev/github.com/anthropics/anthropic-sdk-go/v2">anthropic</a>.<a href="https://pkg.go.dev/github.com/anthropics/anthropic-sdk-go/v2#UserProfileRequiredErrorDetails">UserProfileRequiredErrorDetails</a>

Methods:

- <code title="post /v1/user_profiles">client.UserProfiles.<a href="https://pkg.go.dev/github.com/anthropics/anthropic-sdk-go/v2#UserProfileService.New">New</a>(ctx <a href="https://pkg.go.dev/context">context</a>.<a href="https://pkg.go.dev/context#Context">Context</a>, params <a href="https://pkg.go.dev/github.com/anthropics/anthropic-sdk-go/v2">anthropic</a>.<a href="https://pkg.go.dev/github.com/anthropics/anthropic-sdk-go/v2#UserProfileNewParams">UserProfileNewParams</a>) (\*<a href="https://pkg.go.dev/github.com/anthropics/anthropic-sdk-go/v2">anthropic</a>.<a href="https://pkg.go.dev/github.com/anthropics/anthropic-sdk-go/v2#UserProfile">UserProfile</a>, <a href="https://pkg.go.dev/builtin#error">error</a>)</code>
- <code title="get /v1/user_profiles/{user_profile_id}">client.UserProfiles.<a href="https://pkg.go.dev/github.com/anthropics/anthropic-sdk-go/v2#UserProfileService.Get">Get</a>(ctx <a href="https://pkg.go.dev/context">context</a>.<a href="https://pkg.go.dev/context#Context">Context</a>, userProfileID <a href="https://pkg.go.dev/builtin#string">string</a>, query <a href="https://pkg.go.dev/github.com/anthropics/anthropic-sdk-go/v2">anthropic</a>.<a href="https://pkg.go.dev/github.com/anthropics/anthropic-sdk-go/v2#UserProfileGetParams">UserProfileGetParams</a>) (\*<a href="https://pkg.go.dev/github.com/anthropics/anthropic-sdk-go/v2">anthropic</a>.<a href="https://pkg.go.dev/github.com/anthropics/anthropic-sdk-go/v2#UserProfile">UserProfile</a>, <a href="https://pkg.go.dev/builtin#error">error</a>)</code>
- <code title="post /v1/user_profiles/{user_profile_id}">client.UserProfiles.<a href="https://pkg.go.dev/github.com/anthropics/anthropic-sdk-go/v2#UserProfileService.Update">Update</a>(ctx <a href="https://pkg.go.dev/context">context</a>.<a href="https://pkg.go.dev/context#Context">Context</a>, userProfileID <a href="https://pkg.go.dev/builtin#string">string</a>, params <a href="https://pkg.go.dev/github.com/anthropics/anthropic-sdk-go/v2">anthropic</a>.<a href="https://pkg.go.dev/github.com/anthropics/anthropic-sdk-go/v2#UserProfileUpdateParams">UserProfileUpdateParams</a>) (\*<a href="https://pkg.go.dev/github.com/anthropics/anthropic-sdk-go/v2">anthropic</a>.<a href="https://pkg.go.dev/github.com/anthropics/anthropic-sdk-go/v2#UserProfile">UserProfile</a>, <a href="https://pkg.go.dev/builtin#error">error</a>)</code>
- <code title="get /v1/user_profiles">client.UserProfiles.<a href="https://pkg.go.dev/github.com/anthropics/anthropic-sdk-go/v2#UserProfileService.List">List</a>(ctx <a href="https://pkg.go.dev/context">context</a>.<a href="https://pkg.go.dev/context#Context">Context</a>, params <a href="https://pkg.go.dev/github.com/anthropics/anthropic-sdk-go/v2">anthropic</a>.<a href="https://pkg.go.dev/github.com/anthropics/anthropic-sdk-go/v2#UserProfileListParams">UserProfileListParams</a>) (\*<a href="https://pkg.go.dev/github.com/anthropics/anthropic-sdk-go/v2/packages/pagination">pagination</a>.<a href="https://pkg.go.dev/github.com/anthropics/anthropic-sdk-go/v2/packages/pagination#PageCursor">PageCursor</a>[<a href="https://pkg.go.dev/github.com/anthropics/anthropic-sdk-go/v2">anthropic</a>.<a href="https://pkg.go.dev/github.com/anthropics/anthropic-sdk-go/v2#UserProfile">UserProfile</a>], <a href="https://pkg.go.dev/builtin#error">error</a>)</code>
- <code title="delete /v1/user_profiles/{user_profile_id}">client.UserProfiles.<a href="https://pkg.go.dev/github.com/anthropics/anthropic-sdk-go/v2#UserProfileService.Delete">Delete</a>(ctx <a href="https://pkg.go.dev/context">context</a>.<a href="https://pkg.go.dev/context#Context">Context</a>, userProfileID <a href="https://pkg.go.dev/builtin#string">string</a>, body <a href="https://pkg.go.dev/github.com/anthropics/anthropic-sdk-go/v2">anthropic</a>.<a href="https://pkg.go.dev/github.com/anthropics/anthropic-sdk-go/v2#UserProfileDeleteParams">UserProfileDeleteParams</a>) (\*<a href="https://pkg.go.dev/github.com/anthropics/anthropic-sdk-go/v2">anthropic</a>.<a href="https://pkg.go.dev/github.com/anthropics/anthropic-sdk-go/v2#DeletedUserProfile">DeletedUserProfile</a>, <a href="https://pkg.go.dev/builtin#error">error</a>)</code>
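
The HTTP route behind each method appears only in its `title` attribute, so the minimal sketch below spells the five routes out. `userProfileRoute` and the ID `profile_123` are hypothetical and not part of the SDK; the verbs and paths come from the list above.

```go
package main

import (
	"fmt"
	"net/http"
	"net/url"
)

// userProfileRoute is a hypothetical helper (not an SDK function) that returns
// the HTTP verb and path listed for a UserProfiles method.
func userProfileRoute(op, userProfileID string) (method, path string, err error) {
	const collection = "/v1/user_profiles"
	// Escape the ID so it stays a single path segment.
	item := collection + "/" + url.PathEscape(userProfileID)
	switch op {
	case "New":
		return http.MethodPost, collection, nil
	case "List":
		return http.MethodGet, collection, nil
	case "Get":
		return http.MethodGet, item, nil
	case "Update":
		return http.MethodPost, item, nil // POST, not PUT or PATCH
	case "Delete":
		return http.MethodDelete, item, nil
	}
	return "", "", fmt.Errorf("unknown operation %q", op)
}

func main() {
	for _, op := range []string{"New", "Get", "Update", "List", "Delete"} {
		method, path, err := userProfileRoute(op, "profile_123") // hypothetical ID
		if err != nil {
			panic(err)
		}
		fmt.Println(op, method, path)
	}
}
```

`New` and `Update` both use `POST`; only the presence of the ID in the path distinguishes them.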

## ActionURLs

Params Types:

- <a href="https://pkg.go.dev/github.com/anthropics/anthropic-sdk-go/v2">anthropic</a>.<a href="https://pkg.go.dev/github.com/anthropics/anthropic-sdk-go/v2#UserProfileActionUnionParam">UserProfileActionUnionParam</a>
- <a href="https://pkg.go.dev/github.com/anthropics/anthropic-sdk-go/v2">anthropic</a>.<a href="https://pkg.go.dev/github.com/anthropics/anthropic-sdk-go/v2#UserProfileEnrollEndUserActionParam">UserProfileEnrollEndUserActionParam</a>

Response Types:

- <a href="https://pkg.go.dev/github.com/anthropics/anthropic-sdk-go/v2">anthropic</a>.<a href="https://pkg.go.dev/github.com/anthropics/anthropic-sdk-go/v2#UserProfileActionURL">UserProfileActionURL</a>

Methods:

- <code title="post /v1/user_profiles/{user_profile_id}/action_urls">client.UserProfiles.ActionURLs.<a href="https://pkg.go.dev/github.com/anthropics/anthropic-sdk-go/v2#UserProfileActionURLService.New">New</a>(ctx <a href="https://pkg.go.dev/context">context</a>.<a href="https://pkg.go.dev/context#Context">Context</a>, userProfileID <a href="https://pkg.go.dev/builtin#string">string</a>, params <a href="https://pkg.go.dev/github.com/anthropics/anthropic-sdk-go/v2">anthropic</a>.<a href="https://pkg.go.dev/github.com/anthropics/anthropic-sdk-go/v2#UserProfileActionURLNewParams">UserProfileActionURLNewParams</a>) (\*<a href="https://pkg.go.dev/github.com/anthropics/anthropic-sdk-go/v2">anthropic</a>.<a href="https://pkg.go.dev/github.com/anthropics/anthropic-sdk-go/v2#UserProfileActionURL">UserProfileActionURL</a>, <a href="https://pkg.go.dev/builtin#error">error</a>)</code>

# Organization

Response Types:

- <a href="https://pkg.go.dev/github.com/anthropics/anthropic-sdk-go/v2">anthropic</a>.<a href="https://pkg.go.dev/github.com/anthropics/anthropic-sdk-go/v2#APIKeyRequesterUnconfirmedErrorDetails">APIKeyRequesterUnconfirmedErrorDetails</a>
- <a href="https://pkg.go.dev/github.com/anthropics/anthropic-sdk-go/v2">anthropic</a>.<a href="https://pkg.go.dev/github.com/anthropics/anthropic-sdk-go/v2#ChangeOutcomeUnknownErrorDetails">ChangeOutcomeUnknownErrorDetails</a>
- <a href="https://pkg.go.dev/github.com/anthropics/anthropic-sdk-go/v2">anthropic</a>.<a href="https://pkg.go.dev/github.com/anthropics/anthropic-sdk-go/v2#ConcurrentMembershipChangeErrorDetails">ConcurrentMembershipChangeErrorDetails</a>
- <a href="https://pkg.go.dev/github.com/anthropics/anthropic-sdk-go/v2">anthropic</a>.<a href="https://pkg.go.dev/github.com/anthropics/anthropic-sdk-go/v2#OrgMemberLimitExceededErrorDetails">OrgMemberLimitExceededErrorDetails</a>
- <a href="https://pkg.go.dev/github.com/anthropics/anthropic-sdk-go/v2">anthropic</a>.<a href="https://pkg.go.dev/github.com/anthropics/anthropic-sdk-go/v2#OrganizationInfo">OrganizationInfo</a>
- <a href="https://pkg.go.dev/github.com/anthropics/anthropic-sdk-go/v2">anthropic</a>.<a href="https://pkg.go.dev/github.com/anthropics/anthropic-sdk-go/v2#OrganizationRole">OrganizationRole</a>
- <a href="https://pkg.go.dev/github.com/anthropics/anthropic-sdk-go/v2">anthropic</a>.<a href="https://pkg.go.dev/github.com/anthropics/anthropic-sdk-go/v2#RBACRoleNotFoundErrorDetails">RBACRoleNotFoundErrorDetails</a>

Methods:

- <code title="get /v1/organizations/me">client.Organization.<a href="https://pkg.go.dev/github.com/anthropics/anthropic-sdk-go/v2#OrganizationService.Get">Get</a>(ctx <a href="https://pkg.go.dev/context">context</a>.<a href="https://pkg.go.dev/context#Context">Context</a>) (\*<a href="https://pkg.go.dev/github.com/anthropics/anthropic-sdk-go/v2">anthropic</a>.<a href="https://pkg.go.dev/github.com/anthropics/anthropic-sdk-go/v2#OrganizationInfo">OrganizationInfo</a>, <a href="https://pkg.go.dev/builtin#error">error</a>)</code>

## APIKeys

Params Types:

- <a href="https://pkg.go.dev/github.com/anthropics/anthropic-sdk-go/v2">anthropic</a>.<a href="https://pkg.go.dev/github.com/anthropics/anthropic-sdk-go/v2#APIKeyType">APIKeyType</a>

Response Types:

- <a href="https://pkg.go.dev/github.com/anthropics/anthropic-sdk-go/v2">anthropic</a>.<a href="https://pkg.go.dev/github.com/anthropics/anthropic-sdk-go/v2#APIKey">APIKey</a>
- <a href="https://pkg.go.dev/github.com/anthropics/anthropic-sdk-go/v2">anthropic</a>.<a href="https://pkg.go.dev/github.com/anthropics/anthropic-sdk-go/v2#APIKeyCreatedBy">APIKeyCreatedBy</a>
- <a href="https://pkg.go.dev/github.com/anthropics/anthropic-sdk-go/v2">anthropic</a>.<a href="https://pkg.go.dev/github.com/anthropics/anthropic-sdk-go/v2#APIKeyOrganizationScope">APIKeyOrganizationScope</a>
- <a href="https://pkg.go.dev/github.com/anthropics/anthropic-sdk-go/v2">anthropic</a>.<a href="https://pkg.go.dev/github.com/anthropics/anthropic-sdk-go/v2#APIKeyServiceAccountActor">APIKeyServiceAccountActor</a>
- <a href="https://pkg.go.dev/github.com/anthropics/anthropic-sdk-go/v2">anthropic</a>.<a href="https://pkg.go.dev/github.com/anthropics/anthropic-sdk-go/v2#APIKeyType">APIKeyType</a>
- <a href="https://pkg.go.dev/github.com/anthropics/anthropic-sdk-go/v2">anthropic</a>.<a href="https://pkg.go.dev/github.com/anthropics/anthropic-sdk-go/v2#APIKeyUserActor">APIKeyUserActor</a>
- <a href="https://pkg.go.dev/github.com/anthropics/anthropic-sdk-go/v2">anthropic</a>.<a href="https://pkg.go.dev/github.com/anthropics/anthropic-sdk-go/v2#APIKeyWorkspaceScope">APIKeyWorkspaceScope</a>
- <a href="https://pkg.go.dev/github.com/anthropics/anthropic-sdk-go/v2">anthropic</a>.<a href="https://pkg.go.dev/github.com/anthropics/anthropic-sdk-go/v2#OrgAPIKeyLimitExceededErrorDetails">OrgAPIKeyLimitExceededErrorDetails</a>
- <a href="https://pkg.go.dev/github.com/anthropics/anthropic-sdk-go/v2">anthropic</a>.<a href="https://pkg.go.dev/github.com/anthropics/anthropic-sdk-go/v2#WorkspaceAPIKeyLimitExceededErrorDetails">WorkspaceAPIKeyLimitExceededErrorDetails</a>

Methods:

- <code title="get /v1/organizations/api_keys/{api_key_id}">client.Organization.APIKeys.<a href="https://pkg.go.dev/github.com/anthropics/anthropic-sdk-go/v2#OrganizationAPIKeyService.Get">Get</a>(ctx <a href="https://pkg.go.dev/context">context</a>.<a href="https://pkg.go.dev/context#Context">Context</a>, apiKeyID <a href="https://pkg.go.dev/builtin#string">string</a>) (\*<a href="https://pkg.go.dev/github.com/anthropics/anthropic-sdk-go/v2">anthropic</a>.<a href="https://pkg.go.dev/github.com/anthropics/anthropic-sdk-go/v2#APIKey">APIKey</a>, <a href="https://pkg.go.dev/builtin#error">error</a>)</code>
- <code title="post /v1/organizations/api_keys/{api_key_id}">client.Organization.APIKeys.<a href="https://pkg.go.dev/github.com/anthropics/anthropic-sdk-go/v2#OrganizationAPIKeyService.Update">Update</a>(ctx <a href="https://pkg.go.dev/context">context</a>.<a href="https://pkg.go.dev/context#Context">Context</a>, apiKeyID <a href="https://pkg.go.dev/builtin#string">string</a>, body <a href="https://pkg.go.dev/github.com/anthropics/anthropic-sdk-go/v2">anthropic</a>.<a href="https://pkg.go.dev/github.com/anthropics/anthropic-sdk-go/v2#OrganizationAPIKeyUpdateParams">OrganizationAPIKeyUpdateParams</a>) (\*<a href="https://pkg.go.dev/github.com/anthropics/anthropic-sdk-go/v2">anthropic</a>.<a href="https://pkg.go.dev/github.com/anthropics/anthropic-sdk-go/v2#APIKey">APIKey</a>, <a href="https://pkg.go.dev/builtin#error">error</a>)</code>
- <code title="get /v1/organizations/api_keys">client.Organization.APIKeys.<a href="https://pkg.go.dev/github.com/anthropics/anthropic-sdk-go/v2#OrganizationAPIKeyService.List">List</a>(ctx <a href="https://pkg.go.dev/context">context</a>.<a href="https://pkg.go.dev/context#Context">Context</a>, query <a href="https://pkg.go.dev/github.com/anthropics/anthropic-sdk-go/v2">anthropic</a>.<a href="https://pkg.go.dev/github.com/anthropics/anthropic-sdk-go/v2#OrganizationAPIKeyListParams">OrganizationAPIKeyListParams</a>) (\*<a href="https://pkg.go.dev/github.com/anthropics/anthropic-sdk-go/v2/packages/pagination">pagination</a>.<a href="https://pkg.go.dev/github.com/anthropics/anthropic-sdk-go/v2/packages/pagination#Page">Page</a>[<a href="https://pkg.go.dev/github.com/anthropics/anthropic-sdk-go/v2">anthropic</a>.<a href="https://pkg.go.dev/github.com/anthropics/anthropic-sdk-go/v2#APIKey">APIKey</a>], <a href="https://pkg.go.dev/builtin#error">error</a>)</code>

## ExternalKeys

Params Types:

- <a href="https://pkg.go.dev/github.com/anthropics/anthropic-sdk-go/v2">anthropic</a>.<a href="https://pkg.go.dev/github.com/anthropics/anthropic-sdk-go/v2#AWSExternalKeyConfigParam">AWSExternalKeyConfigParam</a>
- <a href="https://pkg.go.dev/github.com/anthropics/anthropic-sdk-go/v2">anthropic</a>.<a href="https://pkg.go.dev/github.com/anthropics/anthropic-sdk-go/v2#AzureExternalKeyConfigParam">AzureExternalKeyConfigParam</a>
- <a href="https://pkg.go.dev/github.com/anthropics/anthropic-sdk-go/v2">anthropic</a>.<a href="https://pkg.go.dev/github.com/anthropics/anthropic-sdk-go/v2#GCPExternalKeyConfigParam">GCPExternalKeyConfigParam</a>

Response Types:

- <a href="https://pkg.go.dev/github.com/anthropics/anthropic-sdk-go/v2">anthropic</a>.<a href="https://pkg.go.dev/github.com/anthropics/anthropic-sdk-go/v2#AWSExternalKeyConfig">AWSExternalKeyConfig</a>
- <a href="https://pkg.go.dev/github.com/anthropics/anthropic-sdk-go/v2">anthropic</a>.<a href="https://pkg.go.dev/github.com/anthropics/anthropic-sdk-go/v2#AzureExternalKeyConfig">AzureExternalKeyConfig</a>
- <a href="https://pkg.go.dev/github.com/anthropics/anthropic-sdk-go/v2">anthropic</a>.<a href="https://pkg.go.dev/github.com/anthropics/anthropic-sdk-go/v2#ExternalKey">ExternalKey</a>
- <a href="https://pkg.go.dev/github.com/anthropics/anthropic-sdk-go/v2">anthropic</a>.<a href="https://pkg.go.dev/github.com/anthropics/anthropic-sdk-go/v2#ExternalKeyAttachedAttachment">ExternalKeyAttachedAttachment</a>
- <a href="https://pkg.go.dev/github.com/anthropics/anthropic-sdk-go/v2">anthropic</a>.<a href="https://pkg.go.dev/github.com/anthropics/anthropic-sdk-go/v2#ExternalKeyChangedErrorDetails">ExternalKeyChangedErrorDetails</a>
- <a href="https://pkg.go.dev/github.com/anthropics/anthropic-sdk-go/v2">anthropic</a>.<a href="https://pkg.go.dev/github.com/anthropics/anthropic-sdk-go/v2#ExternalKeyInWorkspacePolicyErrorDetails">ExternalKeyInWorkspacePolicyErrorDetails</a>
- <a href="https://pkg.go.dev/github.com/anthropics/anthropic-sdk-go/v2">anthropic</a>.<a href="https://pkg.go.dev/github.com/anthropics/anthropic-sdk-go/v2#ExternalKeyUnattachedAttachment">ExternalKeyUnattachedAttachment</a>
- <a href="https://pkg.go.dev/github.com/anthropics/anthropic-sdk-go/v2">anthropic</a>.<a href="https://pkg.go.dev/github.com/anthropics/anthropic-sdk-go/v2#ExternalKeyValidationFailedErrorDetails">ExternalKeyValidationFailedErrorDetails</a>
- <a href="https://pkg.go.dev/github.com/anthropics/anthropic-sdk-go/v2">anthropic</a>.<a href="https://pkg.go.dev/github.com/anthropics/anthropic-sdk-go/v2#ExternalKeyValidationTimedOutErrorDetails">ExternalKeyValidationTimedOutErrorDetails</a>
- <a href="https://pkg.go.dev/github.com/anthropics/anthropic-sdk-go/v2">anthropic</a>.<a href="https://pkg.go.dev/github.com/anthropics/anthropic-sdk-go/v2#GCPExternalKeyConfig">GCPExternalKeyConfig</a>
- <a href="https://pkg.go.dev/github.com/anthropics/anthropic-sdk-go/v2">anthropic</a>.<a href="https://pkg.go.dev/github.com/anthropics/anthropic-sdk-go/v2#OrganizationExternalKeyDeleteResponse">OrganizationExternalKeyDeleteResponse</a>
- <a href="https://pkg.go.dev/github.com/anthropics/anthropic-sdk-go/v2">anthropic</a>.<a href="https://pkg.go.dev/github.com/anthropics/anthropic-sdk-go/v2#OrganizationExternalKeyValidateResponse">OrganizationExternalKeyValidateResponse</a>

Methods:

- <code title="post /v1/organizations/external_keys">client.Organization.ExternalKeys.<a href="https://pkg.go.dev/github.com/anthropics/anthropic-sdk-go/v2#OrganizationExternalKeyService.New">New</a>(ctx <a href="https://pkg.go.dev/context">context</a>.<a href="https://pkg.go.dev/context#Context">Context</a>, body <a href="https://pkg.go.dev/github.com/anthropics/anthropic-sdk-go/v2">anthropic</a>.<a href="https://pkg.go.dev/github.com/anthropics/anthropic-sdk-go/v2#OrganizationExternalKeyNewParams">OrganizationExternalKeyNewParams</a>) (\*<a href="https://pkg.go.dev/github.com/anthropics/anthropic-sdk-go/v2">anthropic</a>.<a href="https://pkg.go.dev/github.com/anthropics/anthropic-sdk-go/v2#ExternalKey">ExternalKey</a>, <a href="https://pkg.go.dev/builtin#error">error</a>)</code>
- <code title="get /v1/organizations/external_keys/{external_key_id}">client.Organization.ExternalKeys.<a href="https://pkg.go.dev/github.com/anthropics/anthropic-sdk-go/v2#OrganizationExternalKeyService.Get">Get</a>(ctx <a href="https://pkg.go.dev/context">context</a>.<a href="https://pkg.go.dev/context#Context">Context</a>, externalKeyID <a href="https://pkg.go.dev/builtin#string">string</a>) (\*<a href="https://pkg.go.dev/github.com/anthropics/anthropic-sdk-go/v2">anthropic</a>.<a href="https://pkg.go.dev/github.com/anthropics/anthropic-sdk-go/v2#ExternalKey">ExternalKey</a>, <a href="https://pkg.go.dev/builtin#error">error</a>)</code>
- <code title="post /v1/organizations/external_keys/{external_key_id}">client.Organization.ExternalKeys.<a href="https://pkg.go.dev/github.com/anthropics/anthropic-sdk-go/v2#OrganizationExternalKeyService.Update">Update</a>(ctx <a href="https://pkg.go.dev/context">context</a>.<a href="https://pkg.go.dev/context#Context">Context</a>, externalKeyID <a href="https://pkg.go.dev/builtin#string">string</a>, body <a href="https://pkg.go.dev/github.com/anthropics/anthropic-sdk-go/v2">anthropic</a>.<a href="https://pkg.go.dev/github.com/anthropics/anthropic-sdk-go/v2#OrganizationExternalKeyUpdateParams">OrganizationExternalKeyUpdateParams</a>) (\*<a href="https://pkg.go.dev/github.com/anthropics/anthropic-sdk-go/v2">anthropic</a>.<a href="https://pkg.go.dev/github.com/anthropics/anthropic-sdk-go/v2#ExternalKey">ExternalKey</a>, <a href="https://pkg.go.dev/builtin#error">error</a>)</code>
- <code title="get /v1/organizations/external_keys">client.Organization.ExternalKeys.<a href="https://pkg.go.dev/github.com/anthropics/anthropic-sdk-go/v2#OrganizationExternalKeyService.List">List</a>(ctx <a href="https://pkg.go.dev/context">context</a>.<a href="https://pkg.go.dev/context#Context">Context</a>, query <a href="https://pkg.go.dev/github.com/anthropics/anthropic-sdk-go/v2">anthropic</a>.<a href="https://pkg.go.dev/github.com/anthropics/anthropic-sdk-go/v2#OrganizationExternalKeyListParams">OrganizationExternalKeyListParams</a>) (\*<a href="https://pkg.go.dev/github.com/anthropics/anthropic-sdk-go/v2/packages/pagination">pagination</a>.<a href="https://pkg.go.dev/github.com/anthropics/anthropic-sdk-go/v2/packages/pagination#PageCursor">PageCursor</a>[<a href="https://pkg.go.dev/github.com/anthropics/anthropic-sdk-go/v2">anthropic</a>.<a href="https://pkg.go.dev/github.com/anthropics/anthropic-sdk-go/v2#ExternalKey">ExternalKey</a>], <a href="https://pkg.go.dev/builtin#error">error</a>)</code>
- <code title="delete /v1/organizations/external_keys/{external_key_id}">client.Organization.ExternalKeys.<a href="https://pkg.go.dev/github.com/anthropics/anthropic-sdk-go/v2#OrganizationExternalKeyService.Delete">Delete</a>(ctx <a href="https://pkg.go.dev/context">context</a>.<a href="https://pkg.go.dev/context#Context">Context</a>, externalKeyID <a href="https://pkg.go.dev/builtin#string">string</a>) (\*<a href="https://pkg.go.dev/github.com/anthropics/anthropic-sdk-go/v2">anthropic</a>.<a href="https://pkg.go.dev/github.com/anthropics/anthropic-sdk-go/v2#OrganizationExternalKeyDeleteResponse">OrganizationExternalKeyDeleteResponse</a>, <a href="https://pkg.go.dev/builtin#error">error</a>)</code>
- <code title="post /v1/organizations/external_keys/{external_key_id}/validate">client.Organization.ExternalKeys.<a href="https://pkg.go.dev/github.com/anthropics/anthropic-sdk-go/v2#OrganizationExternalKeyService.Validate">Validate</a>(ctx <a href="https://pkg.go.dev/context">context</a>.<a href="https://pkg.go.dev/context#Context">Context</a>, externalKeyID <a href="https://pkg.go.dev/builtin#string">string</a>) (\*<a href="https://pkg.go.dev/github.com/anthropics/anthropic-sdk-go/v2">anthropic</a>.<a href="https://pkg.go.dev/github.com/anthropics/anthropic-sdk-go/v2#OrganizationExternalKeyValidateResponse">OrganizationExternalKeyValidateResponse</a>, <a href="https://pkg.go.dev/builtin#error">error</a>)</code>

## Federation

### Issuers

Params Types:

- <a href="https://pkg.go.dev/github.com/anthropics/anthropic-sdk-go/v2">anthropic</a>.<a href="https://pkg.go.dev/github.com/anthropics/anthropic-sdk-go/v2#JWKSDiscoveryParam">JWKSDiscoveryParam</a>
- <a href="https://pkg.go.dev/github.com/anthropics/anthropic-sdk-go/v2">anthropic</a>.<a href="https://pkg.go.dev/github.com/anthropics/anthropic-sdk-go/v2#JWKSExplicitURLParam">JWKSExplicitURLParam</a>
- <a href="https://pkg.go.dev/github.com/anthropics/anthropic-sdk-go/v2">anthropic</a>.<a href="https://pkg.go.dev/github.com/anthropics/anthropic-sdk-go/v2#JWKSInlineParam">JWKSInlineParam</a>

Response Types:

- <a href="https://pkg.go.dev/github.com/anthropics/anthropic-sdk-go/v2">anthropic</a>.<a href="https://pkg.go.dev/github.com/anthropics/anthropic-sdk-go/v2#FederationIssuer">FederationIssuer</a>
- <a href="https://pkg.go.dev/github.com/anthropics/anthropic-sdk-go/v2">anthropic</a>.<a href="https://pkg.go.dev/github.com/anthropics/anthropic-sdk-go/v2#FederationIssuerPollStatus">FederationIssuerPollStatus</a>
- <a href="https://pkg.go.dev/github.com/anthropics/anthropic-sdk-go/v2">anthropic</a>.<a href="https://pkg.go.dev/github.com/anthropics/anthropic-sdk-go/v2#JWKSDiscovery">JWKSDiscovery</a>
- <a href="https://pkg.go.dev/github.com/anthropics/anthropic-sdk-go/v2">anthropic</a>.<a href="https://pkg.go.dev/github.com/anthropics/anthropic-sdk-go/v2#JWKSExplicitURL">JWKSExplicitURL</a>
- <a href="https://pkg.go.dev/github.com/anthropics/anthropic-sdk-go/v2">anthropic</a>.<a href="https://pkg.go.dev/github.com/anthropics/anthropic-sdk-go/v2#JWKSInline">JWKSInline</a>

Methods:

- <code title="post /v1/organizations/federation_issuers">client.Organization.Federation.Issuers.<a href="https://pkg.go.dev/github.com/anthropics/anthropic-sdk-go/v2#OrganizationFederationIssuerService.New">New</a>(ctx <a href="https://pkg.go.dev/context">context</a>.<a href="https://pkg.go.dev/context#Context">Context</a>, body <a href="https://pkg.go.dev/github.com/anthropics/anthropic-sdk-go/v2">anthropic</a>.<a href="https://pkg.go.dev/github.com/anthropics/anthropic-sdk-go/v2#OrganizationFederationIssuerNewParams">OrganizationFederationIssuerNewParams</a>) (\*<a href="https://pkg.go.dev/github.com/anthropics/anthropic-sdk-go/v2">anthropic</a>.<a href="https://pkg.go.dev/github.com/anthropics/anthropic-sdk-go/v2#FederationIssuer">FederationIssuer</a>, <a href="https://pkg.go.dev/builtin#error">error</a>)</code>
- <code title="get /v1/organizations/federation_issuers/{federation_issuer_id}">client.Organization.Federation.Issuers.<a href="https://pkg.go.dev/github.com/anthropics/anthropic-sdk-go/v2#OrganizationFederationIssuerService.Get">Get</a>(ctx <a href="https://pkg.go.dev/context">context</a>.<a href="https://pkg.go.dev/context#Context">Context</a>, federationIssuerID <a href="https://pkg.go.dev/builtin#string">string</a>) (\*<a href="https://pkg.go.dev/github.com/anthropics/anthropic-sdk-go/v2">anthropic</a>.<a href="https://pkg.go.dev/github.com/anthropics/anthropic-sdk-go/v2#FederationIssuer">FederationIssuer</a>, <a href="https://pkg.go.dev/builtin#error">error</a>)</code>
- <code title="post /v1/organizations/federation_issuers/{federation_issuer_id}">client.Organization.Federation.Issuers.<a href="https://pkg.go.dev/github.com/anthropics/anthropic-sdk-go/v2#OrganizationFederationIssuerService.Update">Update</a>(ctx <a href="https://pkg.go.dev/context">context</a>.<a href="https://pkg.go.dev/context#Context">Context</a>, federationIssuerID <a href="https://pkg.go.dev/builtin#string">string</a>, body <a href="https://pkg.go.dev/github.com/anthropics/anthropic-sdk-go/v2">anthropic</a>.<a href="https://pkg.go.dev/github.com/anthropics/anthropic-sdk-go/v2#OrganizationFederationIssuerUpdateParams">OrganizationFederationIssuerUpdateParams</a>) (\*<a href="https://pkg.go.dev/github.com/anthropics/anthropic-sdk-go/v2">anthropic</a>.<a href="https://pkg.go.dev/github.com/anthropics/anthropic-sdk-go/v2#FederationIssuer">FederationIssuer</a>, <a href="https://pkg.go.dev/builtin#error">error</a>)</code>
- <code title="get /v1/organizations/federation_issuers">client.Organization.Federation.Issuers.<a href="https://pkg.go.dev/github.com/anthropics/anthropic-sdk-go/v2#OrganizationFederationIssuerService.List">List</a>(ctx <a href="https://pkg.go.dev/context">context</a>.<a href="https://pkg.go.dev/context#Context">Context</a>, query <a href="https://pkg.go.dev/github.com/anthropics/anthropic-sdk-go/v2">anthropic</a>.<a href="https://pkg.go.dev/github.com/anthropics/anthropic-sdk-go/v2#OrganizationFederationIssuerListParams">OrganizationFederationIssuerListParams</a>) (\*<a href="https://pkg.go.dev/github.com/anthropics/anthropic-sdk-go/v2/packages/pagination">pagination</a>.<a href="https://pkg.go.dev/github.com/anthropics/anthropic-sdk-go/v2/packages/pagination#PageCursor">PageCursor</a>[<a href="https://pkg.go.dev/github.com/anthropics/anthropic-sdk-go/v2">anthropic</a>.<a href="https://pkg.go.dev/github.com/anthropics/anthropic-sdk-go/v2#FederationIssuer">FederationIssuer</a>], <a href="https://pkg.go.dev/builtin#error">error</a>)</code>
- <code title="post /v1/organizations/federation_issuers/{federation_issuer_id}/archive">client.Organization.Federation.Issuers.<a href="https://pkg.go.dev/github.com/anthropics/anthropic-sdk-go/v2#OrganizationFederationIssuerService.Archive">Archive</a>(ctx <a href="https://pkg.go.dev/context">context</a>.<a href="https://pkg.go.dev/context#Context">Context</a>, federationIssuerID <a href="https://pkg.go.dev/builtin#string">string</a>) (\*<a href="https://pkg.go.dev/github.com/anthropics/anthropic-sdk-go/v2">anthropic</a>.<a href="https://pkg.go.dev/github.com/anthropics/anthropic-sdk-go/v2#FederationIssuer">FederationIssuer</a>, <a href="https://pkg.go.dev/builtin#error">error</a>)</code>

### Rules

Params Types:

- <a href="https://pkg.go.dev/github.com/anthropics/anthropic-sdk-go/v2">anthropic</a>.<a href="https://pkg.go.dev/github.com/anthropics/anthropic-sdk-go/v2#FederationRuleMatchParam">FederationRuleMatchParam</a>
- <a href="https://pkg.go.dev/github.com/anthropics/anthropic-sdk-go/v2">anthropic</a>.<a href="https://pkg.go.dev/github.com/anthropics/anthropic-sdk-go/v2#ServiceAccountTargetParam">ServiceAccountTargetParam</a>

Response Types:

- <a href="https://pkg.go.dev/github.com/anthropics/anthropic-sdk-go/v2">anthropic</a>.<a href="https://pkg.go.dev/github.com/anthropics/anthropic-sdk-go/v2#FederationRule">FederationRule</a>
- <a href="https://pkg.go.dev/github.com/anthropics/anthropic-sdk-go/v2">anthropic</a>.<a href="https://pkg.go.dev/github.com/anthropics/anthropic-sdk-go/v2#FederationRuleMatch">FederationRuleMatch</a>
- <a href="https://pkg.go.dev/github.com/anthropics/anthropic-sdk-go/v2">anthropic</a>.<a href="https://pkg.go.dev/github.com/anthropics/anthropic-sdk-go/v2#FederationRuleWorkspace">FederationRuleWorkspace</a>
- <a href="https://pkg.go.dev/github.com/anthropics/anthropic-sdk-go/v2">anthropic</a>.<a href="https://pkg.go.dev/github.com/anthropics/anthropic-sdk-go/v2#ServiceAccountTarget">ServiceAccountTarget</a>

Methods:

- <code title="post /v1/organizations/federation_rules">client.Organization.Federation.Rules.<a href="https://pkg.go.dev/github.com/anthropics/anthropic-sdk-go/v2#OrganizationFederationRuleService.New">New</a>(ctx <a href="https://pkg.go.dev/context">context</a>.<a href="https://pkg.go.dev/context#Context">Context</a>, body <a href="https://pkg.go.dev/github.com/anthropics/anthropic-sdk-go/v2">anthropic</a>.<a href="https://pkg.go.dev/github.com/anthropics/anthropic-sdk-go/v2#OrganizationFederationRuleNewParams">OrganizationFederationRuleNewParams</a>) (\*<a href="https://pkg.go.dev/github.com/anthropics/anthropic-sdk-go/v2">anthropic</a>.<a href="https://pkg.go.dev/github.com/anthropics/anthropic-sdk-go/v2#FederationRule">FederationRule</a>, <a href="https://pkg.go.dev/builtin#error">error</a>)</code>
- <code title="get /v1/organizations/federation_rules/{federation_rule_id}">client.Organization.Federation.Rules.<a href="https://pkg.go.dev/github.com/anthropics/anthropic-sdk-go/v2#OrganizationFederationRuleService.Get">Get</a>(ctx <a href="https://pkg.go.dev/context">context</a>.<a href="https://pkg.go.dev/context#Context">Context</a>, federationRuleID <a href="https://pkg.go.dev/builtin#string">string</a>) (\*<a href="https://pkg.go.dev/github.com/anthropics/anthropic-sdk-go/v2">anthropic</a>.<a href="https://pkg.go.dev/github.com/anthropics/anthropic-sdk-go/v2#FederationRule">FederationRule</a>, <a href="https://pkg.go.dev/builtin#error">error</a>)</code>
- <code title="post /v1/organizations/federation_rules/{federation_rule_id}">client.Organization.Federation.Rules.<a href="https://pkg.go.dev/github.com/anthropics/anthropic-sdk-go/v2#OrganizationFederationRuleService.Update">Update</a>(ctx <a href="https://pkg.go.dev/context">context</a>.<a href="https://pkg.go.dev/context#Context">Context</a>, federationRuleID <a href="https://pkg.go.dev/builtin#string">string</a>, body <a href="https://pkg.go.dev/github.com/anthropics/anthropic-sdk-go/v2">anthropic</a>.<a href="https://pkg.go.dev/github.com/anthropics/anthropic-sdk-go/v2#OrganizationFederationRuleUpdateParams">OrganizationFederationRuleUpdateParams</a>) (\*<a href="https://pkg.go.dev/github.com/anthropics/anthropic-sdk-go/v2">anthropic</a>.<a href="https://pkg.go.dev/github.com/anthropics/anthropic-sdk-go/v2#FederationRule">FederationRule</a>, <a href="https://pkg.go.dev/builtin#error">error</a>)</code>
- <code title="get /v1/organizations/federation_rules">client.Organization.Federation.Rules.<a href="https://pkg.go.dev/github.com/anthropics/anthropic-sdk-go/v2#OrganizationFederationRuleService.List">List</a>(ctx <a href="https://pkg.go.dev/context">context</a>.<a href="https://pkg.go.dev/context#Context">Context</a>, query <a href="https://pkg.go.dev/github.com/anthropics/anthropic-sdk-go/v2">anthropic</a>.<a href="https://pkg.go.dev/github.com/anthropics/anthropic-sdk-go/v2#OrganizationFederationRuleListParams">OrganizationFederationRuleListParams</a>) (\*<a href="https://pkg.go.dev/github.com/anthropics/anthropic-sdk-go/v2/packages/pagination">pagination</a>.<a href="https://pkg.go.dev/github.com/anthropics/anthropic-sdk-go/v2/packages/pagination#PageCursor">PageCursor</a>[<a href="https://pkg.go.dev/github.com/anthropics/anthropic-sdk-go/v2">anthropic</a>.<a href="https://pkg.go.dev/github.com/anthropics/anthropic-sdk-go/v2#FederationRule">FederationRule</a>], <a href="https://pkg.go.dev/builtin#error">error</a>)</code>
- <code title="post /v1/organizations/federation_rules/{federation_rule_id}/archive">client.Organization.Federation.Rules.<a href="https://pkg.go.dev/github.com/anthropics/anthropic-sdk-go/v2#OrganizationFederationRuleService.Archive">Archive</a>(ctx <a href="https://pkg.go.dev/context">context</a>.<a href="https://pkg.go.dev/context#Context">Context</a>, federationRuleID <a href="https://pkg.go.dev/builtin#string">string</a>) (\*<a href="https://pkg.go.dev/github.com/anthropics/anthropic-sdk-go/v2">anthropic</a>.<a href="https://pkg.go.dev/github.com/anthropics/anthropic-sdk-go/v2#FederationRule">FederationRule</a>, <a href="https://pkg.go.dev/builtin#error">error</a>)</code>

#### Workspaces

Response Types:

- <a href="https://pkg.go.dev/github.com/anthropics/anthropic-sdk-go/v2">anthropic</a>.<a href="https://pkg.go.dev/github.com/anthropics/anthropic-sdk-go/v2#OrganizationFederationRuleWorkspaceRemoveResponse">OrganizationFederationRuleWorkspaceRemoveResponse</a>

Methods:

- <code title="get /v1/organizations/federation_rules/{federation_rule_id}/workspaces">client.Organization.Federation.Rules.Workspaces.<a href="https://pkg.go.dev/github.com/anthropics/anthropic-sdk-go/v2#OrganizationFederationRuleWorkspaceService.List">List</a>(ctx <a href="https://pkg.go.dev/context">context</a>.<a href="https://pkg.go.dev/context#Context">Context</a>, federationRuleID <a href="https://pkg.go.dev/builtin#string">string</a>, query <a href="https://pkg.go.dev/github.com/anthropics/anthropic-sdk-go/v2">anthropic</a>.<a href="https://pkg.go.dev/github.com/anthropics/anthropic-sdk-go/v2#OrganizationFederationRuleWorkspaceListParams">OrganizationFederationRuleWorkspaceListParams</a>) (\*<a href="https://pkg.go.dev/github.com/anthropics/anthropic-sdk-go/v2/packages/pagination">pagination</a>.<a href="https://pkg.go.dev/github.com/anthropics/anthropic-sdk-go/v2/packages/pagination#PageCursor">PageCursor</a>[<a href="https://pkg.go.dev/github.com/anthropics/anthropic-sdk-go/v2">anthropic</a>.<a href="https://pkg.go.dev/github.com/anthropics/anthropic-sdk-go/v2#FederationRuleWorkspace">FederationRuleWorkspace</a>], <a href="https://pkg.go.dev/builtin#error">error</a>)</code>
- <code title="post /v1/organizations/federation_rules/{federation_rule_id}/workspaces">client.Organization.Federation.Rules.Workspaces.<a href="https://pkg.go.dev/github.com/anthropics/anthropic-sdk-go/v2#OrganizationFederationRuleWorkspaceService.Add">Add</a>(ctx <a href="https://pkg.go.dev/context">context</a>.<a href="https://pkg.go.dev/context#Context">Context</a>, federationRuleID <a href="https://pkg.go.dev/builtin#string">string</a>, body <a href="https://pkg.go.dev/github.com/anthropics/anthropic-sdk-go/v2">anthropic</a>.<a href="https://pkg.go.dev/github.com/anthropics/anthropic-sdk-go/v2#OrganizationFederationRuleWorkspaceAddParams">OrganizationFederationRuleWorkspaceAddParams</a>) (\*<a href="https://pkg.go.dev/github.com/anthropics/anthropic-sdk-go/v2">anthropic</a>.<a href="https://pkg.go.dev/github.com/anthropics/anthropic-sdk-go/v2#FederationRuleWorkspace">FederationRuleWorkspace</a>, <a href="https://pkg.go.dev/builtin#error">error</a>)</code>
- <code title="delete /v1/organizations/federation_rules/{federation_rule_id}/workspaces/{workspace_id}">client.Organization.Federation.Rules.Workspaces.<a href="https://pkg.go.dev/github.com/anthropics/anthropic-sdk-go/v2#OrganizationFederationRuleWorkspaceService.Remove">Remove</a>(ctx <a href="https://pkg.go.dev/context">context</a>.<a href="https://pkg.go.dev/context#Context">Context</a>, workspaceID <a href="https://pkg.go.dev/builtin#string">string</a>, body <a href="https://pkg.go.dev/github.com/anthropics/anthropic-sdk-go/v2">anthropic</a>.<a href="https://pkg.go.dev/github.com/anthropics/anthropic-sdk-go/v2#OrganizationFederationRuleWorkspaceRemoveParams">OrganizationFederationRuleWorkspaceRemoveParams</a>) (\*<a href="https://pkg.go.dev/github.com/anthropics/anthropic-sdk-go/v2">anthropic</a>.<a href="https://pkg.go.dev/github.com/anthropics/anthropic-sdk-go/v2#OrganizationFederationRuleWorkspaceRemoveResponse">OrganizationFederationRuleWorkspaceRemoveResponse</a>, <a href="https://pkg.go.dev/builtin#error">error</a>)</code>
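
`List` and `Add` take `federationRuleID` as a positional argument, while `Remove` takes `workspaceID`. Its route still needs the rule ID, which presumably travels in the params struct. A minimal standard-library sketch of that mapping follows; the routes come from the methods above, while `removeParams`, its field name, the helper functions, and the IDs are hypothetical.

```go
package main

import (
	"fmt"
	"net/url"
)

// removeParams is a hypothetical stand-in for the Remove params struct.
type removeParams struct {
	FederationRuleID string // assumed field name
}

// workspacesPath builds the route shared by List (GET) and Add (POST).
func workspacesPath(federationRuleID string) string {
	return "/v1/organizations/federation_rules/" + url.PathEscape(federationRuleID) + "/workspaces"
}

// removePath builds the DELETE route from the positional workspace ID
// and the rule ID assumed to be carried in the params struct.
func removePath(workspaceID string, p removeParams) string {
	return workspacesPath(p.FederationRuleID) + "/" + url.PathEscape(workspaceID)
}

func main() {
	// "rule-1" and "ws-1" are placeholder IDs.
	fmt.Println("POST", workspacesPath("rule-1"))
	fmt.Println("DELETE", removePath("ws-1", removeParams{FederationRuleID: "rule-1"}))
}
```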

## Invites

Response Types:

- <a href="https://pkg.go.dev/github.com/anthropics/anthropic-sdk-go/v2">anthropic</a>.<a href="https://pkg.go.dev/github.com/anthropics/anthropic-sdk-go/v2#AlreadyMemberErrorDetails">AlreadyMemberErrorDetails</a>
- <a href="https://pkg.go.dev/github.com/anthropics/anthropic-sdk-go/v2">anthropic</a>.<a href="https://pkg.go.dev/github.com/anthropics/anthropic-sdk-go/v2#CannotInviteEmailsWithUnverifiedDomainsErrorDetails">CannotInviteEmailsWithUnverifiedDomainsErrorDetails</a>
- <a href="https://pkg.go.dev/github.com/anthropics/anthropic-sdk-go/v2">anthropic</a>.<a href="https://pkg.go.dev/github.com/anthropics/anthropic-sdk-go/v2#EmailDomainNotAllowedErrorDetails">EmailDomainNotAllowedErrorDetails</a>
- <a href="https://pkg.go.dev/github.com/anthropics/anthropic-sdk-go/v2">anthropic</a>.<a href="https://pkg.go.dev/github.com/anthropics/anthropic-sdk-go/v2#InviteAlreadyExistsErrorDetails">InviteAlreadyExistsErrorDetails</a>
- <a href="https://pkg.go.dev/github.com/anthropics/anthropic-sdk-go/v2">anthropic</a>.<a href="https://pkg.go.dev/github.com/anthropics/anthropic-sdk-go/v2#OrganizationInvite">OrganizationInvite</a>
- <a href="https://pkg.go.dev/github.com/anthropics/anthropic-sdk-go/v2">anthropic</a>.<a href="https://pkg.go.dev/github.com/anthropics/anthropic-sdk-go/v2#OrganizationInviteDeleteResponse">OrganizationInviteDeleteResponse</a>

Methods:

- <code title="post /v1/organizations/invites">client.Organization.Invites.<a href="https://pkg.go.dev/github.com/anthropics/anthropic-sdk-go/v2#OrganizationInviteService.New">New</a>(ctx <a href="https://pkg.go.dev/context">context</a>.<a href="https://pkg.go.dev/context#Context">Context</a>, body <a href="https://pkg.go.dev/github.com/anthropics/anthropic-sdk-go/v2">anthropic</a>.<a href="https://pkg.go.dev/github.com/anthropics/anthropic-sdk-go/v2#OrganizationInviteNewParams">OrganizationInviteNewParams</a>) (\*<a href="https://pkg.go.dev/github.com/anthropics/anthropic-sdk-go/v2">anthropic</a>.<a href="https://pkg.go.dev/github.com/anthropics/anthropic-sdk-go/v2#OrganizationInvite">OrganizationInvite</a>, <a href="https://pkg.go.dev/builtin#error">error</a>)</code>
- <code title="get /v1/organizations/invites/{invite_id}">client.Organization.Invites.<a href="https://pkg.go.dev/github.com/anthropics/anthropic-sdk-go/v2#OrganizationInviteService.Get">Get</a>(ctx <a href="https://pkg.go.dev/context">context</a>.<a href="https://pkg.go.dev/context#Context">Context</a>, inviteID <a href="https://pkg.go.dev/builtin#string">string</a>) (\*<a href="https://pkg.go.dev/github.com/anthropics/anthropic-sdk-go/v2">anthropic</a>.<a href="https://pkg.go.dev/github.com/anthropics/anthropic-sdk-go/v2#OrganizationInvite">OrganizationInvite</a>, <a href="https://pkg.go.dev/builtin#error">error</a>)</code>
- <code title="get /v1/organizations/invites">client.Organization.Invites.<a href="https://pkg.go.dev/github.com/anthropics/anthropic-sdk-go/v2#OrganizationInviteService.List">List</a>(ctx <a href="https://pkg.go.dev/context">context</a>.<a href="https://pkg.go.dev/context#Context">Context</a>, query <a href="https://pkg.go.dev/github.com/anthropics/anthropic-sdk-go/v2">anthropic</a>.<a href="https://pkg.go.dev/github.com/anthropics/anthropic-sdk-go/v2#OrganizationInviteListParams">OrganizationInviteListParams</a>) (\*<a href="https://pkg.go.dev/github.com/anthropics/anthropic-sdk-go/v2/packages/pagination">pagination</a>.<a href="https://pkg.go.dev/github.com/anthropics/anthropic-sdk-go/v2/packages/pagination#Page">Page</a>[<a href="https://pkg.go.dev/github.com/anthropics/anthropic-sdk-go/v2">anthropic</a>.<a href="https://pkg.go.dev/github.com/anthropics/anthropic-sdk-go/v2#OrganizationInvite">OrganizationInvite</a>], <a href="https://pkg.go.dev/builtin#error">error</a>)</code>
- <code title="delete /v1/organizations/invites/{invite_id}">client.Organization.Invites.<a href="https://pkg.go.dev/github.com/anthropics/anthropic-sdk-go/v2#OrganizationInviteService.Delete">Delete</a>(ctx <a href="https://pkg.go.dev/context">context</a>.<a href="https://pkg.go.dev/context#Context">Context</a>, inviteID <a href="https://pkg.go.dev/builtin#string">string</a>) (\*<a href="https://pkg.go.dev/github.com/anthropics/anthropic-sdk-go/v2">anthropic</a>.<a href="https://pkg.go.dev/github.com/anthropics/anthropic-sdk-go/v2#OrganizationInviteDeleteResponse">OrganizationInviteDeleteResponse</a>, <a href="https://pkg.go.dev/builtin#error">error</a>)</code>
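
As a rough picture of the HTTP request behind `Invites.New`, this sketch builds (but does not send) the equivalent call with `net/http`. The verb and route come from the listing above; the key, address, and role value are placeholders, and the helper names are the sketch's own.

```go
package main

import (
	"bytes"
	"encoding/json"
	"fmt"
	"net/http"
)

// inviteBody is a stand-in for the invite params.
type inviteBody struct {
	Email string `json:"email"`
	Role  string `json:"role"`
}

// newInviteRequest encodes the body and returns an unsent POST request.
func newInviteRequest(baseURL, apiKey string, body inviteBody) (*http.Request, error) {
	payload, err := json.Marshal(body)
	if err != nil {
		return nil, err
	}
	req, err := http.NewRequest(http.MethodPost, baseURL+"/v1/organizations/invites", bytes.NewReader(payload))
	if err != nil {
		return nil, err
	}
	req.Header.Set("Content-Type", "application/json")
	req.Header.Set("Anthropic-Version", "2026-10-21")
	req.Header.Set("X-Api-Key", apiKey)
	return req, nil
}

func main() {
	// The key, address, and role are placeholders.
	req, err := newInviteRequest("https://api.anthropic.com", "placeholder-key",
		inviteBody{Email: "new.user@example.com", Role: "placeholder-role"})
	if err != nil {
		panic(err)
	}
	fmt.Println(req.Method, req.URL.Path)
}
```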

## ServiceAccounts

Response Types:

- <a href="https://pkg.go.dev/github.com/anthropics/anthropic-sdk-go/v2">anthropic</a>.<a href="https://pkg.go.dev/github.com/anthropics/anthropic-sdk-go/v2#ServiceAccount">ServiceAccount</a>
- <a href="https://pkg.go.dev/github.com/anthropics/anthropic-sdk-go/v2">anthropic</a>.<a href="https://pkg.go.dev/github.com/anthropics/anthropic-sdk-go/v2#ServiceAccountWorkspaceMember">ServiceAccountWorkspaceMember</a>

Methods:

- <code title="post /v1/organizations/service_accounts">client.Organization.ServiceAccounts.<a href="https://pkg.go.dev/github.com/anthropics/anthropic-sdk-go/v2#OrganizationServiceAccountService.New">New</a>(ctx <a href="https://pkg.go.dev/context">context</a>.<a href="https://pkg.go.dev/context#Context">Context</a>, body <a href="https://pkg.go.dev/github.com/anthropics/anthropic-sdk-go/v2">anthropic</a>.<a href="https://pkg.go.dev/github.com/anthropics/anthropic-sdk-go/v2#OrganizationServiceAccountNewParams">OrganizationServiceAccountNewParams</a>) (\*<a href="https://pkg.go.dev/github.com/anthropics/anthropic-sdk-go/v2">anthropic</a>.<a href="https://pkg.go.dev/github.com/anthropics/anthropic-sdk-go/v2#ServiceAccount">ServiceAccount</a>, <a href="https://pkg.go.dev/builtin#error">error</a>)</code>
- <code title="get /v1/organizations/service_accounts/{service_account_id}">client.Organization.ServiceAccounts.<a href="https://pkg.go.dev/github.com/anthropics/anthropic-sdk-go/v2#OrganizationServiceAccountService.Get">Get</a>(ctx <a href="https://pkg.go.dev/context">context</a>.<a href="https://pkg.go.dev/context#Context">Context</a>, serviceAccountID <a href="https://pkg.go.dev/builtin#string">string</a>) (\*<a href="https://pkg.go.dev/github.com/anthropics/anthropic-sdk-go/v2">anthropic</a>.<a href="https://pkg.go.dev/github.com/anthropics/anthropic-sdk-go/v2#ServiceAccount">ServiceAccount</a>, <a href="https://pkg.go.dev/builtin#error">error</a>)</code>
- <code title="post /v1/organizations/service_accounts/{service_account_id}">client.Organization.ServiceAccounts.<a href="https://pkg.go.dev/github.com/anthropics/anthropic-sdk-go/v2#OrganizationServiceAccountService.Update">Update</a>(ctx <a href="https://pkg.go.dev/context">context</a>.<a href="https://pkg.go.dev/context#Context">Context</a>, serviceAccountID <a href="https://pkg.go.dev/builtin#string">string</a>, body <a href="https://pkg.go.dev/github.com/anthropics/anthropic-sdk-go/v2">anthropic</a>.<a href="https://pkg.go.dev/github.com/anthropics/anthropic-sdk-go/v2#OrganizationServiceAccountUpdateParams">OrganizationServiceAccountUpdateParams</a>) (\*<a href="https://pkg.go.dev/github.com/anthropics/anthropic-sdk-go/v2">anthropic</a>.<a href="https://pkg.go.dev/github.com/anthropics/anthropic-sdk-go/v2#ServiceAccount">ServiceAccount</a>, <a href="https://pkg.go.dev/builtin#error">error</a>)</code>
- <code title="get /v1/organizations/service_accounts">client.Organization.ServiceAccounts.<a href="https://pkg.go.dev/github.com/anthropics/anthropic-sdk-go/v2#OrganizationServiceAccountService.List">List</a>(ctx <a href="https://pkg.go.dev/context">context</a>.<a href="https://pkg.go.dev/context#Context">Context</a>, query <a href="https://pkg.go.dev/github.com/anthropics/anthropic-sdk-go/v2">anthropic</a>.<a href="https://pkg.go.dev/github.com/anthropics/anthropic-sdk-go/v2#OrganizationServiceAccountListParams">OrganizationServiceAccountListParams</a>) (\*<a href="https://pkg.go.dev/github.com/anthropics/anthropic-sdk-go/v2/packages/pagination">pagination</a>.<a href="https://pkg.go.dev/github.com/anthropics/anthropic-sdk-go/v2/packages/pagination#PageCursor">PageCursor</a>[<a href="https://pkg.go.dev/github.com/anthropics/anthropic-sdk-go/v2">anthropic</a>.<a href="https://pkg.go.dev/github.com/anthropics/anthropic-sdk-go/v2#ServiceAccount">ServiceAccount</a>], <a href="https://pkg.go.dev/builtin#error">error</a>)</code>
- <code title="post /v1/organizations/service_accounts/{service_account_id}/archive">client.Organization.ServiceAccounts.<a href="https://pkg.go.dev/github.com/anthropics/anthropic-sdk-go/v2#OrganizationServiceAccountService.Archive">Archive</a>(ctx <a href="https://pkg.go.dev/context">context</a>.<a href="https://pkg.go.dev/context#Context">Context</a>, serviceAccountID <a href="https://pkg.go.dev/builtin#string">string</a>) (\*<a href="https://pkg.go.dev/github.com/anthropics/anthropic-sdk-go/v2">anthropic</a>.<a href="https://pkg.go.dev/github.com/anthropics/anthropic-sdk-go/v2#ServiceAccount">ServiceAccount</a>, <a href="https://pkg.go.dev/builtin#error">error</a>)</code>
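
`ServiceAccounts.List` returns a `PageCursor`, so one call may cover only part of the results. The loop below is a minimal sketch of cursor pagination, assuming each page carries an opaque next cursor that is empty on the last page. The `page` type, its fields, `collectAll`, and `fakeList` are hypothetical and are not the SDK's `pagination` API.

```go
package main

import "fmt"

// page is a hypothetical stand-in for one cursor-based page.
type page[T any] struct {
	Data       []T
	NextCursor string // assumed to be empty on the last page
}

// collectAll follows cursors until a page reports no successor.
func collectAll[T any](fetch func(cursor string) (page[T], error)) ([]T, error) {
	var all []T
	cursor := ""
	for {
		p, err := fetch(cursor)
		if err != nil {
			return nil, err
		}
		all = append(all, p.Data...)
		if p.NextCursor == "" {
			return all, nil
		}
		cursor = p.NextCursor
	}
}

// fakeList serves two in-memory pages of placeholder service account IDs.
func fakeList(cursor string) (page[string], error) {
	pages := map[string]page[string]{
		"":   {Data: []string{"sa-1", "sa-2"}, NextCursor: "c1"},
		"c1": {Data: []string{"sa-3"}},
	}
	p, ok := pages[cursor]
	if !ok {
		return page[string]{}, fmt.Errorf("unknown cursor %q", cursor)
	}
	return p, nil
}

func main() {
	ids, err := collectAll(fakeList)
	if err != nil {
		panic(err)
	}
	fmt.Println(ids) // [sa-1 sa-2 sa-3]
}
```

Check the `pagination` package for built-in iteration helpers before writing a loop like this by hand.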

### Workspaces

Response Types:

- <a href="https://pkg.go.dev/github.com/anthropics/anthropic-sdk-go/v2">anthropic</a>.<a href="https://pkg.go.dev/github.com/anthropics/anthropic-sdk-go/v2#OrganizationServiceAccountWorkspaceRemoveResponse">OrganizationServiceAccountWorkspaceRemoveResponse</a>

Methods:

- <code title="get /v1/organizations/service_accounts/{service_account_id}/workspaces">client.Organization.ServiceAccounts.Workspaces.<a href="https://pkg.go.dev/github.com/anthropics/anthropic-sdk-go/v2#OrganizationServiceAccountWorkspaceService.List">List</a>(ctx <a href="https://pkg.go.dev/context">context</a>.<a href="https://pkg.go.dev/context#Context">Context</a>, serviceAccountID <a href="https://pkg.go.dev/builtin#string">string</a>, query <a href="https://pkg.go.dev/github.com/anthropics/anthropic-sdk-go/v2">anthropic</a>.<a href="https://pkg.go.dev/github.com/anthropics/anthropic-sdk-go/v2#OrganizationServiceAccountWorkspaceListParams">OrganizationServiceAccountWorkspaceListParams</a>) (\*<a href="https://pkg.go.dev/github.com/anthropics/anthropic-sdk-go/v2/packages/pagination">pagination</a>.<a href="https://pkg.go.dev/github.com/anthropics/anthropic-sdk-go/v2/packages/pagination#PageCursor">PageCursor</a>[<a href="https://pkg.go.dev/github.com/anthropics/anthropic-sdk-go/v2">anthropic</a>.<a href="https://pkg.go.dev/github.com/anthropics/anthropic-sdk-go/v2#ServiceAccountWorkspaceMember">ServiceAccountWorkspaceMember</a>], <a href="https://pkg.go.dev/builtin#error">error</a>)</code>
- <code title="post /v1/organizations/service_accounts/{service_account_id}/workspaces">client.Organization.ServiceAccounts.Workspaces.<a href="https://pkg.go.dev/github.com/anthropics/anthropic-sdk-go/v2#OrganizationServiceAccountWorkspaceService.Add">Add</a>(ctx <a href="https://pkg.go.dev/context">context</a>.<a href="https://pkg.go.dev/context#Context">Context</a>, serviceAccountID <a href="https://pkg.go.dev/builtin#string">string</a>, body <a href="https://pkg.go.dev/github.com/anthropics/anthropic-sdk-go/v2">anthropic</a>.<a href="https://pkg.go.dev/github.com/anthropics/anthropic-sdk-go/v2#OrganizationServiceAccountWorkspaceAddParams">OrganizationServiceAccountWorkspaceAddParams</a>) (\*<a href="https://pkg.go.dev/github.com/anthropics/anthropic-sdk-go/v2">anthropic</a>.<a href="https://pkg.go.dev/github.com/anthropics/anthropic-sdk-go/v2#ServiceAccountWorkspaceMember">ServiceAccountWorkspaceMember</a>, <a href="https://pkg.go.dev/builtin#error">error</a>)</code>
- <code title="delete /v1/organizations/service_accounts/{service_account_id}/workspaces/{workspace_id}">client.Organization.ServiceAccounts.Workspaces.<a href="https://pkg.go.dev/github.com/anthropics/anthropic-sdk-go/v2#OrganizationServiceAccountWorkspaceService.Remove">Remove</a>(ctx <a href="https://pkg.go.dev/context">context</a>.<a href="https://pkg.go.dev/context#Context">Context</a>, workspaceID <a href="https://pkg.go.dev/builtin#string">string</a>, body <a href="https://pkg.go.dev/github.com/anthropics/anthropic-sdk-go/v2">anthropic</a>.<a href="https://pkg.go.dev/github.com/anthropics/anthropic-sdk-go/v2#OrganizationServiceAccountWorkspaceRemoveParams">OrganizationServiceAccountWorkspaceRemoveParams</a>) (\*<a href="https://pkg.go.dev/github.com/anthropics/anthropic-sdk-go/v2">anthropic</a>.<a href="https://pkg.go.dev/github.com/anthropics/anthropic-sdk-go/v2#OrganizationServiceAccountWorkspaceRemoveResponse">OrganizationServiceAccountWorkspaceRemoveResponse</a>, <a href="https://pkg.go.dev/builtin#error">error</a>)</code>
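
With only `List`, `Add`, and `Remove` available, syncing a service account to a desired set of workspaces amounts to a set difference. This sketch assumes the current workspace IDs have already been extracted from the `List` results; `planChanges` and the IDs are hypothetical.

```go
package main

import "fmt"

// planChanges (hypothetical helper) returns the workspace IDs to pass to
// Add and to Remove so that current ends up matching desired.
func planChanges(current, desired []string) (toAdd, toRemove []string) {
	have := make(map[string]bool, len(current))
	for _, id := range current {
		have[id] = true
	}
	want := make(map[string]bool, len(desired))
	for _, id := range desired {
		// Checking want first keeps duplicate entries from being added twice.
		if !want[id] && !have[id] {
			toAdd = append(toAdd, id)
		}
		want[id] = true
	}
	for _, id := range current {
		if !want[id] {
			toRemove = append(toRemove, id)
		}
	}
	return toAdd, toRemove
}

func main() {
	add, remove := planChanges([]string{"ws-1", "ws-2"}, []string{"ws-2", "ws-3"})
	fmt.Println(add, remove) // [ws-3] [ws-1]
}
```

Computing the plan before making any calls lets you review it before changing access.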

## Users

Response Types:

- <a href="https://pkg.go.dev/github.com/anthropics/anthropic-sdk-go/v2">anthropic</a>.<a href="https://pkg.go.dev/github.com/anthropics/anthropic-sdk-go/v2#CannotRemoveLastMemberErrorDetails">CannotRemoveLastMemberErrorDetails</a>
- <a href="https://pkg.go.dev/github.com/anthropics/anthropic-sdk-go/v2">anthropic</a>.<a href="https://pkg.go.dev/github.com/anthropics/anthropic-sdk-go/v2#OrganizationUser">OrganizationUser</a>
- <a href="https://pkg.go.dev/github.com/anthropics/anthropic-sdk-go/v2">anthropic</a>.<a href="https://pkg.go.dev/github.com/anthropics/anthropic-sdk-go/v2#OrganizationUserRemoveResponse">OrganizationUserRemoveResponse</a>

Methods:

- <code title="get /v1/organizations/users/{user_id}">client.Organization.Users.<a href="https://pkg.go.dev/github.com/anthropics/anthropic-sdk-go/v2#OrganizationUserService.Get">Get</a>(ctx <a href="https://pkg.go.dev/context">context</a>.<a href="https://pkg.go.dev/context#Context">Context</a>, userID <a href="https://pkg.go.dev/builtin#string">string</a>) (\*<a href="https://pkg.go.dev/github.com/anthropics/anthropic-sdk-go/v2">anthropic</a>.<a href="https://pkg.go.dev/github.com/anthropics/anthropic-sdk-go/v2#OrganizationUser">OrganizationUser</a>, <a href="https://pkg.go.dev/builtin#error">error</a>)</code>
- <code title="post /v1/organizations/users/{user_id}">client.Organization.Users.<a href="https://pkg.go.dev/github.com/anthropics/anthropic-sdk-go/v2#OrganizationUserService.Update">Update</a>(ctx <a href="https://pkg.go.dev/context">context</a>.<a href="https://pkg.go.dev/context#Context">Context</a>, userID <a href="https://pkg.go.dev/builtin#string">string</a>, body <a href="https://pkg.go.dev/github.com/anthropics/anthropic-sdk-go/v2">anthropic</a>.<a href="https://pkg.go.dev/github.com/anthropics/anthropic-sdk-go/v2#OrganizationUserUpdateParams">OrganizationUserUpdateParams</a>) (\*<a href="https://pkg.go.dev/github.com/anthropics/anthropic-sdk-go/v2">anthropic</a>.<a href="https://pkg.go.dev/github.com/anthropics/anthropic-sdk-go/v2#OrganizationUser">OrganizationUser</a>, <a href="https://pkg.go.dev/builtin#error">error</a>)</code>
- <code title="get /v1/organizations/users">client.Organization.Users.<a href="https://pkg.go.dev/github.com/anthropics/anthropic-sdk-go/v2#OrganizationUserService.List">List</a>(ctx <a href="https://pkg.go.dev/context">context</a>.<a href="https://pkg.go.dev/context#Context">Context</a>, query <a href="https://pkg.go.dev/github.com/anthropics/anthropic-sdk-go/v2">anthropic</a>.<a href="https://pkg.go.dev/github.com/anthropics/anthropic-sdk-go/v2#OrganizationUserListParams">OrganizationUserListParams</a>) (\*<a href="https://pkg.go.dev/github.com/anthropics/anthropic-sdk-go/v2/packages/pagination">pagination</a>.<a href="https://pkg.go.dev/github.com/anthropics/anthropic-sdk-go/v2/packages/pagination#Page">Page</a>[<a href="https://pkg.go.dev/github.com/anthropics/anthropic-sdk-go/v2">anthropic</a>.<a href="https://pkg.go.dev/github.com/anthropics/anthropic-sdk-go/v2#OrganizationUser">OrganizationUser</a>], <a href="https://pkg.go.dev/builtin#error">error</a>)</code>
- <code title="delete /v1/organizations/users/{user_id}">client.Organization.Users.<a href="https://pkg.go.dev/github.com/anthropics/anthropic-sdk-go/v2#OrganizationUserService.Remove">Remove</a>(ctx <a href="https://pkg.go.dev/context">context</a>.<a href="https://pkg.go.dev/context#Context">Context</a>, userID <a href="https://pkg.go.dev/builtin#string">string</a>) (\*<a href="https://pkg.go.dev/github.com/anthropics/anthropic-sdk-go/v2">anthropic</a>.<a href="https://pkg.go.dev/github.com/anthropics/anthropic-sdk-go/v2#OrganizationUserRemoveResponse">OrganizationUserRemoveResponse</a>, <a href="https://pkg.go.dev/builtin#error">error</a>)</code>
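
`Get`, `Update`, and `Remove` all need a `userID`, so a caller that only knows an email address may have to search the `List` results first. This is a minimal sketch, assuming `Page` results are ID-based (the next page starts after the last ID seen) and flag whether more remain. All types, fields, and functions here are hypothetical stand-ins.

```go
package main

import (
	"fmt"
	"strings"
)

// user and userPage are hypothetical stand-ins; the field names are assumed.
type user struct{ ID, Email string }

type userPage struct {
	Data    []user
	HasMore bool
}

// findUserID walks pages in order and stops at the first matching email.
func findUserID(list func(afterID string) (userPage, error), email string) (string, bool, error) {
	afterID := ""
	for {
		p, err := list(afterID)
		if err != nil {
			return "", false, err
		}
		for _, u := range p.Data {
			if strings.EqualFold(u.Email, email) {
				return u.ID, true, nil
			}
		}
		if !p.HasMore || len(p.Data) == 0 {
			return "", false, nil
		}
		afterID = p.Data[len(p.Data)-1].ID // resume after the last ID seen
	}
}

// fakeUsers serves two in-memory pages of placeholder users.
func fakeUsers(afterID string) (userPage, error) {
	switch afterID {
	case "":
		return userPage{Data: []user{{ID: "u-1", Email: "ada@example.com"}}, HasMore: true}, nil
	case "u-1":
		return userPage{Data: []user{{ID: "u-2", Email: "lin@example.com"}}}, nil
	}
	return userPage{}, fmt.Errorf("unexpected afterID %q", afterID)
}

func main() {
	id, found, err := findUserID(fakeUsers, "lin@example.com")
	fmt.Println(id, found, err) // u-2 true <nil>
}
```

If `OrganizationUserListParams` offers a server-side filter, prefer it over scanning every page.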

## Workspaces

Params Types:

- <a href="https://pkg.go.dev/github.com/anthropics/anthropic-sdk-go/v2">anthropic</a>.<a href="https://pkg.go.dev/github.com/anthropics/anthropic-sdk-go/v2#AllowedInferenceGeo">AllowedInferenceGeo</a>
- <a href="https://pkg.go.dev/github.com/anthropics/anthropic-sdk-go/v2">anthropic</a>.<a href="https://pkg.go.dev/github.com/anthropics/anthropic-sdk-go/v2#DataResidencyCreateConfigParam">DataResidencyCreateConfigParam</a>
- <a href="https://pkg.go.dev/github.com/anthropics/anthropic-sdk-go/v2">anthropic</a>.<a href="https://pkg.go.dev/github.com/anthropics/anthropic-sdk-go/v2#DataResidencyUpdateConfigParam">DataResidencyUpdateConfigParam</a>
- <a href="https://pkg.go.dev/github.com/anthropics/anthropic-sdk-go/v2">anthropic</a>.<a href="https://pkg.go.dev/github.com/anthropics/anthropic-sdk-go/v2#NoBillingWorkspaceRole">NoBillingWorkspaceRole</a>
- <a href="https://pkg.go.dev/github.com/anthropics/anthropic-sdk-go/v2">anthropic</a>.<a href="https://pkg.go.dev/github.com/anthropics/anthropic-sdk-go/v2#WorkspaceRole">WorkspaceRole</a>

Response Types:

- <a href="https://pkg.go.dev/github.com/anthropics/anthropic-sdk-go/v2">anthropic</a>.<a href="https://pkg.go.dev/github.com/anthropics/anthropic-sdk-go/v2#AllowedInferenceGeo">AllowedInferenceGeo</a>
- <a href="https://pkg.go.dev/github.com/anthropics/anthropic-sdk-go/v2">anthropic</a>.<a href="https://pkg.go.dev/github.com/anthropics/anthropic-sdk-go/v2#BAAConfirmationRequiredErrorDetails">BAAConfirmationRequiredErrorDetails</a>
- <a href="https://pkg.go.dev/github.com/anthropics/anthropic-sdk-go/v2">anthropic</a>.<a href="https://pkg.go.dev/github.com/anthropics/anthropic-sdk-go/v2#DataResidency">DataResidency</a>
- <a href="https://pkg.go.dev/github.com/anthropics/anthropic-sdk-go/v2">anthropic</a>.<a href="https://pkg.go.dev/github.com/anthropics/anthropic-sdk-go/v2#KeyProfileMismatchErrorDetails">KeyProfileMismatchErrorDetails</a>
- <a href="https://pkg.go.dev/github.com/anthropics/anthropic-sdk-go/v2">anthropic</a>.<a href="https://pkg.go.dev/github.com/anthropics/anthropic-sdk-go/v2#StorageAttachedDuringArchiveErrorDetails">StorageAttachedDuringArchiveErrorDetails</a>
- <a href="https://pkg.go.dev/github.com/anthropics/anthropic-sdk-go/v2">anthropic</a>.<a href="https://pkg.go.dev/github.com/anthropics/anthropic-sdk-go/v2#StorageProfileMismatchErrorDetails">StorageProfileMismatchErrorDetails</a>
- <a href="https://pkg.go.dev/github.com/anthropics/anthropic-sdk-go/v2">anthropic</a>.<a href="https://pkg.go.dev/github.com/anthropics/anthropic-sdk-go/v2#UserProfileClearedErrorDetails">UserProfileClearedErrorDetails</a>
- <a href="https://pkg.go.dev/github.com/anthropics/anthropic-sdk-go/v2">anthropic</a>.<a href="https://pkg.go.dev/github.com/anthropics/anthropic-sdk-go/v2#Workspace">Workspace</a>
- <a href="https://pkg.go.dev/github.com/anthropics/anthropic-sdk-go/v2">anthropic</a>.<a href="https://pkg.go.dev/github.com/anthropics/anthropic-sdk-go/v2#WorkspaceCreatedIncompleteErrorDetails">WorkspaceCreatedIncompleteErrorDetails</a>
- <a href="https://pkg.go.dev/github.com/anthropics/anthropic-sdk-go/v2">anthropic</a>.<a href="https://pkg.go.dev/github.com/anthropics/anthropic-sdk-go/v2#WorkspaceMember">WorkspaceMember</a>
- <a href="https://pkg.go.dev/github.com/anthropics/anthropic-sdk-go/v2">anthropic</a>.<a href="https://pkg.go.dev/github.com/anthropics/anthropic-sdk-go/v2#WorkspaceMemberLimitExceededErrorDetails">WorkspaceMemberLimitExceededErrorDetails</a>
- <a href="https://pkg.go.dev/github.com/anthropics/anthropic-sdk-go/v2">anthropic</a>.<a href="https://pkg.go.dev/github.com/anthropics/anthropic-sdk-go/v2#WorkspacePolicyField">WorkspacePolicyField</a>
- <a href="https://pkg.go.dev/github.com/anthropics/anthropic-sdk-go/v2">anthropic</a>.<a href="https://pkg.go.dev/github.com/anthropics/anthropic-sdk-go/v2#WorkspacePolicyViolationErrorDetails">WorkspacePolicyViolationErrorDetails</a>
- <a href="https://pkg.go.dev/github.com/anthropics/anthropic-sdk-go/v2">anthropic</a>.<a href="https://pkg.go.dev/github.com/anthropics/anthropic-sdk-go/v2#WorkspaceRole">WorkspaceRole</a>

Methods:

- <code title="post /v1/organizations/workspaces">client.Organization.Workspaces.<a href="https://pkg.go.dev/github.com/anthropics/anthropic-sdk-go/v2#OrganizationWorkspaceService.New">New</a>(ctx <a href="https://pkg.go.dev/context">context</a>.<a href="https://pkg.go.dev/context#Context">Context</a>, body <a href="https://pkg.go.dev/github.com/anthropics/anthropic-sdk-go/v2">anthropic</a>.<a href="https://pkg.go.dev/github.com/anthropics/anthropic-sdk-go/v2#OrganizationWorkspaceNewParams">OrganizationWorkspaceNewParams</a>) (\*<a href="https://pkg.go.dev/github.com/anthropics/anthropic-sdk-go/v2">anthropic</a>.<a href="https://pkg.go.dev/github.com/anthropics/anthropic-sdk-go/v2#Workspace">Workspace</a>, <a href="https://pkg.go.dev/builtin#error">error</a>)</code>
- <code title="get /v1/organizations/workspaces/{workspace_id}">client.Organization.Workspaces.<a href="https://pkg.go.dev/github.com/anthropics/anthropic-sdk-go/v2#OrganizationWorkspaceService.Get">Get</a>(ctx <a href="https://pkg.go.dev/context">context</a>.<a href="https://pkg.go.dev/context#Context">Context</a>, workspaceID <a href="https://pkg.go.dev/builtin#string">string</a>) (\*<a href="https://pkg.go.dev/github.com/anthropics/anthropic-sdk-go/v2">anthropic</a>.<a href="https://pkg.go.dev/github.com/anthropics/anthropic-sdk-go/v2#Workspace">Workspace</a>, <a href="https://pkg.go.dev/builtin#error">error</a>)</code>
- <code title="post /v1/organizations/workspaces/{workspace_id}">client.Organization.Workspaces.<a href="https://pkg.go.dev/github.com/anthropics/anthropic-sdk-go/v2#OrganizationWorkspaceService.Update">Update</a>(ctx <a href="https://pkg.go.dev/context">context</a>.<a href="https://pkg.go.dev/context#Context">Context</a>, workspaceID <a href="https://pkg.go.dev/builtin#string">string</a>, body <a href="https://pkg.go.dev/github.com/anthropics/anthropic-sdk-go/v2">anthropic</a>.<a href="https://pkg.go.dev/github.com/anthropics/anthropic-sdk-go/v2#OrganizationWorkspaceUpdateParams">OrganizationWorkspaceUpdateParams</a>) (\*<a href="https://pkg.go.dev/github.com/anthropics/anthropic-sdk-go/v2">anthropic</a>.<a href="https://pkg.go.dev/github.com/anthropics/anthropic-sdk-go/v2#Workspace">Workspace</a>, <a href="https://pkg.go.dev/builtin#error">error</a>)</code>
- <code title="get /v1/organizations/workspaces">client.Organization.Workspaces.<a href="https://pkg.go.dev/github.com/anthropics/anthropic-sdk-go/v2#OrganizationWorkspaceService.List">List</a>(ctx <a href="https://pkg.go.dev/context">context</a>.<a href="https://pkg.go.dev/context#Context">Context</a>, query <a href="https://pkg.go.dev/github.com/anthropics/anthropic-sdk-go/v2">anthropic</a>.<a href="https://pkg.go.dev/github.com/anthropics/anthropic-sdk-go/v2#OrganizationWorkspaceListParams">OrganizationWorkspaceListParams</a>) (\*<a href="https://pkg.go.dev/github.com/anthropics/anthropic-sdk-go/v2/packages/pagination">pagination</a>.<a href="https://pkg.go.dev/github.com/anthropics/anthropic-sdk-go/v2/packages/pagination#Page">Page</a>[<a href="https://pkg.go.dev/github.com/anthropics/anthropic-sdk-go/v2">anthropic</a>.<a href="https://pkg.go.dev/github.com/anthropics/anthropic-sdk-go/v2#Workspace">Workspace</a>], <a href="https://pkg.go.dev/builtin#error">error</a>)</code>
- <code title="post /v1/organizations/workspaces/{workspace_id}/archive">client.Organization.Workspaces.<a href="https://pkg.go.dev/github.com/anthropics/anthropic-sdk-go/v2#OrganizationWorkspaceService.Archive">Archive</a>(ctx <a href="https://pkg.go.dev/context">context</a>.<a href="https://pkg.go.dev/context#Context">Context</a>, workspaceID <a href="https://pkg.go.dev/builtin#string">string</a>) (\*<a href="https://pkg.go.dev/github.com/anthropics/anthropic-sdk-go/v2">anthropic</a>.<a href="https://pkg.go.dev/github.com/anthropics/anthropic-sdk-go/v2#Workspace">Workspace</a>, <a href="https://pkg.go.dev/builtin#error">error</a>)</code>
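
The methods above include `Archive` but no delete, so one way to clean up after a failed provisioning step is to archive the new workspace. The sketch below shows that pattern against a simplified, hypothetical `workspaceAPI` interface that omits contexts and params structs; `provision`, `fakeAPI`, and the names are illustrative assumptions.

```go
package main

import (
	"errors"
	"fmt"
)

// workspaceAPI is a hypothetical, simplified view of New and Archive.
type workspaceAPI interface {
	New(name string) (id string, err error)
	Archive(id string) error
}

// provision creates a workspace, runs setup, and archives it if setup fails.
func provision(api workspaceAPI, name string, setup func(id string) error) (string, error) {
	id, err := api.New(name)
	if err != nil {
		return "", err
	}
	if err := setup(id); err != nil {
		if archErr := api.Archive(id); archErr != nil {
			return "", fmt.Errorf("setup failed: %w; archive also failed: %v", err, archErr)
		}
		return "", fmt.Errorf("setup failed, workspace %s archived: %w", id, err)
	}
	return id, nil
}

// fakeAPI records archived IDs in memory instead of calling the service.
type fakeAPI struct{ archived []string }

func (f *fakeAPI) New(name string) (string, error) { return "ws-" + name, nil }

func (f *fakeAPI) Archive(id string) error {
	f.archived = append(f.archived, id)
	return nil
}

var errSetup = errors.New("placeholder setup error")

func main() {
	api := &fakeAPI{}
	_, err := provision(api, "demo", func(string) error { return errSetup })
	fmt.Println(errors.Is(err, errSetup), api.archived) // true [ws-demo]
}
```

The archive error is reported separately because type names such as `StorageAttachedDuringArchiveErrorDetails` suggest that archiving can itself fail.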

### RateLimits

Params Types:

- <a href="https://pkg.go.dev/github.com/anthropics/anthropic-sdk-go/v2">anthropic</a>.<a href="https://pkg.go.dev/github.com/anthropics/anthropic-sdk-go/v2#WorkspaceRateLimitType">WorkspaceRateLimitType</a>
- <a href="https://pkg.go.dev/github.com/anthropics/anthropic-sdk-go/v2">anthropic</a>.<a href="https://pkg.go.dev/github.com/anthropics/anthropic-sdk-go/v2#WorkspaceRateLimitUpdateValueParam">WorkspaceRateLimitUpdateValueParam</a>

Response Types:

- <a href="https://pkg.go.dev/github.com/anthropics/anthropic-sdk-go/v2">anthropic</a>.<a href="https://pkg.go.dev/github.com/anthropics/anthropic-sdk-go/v2#WorkspaceRateLimit">WorkspaceRateLimit</a>
- <a href="https://pkg.go.dev/github.com/anthropics/anthropic-sdk-go/v2">anthropic</a>.<a href="https://pkg.go.dev/github.com/anthropics/anthropic-sdk-go/v2#WorkspaceRateLimitOrganizationSource">WorkspaceRateLimitOrganizationSource</a>
- <a href="https://pkg.go.dev/github.com/anthropics/anthropic-sdk-go/v2">anthropic</a>.<a href="https://pkg.go.dev/github.com/anthropics/anthropic-sdk-go/v2#WorkspaceRateLimitValue">WorkspaceRateLimitValue</a>
- <a href="https://pkg.go.dev/github.com/anthropics/anthropic-sdk-go/v2">anthropic</a>.<a href="https://pkg.go.dev/github.com/anthropics/anthropic-sdk-go/v2#WorkspaceRateLimitWorkspaceSource">WorkspaceRateLimitWorkspaceSource</a>

Methods:

- <code title="post /v1/organizations/workspaces/{workspace_id}/rate_limits/{rate_limit_id}">client.Organization.Workspaces.RateLimits.<a href="https://pkg.go.dev/github.com/anthropics/anthropic-sdk-go/v2#OrganizationWorkspaceRateLimitService.Update">Update</a>(ctx <a href="https://pkg.go.dev/context">context</a>.<a href="https://pkg.go.dev/context#Context">Context</a>, rateLimitID <a href="https://pkg.go.dev/builtin#string">string</a>, params <a href="https://pkg.go.dev/github.com/anthropics/anthropic-sdk-go/v2">anthropic</a>.<a href="https://pkg.go.dev/github.com/anthropics/anthropic-sdk-go/v2#OrganizationWorkspaceRateLimitUpdateParams">OrganizationWorkspaceRateLimitUpdateParams</a>) (\*<a href="https://pkg.go.dev/github.com/anthropics/anthropic-sdk-go/v2">anthropic</a>.<a href="https://pkg.go.dev/github.com/anthropics/anthropic-sdk-go/v2#WorkspaceRateLimit">WorkspaceRateLimit</a>, <a href="https://pkg.go.dev/builtin#error">error</a>)</code>
- <code title="get /v1/organizations/workspaces/{workspace_id}/rate_limits">client.Organization.Workspaces.RateLimits.<a href="https://pkg.go.dev/github.com/anthropics/anthropic-sdk-go/v2#OrganizationWorkspaceRateLimitService.List">List</a>(ctx <a href="https://pkg.go.dev/context">context</a>.<a href="https://pkg.go.dev/context#Context">Context</a>, workspaceID <a href="https://pkg.go.dev/builtin#string">string</a>, query <a href="https://pkg.go.dev/github.com/anthropics/anthropic-sdk-go/v2">anthropic</a>.<a href="https://pkg.go.dev/github.com/anthropics/anthropic-sdk-go/v2#OrganizationWorkspaceRateLimitListParams">OrganizationWorkspaceRateLimitListParams</a>) (\*<a href="https://pkg.go.dev/github.com/anthropics/anthropic-sdk-go/v2/packages/pagination">pagination</a>.<a href="https://pkg.go.dev/github.com/anthropics/anthropic-sdk-go/v2/packages/pagination#PageCursor">PageCursor</a>[<a href="https://pkg.go.dev/github.com/anthropics/anthropic-sdk-go/v2">anthropic</a>.<a href="https://pkg.go.dev/github.com/anthropics/anthropic-sdk-go/v2#WorkspaceRateLimit">WorkspaceRateLimit</a>], <a href="https://pkg.go.dev/builtin#error">error</a>)</code>
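
`Update` addresses one rate-limit group by `rateLimitID`, which `List` supplies as each entry's `rate_limit_id`. Each value in an entry's `limits` records where it comes from in `source`, a `WorkspaceRateLimitOrganizationSource` or `WorkspaceRateLimitWorkspaceSource` whose `type` is `organization` or `workspace`; `organization` values are listed only when `include_inherited` is `true`. This sketch selects the entries with an organization-sourced value and builds their update routes; the `rateLimit` and `limitValue` types and the helper are the sketch's own stand-ins.

```go
package main

import (
	"fmt"
	"net/url"
)

// limitValue is a stand-in for one value in an entry's limits.
type limitValue struct {
	Type       string
	SourceType string // source.type: "organization" or "workspace"
}

// rateLimit is a stand-in for a listed rate-limit entry.
type rateLimit struct {
	RateLimitID string
	Limits      []limitValue
}

// overridePaths returns the POST route for each entry with an organization-sourced value.
func overridePaths(workspaceID string, limits []rateLimit) []string {
	base := "/v1/organizations/workspaces/" + url.PathEscape(workspaceID) + "/rate_limits/"
	var paths []string
	for _, l := range limits {
		for _, v := range l.Limits {
			if v.SourceType == "organization" {
				paths = append(paths, base+url.PathEscape(l.RateLimitID))
				break
			}
		}
	}
	return paths
}

func main() {
	// Placeholder data standing in for List results.
	limits := []rateLimit{
		{RateLimitID: "rl-1", Limits: []limitValue{{Type: "requests_per_minute", SourceType: "organization"}}},
		{RateLimitID: "rl-2", Limits: []limitValue{{Type: "requests_per_minute", SourceType: "workspace"}}},
	}
	fmt.Println(overridePaths("ws-1", limits))
}
```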

### Members

Response Types:

- <a href="https://pkg.go.dev/github.com/anthropics/anthropic-sdk-go/v2">anthropic</a>.<a href="https://pkg.go.dev/github.com/anthropics/anthropic-sdk-go/v2#OrganizationWorkspaceMemberRemoveResponse">OrganizationWorkspaceMemberRemoveResponse</a>

Methods:

- <code title="get /v1/organizations/workspaces/{workspace_id}/members/{user_id}">client.Organization.Workspaces.Members.<a href="https://pkg.go.dev/github.com/anthropics/anthropic-sdk-go/v2#OrganizationWorkspaceMemberService.Get">Get</a>(ctx <a href="https://pkg.go.dev/context">context</a>.<a href="https://pkg.go.dev/context#Context">Context</a>, userID <a href="https://pkg.go.dev/builtin#string">string</a>, query <a href="https://pkg.go.dev/github.com/anthropics/anthropic-sdk-go/v2">anthropic</a>.<a href="https://pkg.go.dev/github.com/anthropics/anthropic-sdk-go/v2#OrganizationWorkspaceMemberGetParams">OrganizationWorkspaceMemberGetParams</a>) (\*<a href="https://pkg.go.dev/github.com/anthropics/anthropic-sdk-go/v2">anthropic</a>.<a href="https://pkg.go.dev/github.com/anthropics/anthropic-sdk-go/v2#WorkspaceMember">WorkspaceMember</a>, <a href="https://pkg.go.dev/builtin#error">error</a>)</code>
- <code title="post /v1/organizations/workspaces/{workspace_id}/members/{user_id}">client.Organization.Workspaces.Members.<a href="https://pkg.go.dev/github.com/anthropics/anthropic-sdk-go/v2#OrganizationWorkspaceMemberService.Update">Update</a>(ctx <a href="https://pkg.go.dev/context">context</a>.<a href="https://pkg.go.dev/context#Context">Context</a>, userID <a href="https://pkg.go.dev/builtin#string">string</a>, params <a href="https://pkg.go.dev/github.com/anthropics/anthropic-sdk-go/v2">anthropic</a>.<a href="https://pkg.go.dev/github.com/anthropics/anthropic-sdk-go/v2#OrganizationWorkspaceMemberUpdateParams">OrganizationWorkspaceMemberUpdateParams</a>) (\*<a href="https://pkg.go.dev/github.com/anthropics/anthropic-sdk-go/v2">anthropic</a>.<a href="https://pkg.go.dev/github.com/anthropics/anthropic-sdk-go/v2#WorkspaceMember">WorkspaceMember</a>, <a href="https://pkg.go.dev/builtin#error">error</a>)</code>
- <code title="get /v1/organizations/workspaces/{workspace_id}/members">client.Organization.Workspaces.Members.<a href="https://pkg.go.dev/github.com/anthropics/anthropic-sdk-go/v2#OrganizationWorkspaceMemberService.List">List</a>(ctx <a href="https://pkg.go.dev/context">context</a>.<a href="https://pkg.go.dev/context#Context">Context</a>, workspaceID <a href="https://pkg.go.dev/builtin#string">string</a>, query <a href="https://pkg.go.dev/github.com/anthropics/anthropic-sdk-go/v2">anthropic</a>.<a href="https://pkg.go.dev/github.com/anthropics/anthropic-sdk-go/v2#OrganizationWorkspaceMemberListParams">OrganizationWorkspaceMemberListParams</a>) (\*<a href="https://pkg.go.dev/github.com/anthropics/anthropic-sdk-go/v2/packages/pagination">pagination</a>.<a href="https://pkg.go.dev/github.com/anthropics/anthropic-sdk-go/v2/packages/pagination#Page">Page</a>[<a href="https://pkg.go.dev/github.com/anthropics/anthropic-sdk-go/v2">anthropic</a>.<a href="https://pkg.go.dev/github.com/anthropics/anthropic-sdk-go/v2#WorkspaceMember">WorkspaceMember</a>], <a href="https://pkg.go.dev/builtin#error">error</a>)</code>
- <code title="post /v1/organizations/workspaces/{workspace_id}/members">client.Organization.Workspaces.Members.<a href="https://pkg.go.dev/github.com/anthropics/anthropic-sdk-go/v2#OrganizationWorkspaceMemberService.Add">Add</a>(ctx <a href="https://pkg.go.dev/context">context</a>.<a href="https://pkg.go.dev/context#Context">Context</a>, workspaceID <a href="https://pkg.go.dev/builtin#string">string</a>, body <a href="https://pkg.go.dev/github.com/anthropics/anthropic-sdk-go/v2">anthropic</a>.<a href="https://pkg.go.dev/github.com/anthropics/anthropic-sdk-go/v2#OrganizationWorkspaceMemberAddParams">OrganizationWorkspaceMemberAddParams</a>) (\*<a href="https://pkg.go.dev/github.com/anthropics/anthropic-sdk-go/v2">anthropic</a>.<a href="https://pkg.go.dev/github.com/anthropics/anthropic-sdk-go/v2#WorkspaceMember">WorkspaceMember</a>, <a href="https://pkg.go.dev/builtin#error">error</a>)</code>
- <code title="delete /v1/organizations/workspaces/{workspace_id}/members/{user_id}">client.Organization.Workspaces.Members.<a href="https://pkg.go.dev/github.com/anthropics/anthropic-sdk-go/v2#OrganizationWorkspaceMemberService.Remove">Remove</a>(ctx <a href="https://pkg.go.dev/context">context</a>.<a href="https://pkg.go.dev/context#Context">Context</a>, userID <a href="https://pkg.go.dev/builtin#string">string</a>, body <a href="https://pkg.go.dev/github.com/anthropics/anthropic-sdk-go/v2">anthropic</a>.<a href="https://pkg.go.dev/github.com/anthropics/anthropic-sdk-go/v2#OrganizationWorkspaceMemberRemoveParams">OrganizationWorkspaceMemberRemoveParams</a>) (\*<a href="https://pkg.go.dev/github.com/anthropics/anthropic-sdk-go/v2">anthropic</a>.<a href="https://pkg.go.dev/github.com/anthropics/anthropic-sdk-go/v2#OrganizationWorkspaceMemberRemoveResponse">OrganizationWorkspaceMemberRemoveResponse</a>, <a href="https://pkg.go.dev/builtin#error">error</a>)</code>

### ServiceAccounts

Response Types:

- <a href="https://pkg.go.dev/github.com/anthropics/anthropic-sdk-go/v2">anthropic</a>.<a href="https://pkg.go.dev/github.com/anthropics/anthropic-sdk-go/v2#OrganizationWorkspaceServiceAccountRemoveResponse">OrganizationWorkspaceServiceAccountRemoveResponse</a>

Methods:

- <code title="get /v1/organizations/workspaces/{workspace_id}/service_accounts/{service_account_id}">client.Organization.Workspaces.ServiceAccounts.<a href="https://pkg.go.dev/github.com/anthropics/anthropic-sdk-go/v2#OrganizationWorkspaceServiceAccountService.Get">Get</a>(ctx <a href="https://pkg.go.dev/context">context</a>.<a href="https://pkg.go.dev/context#Context">Context</a>, serviceAccountID <a href="https://pkg.go.dev/builtin#string">string</a>, query <a href="https://pkg.go.dev/github.com/anthropics/anthropic-sdk-go/v2">anthropic</a>.<a href="https://pkg.go.dev/github.com/anthropics/anthropic-sdk-go/v2#OrganizationWorkspaceServiceAccountGetParams">OrganizationWorkspaceServiceAccountGetParams</a>) (\*<a href="https://pkg.go.dev/github.com/anthropics/anthropic-sdk-go/v2">anthropic</a>.<a href="https://pkg.go.dev/github.com/anthropics/anthropic-sdk-go/v2#ServiceAccountWorkspaceMember">ServiceAccountWorkspaceMember</a>, <a href="https://pkg.go.dev/builtin#error">error</a>)</code>
- <code title="post /v1/organizations/workspaces/{workspace_id}/service_accounts/{service_account_id}">client.Organization.Workspaces.ServiceAccounts.<a href="https://pkg.go.dev/github.com/anthropics/anthropic-sdk-go/v2#OrganizationWorkspaceServiceAccountService.Update">Update</a>(ctx <a href="https://pkg.go.dev/context">context</a>.<a href="https://pkg.go.dev/context#Context">Context</a>, serviceAccountID <a href="https://pkg.go.dev/builtin#string">string</a>, params <a href="https://pkg.go.dev/github.com/anthropics/anthropic-sdk-go/v2">anthropic</a>.<a href="https://pkg.go.dev/github.com/anthropics/anthropic-sdk-go/v2#OrganizationWorkspaceServiceAccountUpdateParams">OrganizationWorkspaceServiceAccountUpdateParams</a>) (\*<a href="https://pkg.go.dev/github.com/anthropics/anthropic-sdk-go/v2">anthropic</a>.<a href="https://pkg.go.dev/github.com/anthropics/anthropic-sdk-go/v2#ServiceAccountWorkspaceMember">ServiceAccountWorkspaceMember</a>, <a href="https://pkg.go.dev/builtin#error">error</a>)</code>
- <code title="get /v1/organizations/workspaces/{workspace_id}/service_accounts">client.Organization.Workspaces.ServiceAccounts.<a href="https://pkg.go.dev/github.com/anthropics/anthropic-sdk-go/v2#OrganizationWorkspaceServiceAccountService.List">List</a>(ctx <a href="https://pkg.go.dev/context">context</a>.<a href="https://pkg.go.dev/context#Context">Context</a>, workspaceID <a href="https://pkg.go.dev/builtin#string">string</a>, query <a href="https://pkg.go.dev/github.com/anthropics/anthropic-sdk-go/v2">anthropic</a>.<a href="https://pkg.go.dev/github.com/anthropics/anthropic-sdk-go/v2#OrganizationWorkspaceServiceAccountListParams">OrganizationWorkspaceServiceAccountListParams</a>) (\*<a href="https://pkg.go.dev/github.com/anthropics/anthropic-sdk-go/v2/packages/pagination">pagination</a>.<a href="https://pkg.go.dev/github.com/anthropics/anthropic-sdk-go/v2/packages/pagination#PageCursor">PageCursor</a>[<a href="https://pkg.go.dev/github.com/anthropics/anthropic-sdk-go/v2">anthropic</a>.<a href="https://pkg.go.dev/github.com/anthropics/anthropic-sdk-go/v2#ServiceAccountWorkspaceMember">ServiceAccountWorkspaceMember</a>], <a href="https://pkg.go.dev/builtin#error">error</a>)</code>
- <code title="post /v1/organizations/workspaces/{workspace_id}/service_accounts">client.Organization.Workspaces.ServiceAccounts.<a href="https://pkg.go.dev/github.com/anthropics/anthropic-sdk-go/v2#OrganizationWorkspaceServiceAccountService.Add">Add</a>(ctx <a href="https://pkg.go.dev/context">context</a>.<a href="https://pkg.go.dev/context#Context">Context</a>, workspaceID <a href="https://pkg.go.dev/builtin#string">string</a>, body <a href="https://pkg.go.dev/github.com/anthropics/anthropic-sdk-go/v2">anthropic</a>.<a href="https://pkg.go.dev/github.com/anthropics/anthropic-sdk-go/v2#OrganizationWorkspaceServiceAccountAddParams">OrganizationWorkspaceServiceAccountAddParams</a>) (\*<a href="https://pkg.go.dev/github.com/anthropics/anthropic-sdk-go/v2">anthropic</a>.<a href="https://pkg.go.dev/github.com/anthropics/anthropic-sdk-go/v2#ServiceAccountWorkspaceMember">ServiceAccountWorkspaceMember</a>, <a href="https://pkg.go.dev/builtin#error">error</a>)</code>
- <code title="delete /v1/organizations/workspaces/{workspace_id}/service_accounts/{service_account_id}">client.Organization.Workspaces.ServiceAccounts.<a href="https://pkg.go.dev/github.com/anthropics/anthropic-sdk-go/v2#OrganizationWorkspaceServiceAccountService.Remove">Remove</a>(ctx <a href="https://pkg.go.dev/context">context</a>.<a href="https://pkg.go.dev/context#Context">Context</a>, serviceAccountID <a href="https://pkg.go.dev/builtin#string">string</a>, body <a href="https://pkg.go.dev/github.com/anthropics/anthropic-sdk-go/v2">anthropic</a>.<a href="https://pkg.go.dev/github.com/anthropics/anthropic-sdk-go/v2#OrganizationWorkspaceServiceAccountRemoveParams">OrganizationWorkspaceServiceAccountRemoveParams</a>) (\*<a href="https://pkg.go.dev/github.com/anthropics/anthropic-sdk-go/v2">anthropic</a>.<a href="https://pkg.go.dev/github.com/anthropics/anthropic-sdk-go/v2#OrganizationWorkspaceServiceAccountRemoveResponse">OrganizationWorkspaceServiceAccountRemoveResponse</a>, <a href="https://pkg.go.dev/builtin#error">error</a>)</code>

## RateLimits

Response Types:

- <a href="https://pkg.go.dev/github.com/anthropics/anthropic-sdk-go/v2">anthropic</a>.<a href="https://pkg.go.dev/github.com/anthropics/anthropic-sdk-go/v2#OrganizationRateLimit">OrganizationRateLimit</a>
- <a href="https://pkg.go.dev/github.com/anthropics/anthropic-sdk-go/v2">anthropic</a>.<a href="https://pkg.go.dev/github.com/anthropics/anthropic-sdk-go/v2#OrganizationRateLimitBatchGroup">OrganizationRateLimitBatchGroup</a>
- <a href="https://pkg.go.dev/github.com/anthropics/anthropic-sdk-go/v2">anthropic</a>.<a href="https://pkg.go.dev/github.com/anthropics/anthropic-sdk-go/v2#OrganizationRateLimitFilesGroup">OrganizationRateLimitFilesGroup</a>
- <a href="https://pkg.go.dev/github.com/anthropics/anthropic-sdk-go/v2">anthropic</a>.<a href="https://pkg.go.dev/github.com/anthropics/anthropic-sdk-go/v2#OrganizationRateLimitModelGroup">OrganizationRateLimitModelGroup</a>
- <a href="https://pkg.go.dev/github.com/anthropics/anthropic-sdk-go/v2">anthropic</a>.<a href="https://pkg.go.dev/github.com/anthropics/anthropic-sdk-go/v2#OrganizationRateLimitSkillsGroup">OrganizationRateLimitSkillsGroup</a>
- <a href="https://pkg.go.dev/github.com/anthropics/anthropic-sdk-go/v2">anthropic</a>.<a href="https://pkg.go.dev/github.com/anthropics/anthropic-sdk-go/v2#OrganizationRateLimitTokenCountGroup">OrganizationRateLimitTokenCountGroup</a>
- <a href="https://pkg.go.dev/github.com/anthropics/anthropic-sdk-go/v2">anthropic</a>.<a href="https://pkg.go.dev/github.com/anthropics/anthropic-sdk-go/v2#OrganizationRateLimitValue">OrganizationRateLimitValue</a>
- <a href="https://pkg.go.dev/github.com/anthropics/anthropic-sdk-go/v2">anthropic</a>.<a href="https://pkg.go.dev/github.com/anthropics/anthropic-sdk-go/v2#OrganizationRateLimitWebSearchGroup">OrganizationRateLimitWebSearchGroup</a>

Methods:

- <code title="get /v1/organizations/rate_limits">client.Organization.RateLimits.<a href="https://pkg.go.dev/github.com/anthropics/anthropic-sdk-go/v2#OrganizationRateLimitService.List">List</a>(ctx <a href="https://pkg.go.dev/context">context</a>.<a href="https://pkg.go.dev/context#Context">Context</a>, query <a href="https://pkg.go.dev/github.com/anthropics/anthropic-sdk-go/v2">anthropic</a>.<a href="https://pkg.go.dev/github.com/anthropics/anthropic-sdk-go/v2#OrganizationRateLimitListParams">OrganizationRateLimitListParams</a>) (\*<a href="https://pkg.go.dev/github.com/anthropics/anthropic-sdk-go/v2/packages/pagination">pagination</a>.<a href="https://pkg.go.dev/github.com/anthropics/anthropic-sdk-go/v2/packages/pagination#PageCursor">PageCursor</a>[<a href="https://pkg.go.dev/github.com/anthropics/anthropic-sdk-go/v2">anthropic</a>.<a href="https://pkg.go.dev/github.com/anthropics/anthropic-sdk-go/v2#OrganizationRateLimit">OrganizationRateLimit</a>], <a href="https://pkg.go.dev/builtin#error">error</a>)</code>

## ComplianceSettings

Params Types:

- <a href="https://pkg.go.dev/github.com/anthropics/anthropic-sdk-go/v2">anthropic</a>.<a href="https://pkg.go.dev/github.com/anthropics/anthropic-sdk-go/v2#ComplianceSettingsStateDisabledParam">ComplianceSettingsStateDisabledParam</a>
- <a href="https://pkg.go.dev/github.com/anthropics/anthropic-sdk-go/v2">anthropic</a>.<a href="https://pkg.go.dev/github.com/anthropics/anthropic-sdk-go/v2#ComplianceSettingsStateEnabledParam">ComplianceSettingsStateEnabledParam</a>
- <a href="https://pkg.go.dev/github.com/anthropics/anthropic-sdk-go/v2">anthropic</a>.<a href="https://pkg.go.dev/github.com/anthropics/anthropic-sdk-go/v2#ComplianceSettingsStateParamUnion">ComplianceSettingsStateParamUnion</a>

Response Types:

- <a href="https://pkg.go.dev/github.com/anthropics/anthropic-sdk-go/v2">anthropic</a>.<a href="https://pkg.go.dev/github.com/anthropics/anthropic-sdk-go/v2#ComplianceAPIInUseErrorDetails">ComplianceAPIInUseErrorDetails</a>
- <a href="https://pkg.go.dev/github.com/anthropics/anthropic-sdk-go/v2">anthropic</a>.<a href="https://pkg.go.dev/github.com/anthropics/anthropic-sdk-go/v2#ComplianceSettingsStateUnion">ComplianceSettingsStateUnion</a>
- <a href="https://pkg.go.dev/github.com/anthropics/anthropic-sdk-go/v2">anthropic</a>.<a href="https://pkg.go.dev/github.com/anthropics/anthropic-sdk-go/v2#ComplianceSettingsStateDisabled">ComplianceSettingsStateDisabled</a>
- <a href="https://pkg.go.dev/github.com/anthropics/anthropic-sdk-go/v2">anthropic</a>.<a href="https://pkg.go.dev/github.com/anthropics/anthropic-sdk-go/v2#ComplianceSettingsStateEnabled">ComplianceSettingsStateEnabled</a>
- <a href="https://pkg.go.dev/github.com/anthropics/anthropic-sdk-go/v2">anthropic</a>.<a href="https://pkg.go.dev/github.com/anthropics/anthropic-sdk-go/v2#OrganizationComplianceSettings">OrganizationComplianceSettings</a>

Methods:

- <code title="get /v1/organizations/compliance_settings">client.Organization.ComplianceSettings.<a href="https://pkg.go.dev/github.com/anthropics/anthropic-sdk-go/v2#OrganizationComplianceSettingService.Get">Get</a>(ctx <a href="https://pkg.go.dev/context">context</a>.<a href="https://pkg.go.dev/context#Context">Context</a>) (\*<a href="https://pkg.go.dev/github.com/anthropics/anthropic-sdk-go/v2">anthropic</a>.<a href="https://pkg.go.dev/github.com/anthropics/anthropic-sdk-go/v2#OrganizationComplianceSettings">OrganizationComplianceSettings</a>, <a href="https://pkg.go.dev/builtin#error">error</a>)</code>
- <code title="post /v1/organizations/compliance_settings">client.Organization.ComplianceSettings.<a href="https://pkg.go.dev/github.com/anthropics/anthropic-sdk-go/v2#OrganizationComplianceSettingService.Update">Update</a>(ctx <a href="https://pkg.go.dev/context">context</a>.<a href="https://pkg.go.dev/context#Context">Context</a>, body <a href="https://pkg.go.dev/github.com/anthropics/anthropic-sdk-go/v2">anthropic</a>.<a href="https://pkg.go.dev/github.com/anthropics/anthropic-sdk-go/v2#OrganizationComplianceSettingUpdateParams">OrganizationComplianceSettingUpdateParams</a>) (\*<a href="https://pkg.go.dev/github.com/anthropics/anthropic-sdk-go/v2">anthropic</a>.<a href="https://pkg.go.dev/github.com/anthropics/anthropic-sdk-go/v2#OrganizationComplianceSettings">OrganizationComplianceSettings</a>, <a href="https://pkg.go.dev/builtin#error">error</a>)</code>

## Analytics

Params Types:

- <a href="https://pkg.go.dev/github.com/anthropics/anthropic-sdk-go/v2">anthropic</a>.<a href="https://pkg.go.dev/github.com/anthropics/anthropic-sdk-go/v2#AnalyticsArtifactGroupBy">AnalyticsArtifactGroupBy</a>
- <a href="https://pkg.go.dev/github.com/anthropics/anthropic-sdk-go/v2">anthropic</a>.<a href="https://pkg.go.dev/github.com/anthropics/anthropic-sdk-go/v2#AnalyticsConnectorGroupBy">AnalyticsConnectorGroupBy</a>
- <a href="https://pkg.go.dev/github.com/anthropics/anthropic-sdk-go/v2">anthropic</a>.<a href="https://pkg.go.dev/github.com/anthropics/anthropic-sdk-go/v2#AnalyticsOrder">AnalyticsOrder</a>
- <a href="https://pkg.go.dev/github.com/anthropics/anthropic-sdk-go/v2">anthropic</a>.<a href="https://pkg.go.dev/github.com/anthropics/anthropic-sdk-go/v2#AnalyticsPluginGroupBy">AnalyticsPluginGroupBy</a>
- <a href="https://pkg.go.dev/github.com/anthropics/anthropic-sdk-go/v2">anthropic</a>.<a href="https://pkg.go.dev/github.com/anthropics/anthropic-sdk-go/v2#AnalyticsProjectGroupBy">AnalyticsProjectGroupBy</a>
- <a href="https://pkg.go.dev/github.com/anthropics/anthropic-sdk-go/v2">anthropic</a>.<a href="https://pkg.go.dev/github.com/anthropics/anthropic-sdk-go/v2#AnalyticsSkillGroupBy">AnalyticsSkillGroupBy</a>
- <a href="https://pkg.go.dev/github.com/anthropics/anthropic-sdk-go/v2">anthropic</a>.<a href="https://pkg.go.dev/github.com/anthropics/anthropic-sdk-go/v2#AnalyticsUserGroupBy">AnalyticsUserGroupBy</a>

Response Types:

- <a href="https://pkg.go.dev/github.com/anthropics/anthropic-sdk-go/v2">anthropic</a>.<a href="https://pkg.go.dev/github.com/anthropics/anthropic-sdk-go/v2#AnalyticsArtifactActivity">AnalyticsArtifactActivity</a>
- <a href="https://pkg.go.dev/github.com/anthropics/anthropic-sdk-go/v2">anthropic</a>.<a href="https://pkg.go.dev/github.com/anthropics/anthropic-sdk-go/v2#AnalyticsChatCoworkUnifiedChatMetrics">AnalyticsChatCoworkUnifiedChatMetrics</a>
- <a href="https://pkg.go.dev/github.com/anthropics/anthropic-sdk-go/v2">anthropic</a>.<a href="https://pkg.go.dev/github.com/anthropics/anthropic-sdk-go/v2#AnalyticsChatCoworkUnifiedMetrics">AnalyticsChatCoworkUnifiedMetrics</a>
- <a href="https://pkg.go.dev/github.com/anthropics/anthropic-sdk-go/v2">anthropic</a>.<a href="https://pkg.go.dev/github.com/anthropics/anthropic-sdk-go/v2#AnalyticsChatCoworkUnifiedSessionsMetrics">AnalyticsChatCoworkUnifiedSessionsMetrics</a>
- <a href="https://pkg.go.dev/github.com/anthropics/anthropic-sdk-go/v2">anthropic</a>.<a href="https://pkg.go.dev/github.com/anthropics/anthropic-sdk-go/v2#AnalyticsChatMetrics">AnalyticsChatMetrics</a>
- <a href="https://pkg.go.dev/github.com/anthropics/anthropic-sdk-go/v2">anthropic</a>.<a href="https://pkg.go.dev/github.com/anthropics/anthropic-sdk-go/v2#AnalyticsClaudeCodeMetrics">AnalyticsClaudeCodeMetrics</a>
- <a href="https://pkg.go.dev/github.com/anthropics/anthropic-sdk-go/v2">anthropic</a>.<a href="https://pkg.go.dev/github.com/anthropics/anthropic-sdk-go/v2#AnalyticsClaudeTagMetrics">AnalyticsClaudeTagMetrics</a>
- <a href="https://pkg.go.dev/github.com/anthropics/anthropic-sdk-go/v2">anthropic</a>.<a href="https://pkg.go.dev/github.com/anthropics/anthropic-sdk-go/v2#AnalyticsConnectorActivity">AnalyticsConnectorActivity</a>
- <a href="https://pkg.go.dev/github.com/anthropics/anthropic-sdk-go/v2">anthropic</a>.<a href="https://pkg.go.dev/github.com/anthropics/anthropic-sdk-go/v2#AnalyticsConnectorChatCoworkUnifiedChatMetrics">AnalyticsConnectorChatCoworkUnifiedChatMetrics</a>
- <a href="https://pkg.go.dev/github.com/anthropics/anthropic-sdk-go/v2">anthropic</a>.<a href="https://pkg.go.dev/github.com/anthropics/anthropic-sdk-go/v2#AnalyticsConnectorChatCoworkUnifiedMetrics">AnalyticsConnectorChatCoworkUnifiedMetrics</a>
- <a href="https://pkg.go.dev/github.com/anthropics/anthropic-sdk-go/v2">anthropic</a>.<a href="https://pkg.go.dev/github.com/anthropics/anthropic-sdk-go/v2#AnalyticsConnectorChatCoworkUnifiedSessionsMetrics">AnalyticsConnectorChatCoworkUnifiedSessionsMetrics</a>
- <a href="https://pkg.go.dev/github.com/anthropics/anthropic-sdk-go/v2">anthropic</a>.<a href="https://pkg.go.dev/github.com/anthropics/anthropic-sdk-go/v2#AnalyticsConnectorChatMetrics">AnalyticsConnectorChatMetrics</a>
- <a href="https://pkg.go.dev/github.com/anthropics/anthropic-sdk-go/v2">anthropic</a>.<a href="https://pkg.go.dev/github.com/anthropics/anthropic-sdk-go/v2#AnalyticsConnectorClaudeCodeMetrics">AnalyticsConnectorClaudeCodeMetrics</a>
- <a href="https://pkg.go.dev/github.com/anthropics/anthropic-sdk-go/v2">anthropic</a>.<a href="https://pkg.go.dev/github.com/anthropics/anthropic-sdk-go/v2#AnalyticsConnectorCoworkMetrics">AnalyticsConnectorCoworkMetrics</a>
- <a href="https://pkg.go.dev/github.com/anthropics/anthropic-sdk-go/v2">anthropic</a>.<a href="https://pkg.go.dev/github.com/anthropics/anthropic-sdk-go/v2#AnalyticsConnectorOfficeMetrics">AnalyticsConnectorOfficeMetrics</a>
- <a href="https://pkg.go.dev/github.com/anthropics/anthropic-sdk-go/v2">anthropic</a>.<a href="https://pkg.go.dev/github.com/anthropics/anthropic-sdk-go/v2#AnalyticsConnectorOfficeProductMetrics">AnalyticsConnectorOfficeProductMetrics</a>
- <a href="https://pkg.go.dev/github.com/anthropics/anthropic-sdk-go/v2">anthropic</a>.<a href="https://pkg.go.dev/github.com/anthropics/anthropic-sdk-go/v2#AnalyticsCoreCodeMetrics">AnalyticsCoreCodeMetrics</a>
- <a href="https://pkg.go.dev/github.com/anthropics/anthropic-sdk-go/v2">anthropic</a>.<a href="https://pkg.go.dev/github.com/anthropics/anthropic-sdk-go/v2#AnalyticsCoworkMetrics">AnalyticsCoworkMetrics</a>
- <a href="https://pkg.go.dev/github.com/anthropics/anthropic-sdk-go/v2">anthropic</a>.<a href="https://pkg.go.dev/github.com/anthropics/anthropic-sdk-go/v2#AnalyticsDesignMetrics">AnalyticsDesignMetrics</a>
- <a href="https://pkg.go.dev/github.com/anthropics/anthropic-sdk-go/v2">anthropic</a>.<a href="https://pkg.go.dev/github.com/anthropics/anthropic-sdk-go/v2#AnalyticsLinesOfCode">AnalyticsLinesOfCode</a>
- <a href="https://pkg.go.dev/github.com/anthropics/anthropic-sdk-go/v2">anthropic</a>.<a href="https://pkg.go.dev/github.com/anthropics/anthropic-sdk-go/v2#AnalyticsOfficeMetrics">AnalyticsOfficeMetrics</a>
- <a href="https://pkg.go.dev/github.com/anthropics/anthropic-sdk-go/v2">anthropic</a>.<a href="https://pkg.go.dev/github.com/anthropics/anthropic-sdk-go/v2#AnalyticsOfficeProductMetrics">AnalyticsOfficeProductMetrics</a>
- <a href="https://pkg.go.dev/github.com/anthropics/anthropic-sdk-go/v2">anthropic</a>.<a href="https://pkg.go.dev/github.com/anthropics/anthropic-sdk-go/v2#AnalyticsPluginActivity">AnalyticsPluginActivity</a>
- <a href="https://pkg.go.dev/github.com/anthropics/anthropic-sdk-go/v2">anthropic</a>.<a href="https://pkg.go.dev/github.com/anthropics/anthropic-sdk-go/v2#AnalyticsPluginChatCoworkUnifiedMetrics">AnalyticsPluginChatCoworkUnifiedMetrics</a>
- <a href="https://pkg.go.dev/github.com/anthropics/anthropic-sdk-go/v2">anthropic</a>.<a href="https://pkg.go.dev/github.com/anthropics/anthropic-sdk-go/v2#AnalyticsPluginClaudeCodeMetrics">AnalyticsPluginClaudeCodeMetrics</a>
- <a href="https://pkg.go.dev/github.com/anthropics/anthropic-sdk-go/v2">anthropic</a>.<a href="https://pkg.go.dev/github.com/anthropics/anthropic-sdk-go/v2#AnalyticsPluginCoworkMetrics">AnalyticsPluginCoworkMetrics</a>
- <a href="https://pkg.go.dev/github.com/anthropics/anthropic-sdk-go/v2">anthropic</a>.<a href="https://pkg.go.dev/github.com/anthropics/anthropic-sdk-go/v2#AnalyticsProjectActivity">AnalyticsProjectActivity</a>
- <a href="https://pkg.go.dev/github.com/anthropics/anthropic-sdk-go/v2">anthropic</a>.<a href="https://pkg.go.dev/github.com/anthropics/anthropic-sdk-go/v2#AnalyticsScienceMetrics">AnalyticsScienceMetrics</a>
- <a href="https://pkg.go.dev/github.com/anthropics/anthropic-sdk-go/v2">anthropic</a>.<a href="https://pkg.go.dev/github.com/anthropics/anthropic-sdk-go/v2#AnalyticsSingleDayActivitySummary">AnalyticsSingleDayActivitySummary</a>
- <a href="https://pkg.go.dev/github.com/anthropics/anthropic-sdk-go/v2">anthropic</a>.<a href="https://pkg.go.dev/github.com/anthropics/anthropic-sdk-go/v2#AnalyticsSkillActivity">AnalyticsSkillActivity</a>
- <a href="https://pkg.go.dev/github.com/anthropics/anthropic-sdk-go/v2">anthropic</a>.<a href="https://pkg.go.dev/github.com/anthropics/anthropic-sdk-go/v2#AnalyticsSkillChatCoworkUnifiedChatMetrics">AnalyticsSkillChatCoworkUnifiedChatMetrics</a>
- <a href="https://pkg.go.dev/github.com/anthropics/anthropic-sdk-go/v2">anthropic</a>.<a href="https://pkg.go.dev/github.com/anthropics/anthropic-sdk-go/v2#AnalyticsSkillChatCoworkUnifiedMetrics">AnalyticsSkillChatCoworkUnifiedMetrics</a>
- <a href="https://pkg.go.dev/github.com/anthropics/anthropic-sdk-go/v2">anthropic</a>.<a href="https://pkg.go.dev/github.com/anthropics/anthropic-sdk-go/v2#AnalyticsSkillChatCoworkUnifiedSessionsMetrics">AnalyticsSkillChatCoworkUnifiedSessionsMetrics</a>
- <a href="https://pkg.go.dev/github.com/anthropics/anthropic-sdk-go/v2">anthropic</a>.<a href="https://pkg.go.dev/github.com/anthropics/anthropic-sdk-go/v2#AnalyticsSkillChatMetrics">AnalyticsSkillChatMetrics</a>
- <a href="https://pkg.go.dev/github.com/anthropics/anthropic-sdk-go/v2">anthropic</a>.<a href="https://pkg.go.dev/github.com/anthropics/anthropic-sdk-go/v2#AnalyticsSkillClaudeCodeMetrics">AnalyticsSkillClaudeCodeMetrics</a>
- <a href="https://pkg.go.dev/github.com/anthropics/anthropic-sdk-go/v2">anthropic</a>.<a href="https://pkg.go.dev/github.com/anthropics/anthropic-sdk-go/v2#AnalyticsSkillCoworkMetrics">AnalyticsSkillCoworkMetrics</a>
- <a href="https://pkg.go.dev/github.com/anthropics/anthropic-sdk-go/v2">anthropic</a>.<a href="https://pkg.go.dev/github.com/anthropics/anthropic-sdk-go/v2#AnalyticsSkillOfficeMetrics">AnalyticsSkillOfficeMetrics</a>
- <a href="https://pkg.go.dev/github.com/anthropics/anthropic-sdk-go/v2">anthropic</a>.<a href="https://pkg.go.dev/github.com/anthropics/anthropic-sdk-go/v2#AnalyticsSkillOfficeProductMetrics">AnalyticsSkillOfficeProductMetrics</a>
- <a href="https://pkg.go.dev/github.com/anthropics/anthropic-sdk-go/v2">anthropic</a>.<a href="https://pkg.go.dev/github.com/anthropics/anthropic-sdk-go/v2#AnalyticsToolActionCounts">AnalyticsToolActionCounts</a>
- <a href="https://pkg.go.dev/github.com/anthropics/anthropic-sdk-go/v2">anthropic</a>.<a href="https://pkg.go.dev/github.com/anthropics/anthropic-sdk-go/v2#AnalyticsToolActions">AnalyticsToolActions</a>
- <a href="https://pkg.go.dev/github.com/anthropics/anthropic-sdk-go/v2">anthropic</a>.<a href="https://pkg.go.dev/github.com/anthropics/anthropic-sdk-go/v2#AnalyticsUser">AnalyticsUser</a>
- <a href="https://pkg.go.dev/github.com/anthropics/anthropic-sdk-go/v2">anthropic</a>.<a href="https://pkg.go.dev/github.com/anthropics/anthropic-sdk-go/v2#AnalyticsUserActivity">AnalyticsUserActivity</a>

### Summaries

Methods:

- <code title="get /v1/organizations/analytics/summaries">client.Organization.Analytics.Summaries.<a href="https://pkg.go.dev/github.com/anthropics/anthropic-sdk-go/v2#OrganizationAnalyticsSummaryService.List">List</a>(ctx <a href="https://pkg.go.dev/context">context</a>.<a href="https://pkg.go.dev/context#Context">Context</a>, query <a href="https://pkg.go.dev/github.com/anthropics/anthropic-sdk-go/v2">anthropic</a>.<a href="https://pkg.go.dev/github.com/anthropics/anthropic-sdk-go/v2#OrganizationAnalyticsSummaryListParams">OrganizationAnalyticsSummaryListParams</a>) (\*<a href="https://pkg.go.dev/github.com/anthropics/anthropic-sdk-go/v2/packages/pagination">pagination</a>.<a href="https://pkg.go.dev/github.com/anthropics/anthropic-sdk-go/v2/packages/pagination#PageCursor">PageCursor</a>[<a href="https://pkg.go.dev/github.com/anthropics/anthropic-sdk-go/v2">anthropic</a>.<a href="https://pkg.go.dev/github.com/anthropics/anthropic-sdk-go/v2#AnalyticsSingleDayActivitySummary">AnalyticsSingleDayActivitySummary</a>], <a href="https://pkg.go.dev/builtin#error">error</a>)</code>

### Users

Methods:

- <code title="get /v1/organizations/analytics/users">client.Organization.Analytics.Users.<a href="https://pkg.go.dev/github.com/anthropics/anthropic-sdk-go/v2#OrganizationAnalyticsUserService.List">List</a>(ctx <a href="https://pkg.go.dev/context">context</a>.<a href="https://pkg.go.dev/context#Context">Context</a>, query <a href="https://pkg.go.dev/github.com/anthropics/anthropic-sdk-go/v2">anthropic</a>.<a href="https://pkg.go.dev/github.com/anthropics/anthropic-sdk-go/v2#OrganizationAnalyticsUserListParams">OrganizationAnalyticsUserListParams</a>) (\*<a href="https://pkg.go.dev/github.com/anthropics/anthropic-sdk-go/v2/packages/pagination">pagination</a>.<a href="https://pkg.go.dev/github.com/anthropics/anthropic-sdk-go/v2/packages/pagination#PageCursor">PageCursor</a>[<a href="https://pkg.go.dev/github.com/anthropics/anthropic-sdk-go/v2">anthropic</a>.<a href="https://pkg.go.dev/github.com/anthropics/anthropic-sdk-go/v2#AnalyticsUserActivity">AnalyticsUserActivity</a>], <a href="https://pkg.go.dev/builtin#error">error</a>)</code>

### Apps

#### Chat

##### Projects

Methods:

- <code title="get /v1/organizations/analytics/apps/chat/projects">client.Organization.Analytics.Apps.Chat.Projects.<a href="https://pkg.go.dev/github.com/anthropics/anthropic-sdk-go/v2#OrganizationAnalyticsAppChatProjectService.List">List</a>(ctx <a href="https://pkg.go.dev/context">context</a>.<a href="https://pkg.go.dev/context#Context">Context</a>, query <a href="https://pkg.go.dev/github.com/anthropics/anthropic-sdk-go/v2">anthropic</a>.<a href="https://pkg.go.dev/github.com/anthropics/anthropic-sdk-go/v2#OrganizationAnalyticsAppChatProjectListParams">OrganizationAnalyticsAppChatProjectListParams</a>) (\*<a href="https://pkg.go.dev/github.com/anthropics/anthropic-sdk-go/v2/packages/pagination">pagination</a>.<a href="https://pkg.go.dev/github.com/anthropics/anthropic-sdk-go/v2/packages/pagination#PageCursor">PageCursor</a>[<a href="https://pkg.go.dev/github.com/anthropics/anthropic-sdk-go/v2">anthropic</a>.<a href="https://pkg.go.dev/github.com/anthropics/anthropic-sdk-go/v2#AnalyticsProjectActivity">AnalyticsProjectActivity</a>], <a href="https://pkg.go.dev/builtin#error">error</a>)</code>

### Connectors

Methods:

- <code title="get /v1/organizations/analytics/connectors">client.Organization.Analytics.Connectors.<a href="https://pkg.go.dev/github.com/anthropics/anthropic-sdk-go/v2#OrganizationAnalyticsConnectorService.List">List</a>(ctx <a href="https://pkg.go.dev/context">context</a>.<a href="https://pkg.go.dev/context#Context">Context</a>, query <a href="https://pkg.go.dev/github.com/anthropics/anthropic-sdk-go/v2">anthropic</a>.<a href="https://pkg.go.dev/github.com/anthropics/anthropic-sdk-go/v2#OrganizationAnalyticsConnectorListParams">OrganizationAnalyticsConnectorListParams</a>) (\*<a href="https://pkg.go.dev/github.com/anthropics/anthropic-sdk-go/v2/packages/pagination">pagination</a>.<a href="https://pkg.go.dev/github.com/anthropics/anthropic-sdk-go/v2/packages/pagination#PageCursor">PageCursor</a>[<a href="https://pkg.go.dev/github.com/anthropics/anthropic-sdk-go/v2">anthropic</a>.<a href="https://pkg.go.dev/github.com/anthropics/anthropic-sdk-go/v2#AnalyticsConnectorActivity">AnalyticsConnectorActivity</a>], <a href="https://pkg.go.dev/builtin#error">error</a>)</code>

### Plugins

Methods:

- <code title="get /v1/organizations/analytics/plugins">client.Organization.Analytics.Plugins.<a href="https://pkg.go.dev/github.com/anthropics/anthropic-sdk-go/v2#OrganizationAnalyticsPluginService.List">List</a>(ctx <a href="https://pkg.go.dev/context">context</a>.<a href="https://pkg.go.dev/context#Context">Context</a>, query <a href="https://pkg.go.dev/github.com/anthropics/anthropic-sdk-go/v2">anthropic</a>.<a href="https://pkg.go.dev/github.com/anthropics/anthropic-sdk-go/v2#OrganizationAnalyticsPluginListParams">OrganizationAnalyticsPluginListParams</a>) (\*<a href="https://pkg.go.dev/github.com/anthropics/anthropic-sdk-go/v2/packages/pagination">pagination</a>.<a href="https://pkg.go.dev/github.com/anthropics/anthropic-sdk-go/v2/packages/pagination#PageCursor">PageCursor</a>[<a href="https://pkg.go.dev/github.com/anthropics/anthropic-sdk-go/v2">anthropic</a>.<a href="https://pkg.go.dev/github.com/anthropics/anthropic-sdk-go/v2#AnalyticsPluginActivity">AnalyticsPluginActivity</a>], <a href="https://pkg.go.dev/builtin#error">error</a>)</code>

### Skills

Methods:

- <code title="get /v1/organizations/analytics/skills">client.Organization.Analytics.Skills.<a href="https://pkg.go.dev/github.com/anthropics/anthropic-sdk-go/v2#OrganizationAnalyticsSkillService.List">List</a>(ctx <a href="https://pkg.go.dev/context">context</a>.<a href="https://pkg.go.dev/context#Context">Context</a>, query <a href="https://pkg.go.dev/github.com/anthropics/anthropic-sdk-go/v2">anthropic</a>.<a href="https://pkg.go.dev/github.com/anthropics/anthropic-sdk-go/v2#OrganizationAnalyticsSkillListParams">OrganizationAnalyticsSkillListParams</a>) (\*<a href="https://pkg.go.dev/github.com/anthropics/anthropic-sdk-go/v2/packages/pagination">pagination</a>.<a href="https://pkg.go.dev/github.com/anthropics/anthropic-sdk-go/v2/packages/pagination#PageCursor">PageCursor</a>[<a href="https://pkg.go.dev/github.com/anthropics/anthropic-sdk-go/v2">anthropic</a>.<a href="https://pkg.go.dev/github.com/anthropics/anthropic-sdk-go/v2#AnalyticsSkillActivity">AnalyticsSkillActivity</a>], <a href="https://pkg.go.dev/builtin#error">error</a>)</code>

### Artifacts

Methods:

- <code title="get /v1/organizations/analytics/artifacts">client.Organization.Analytics.Artifacts.<a href="https://pkg.go.dev/github.com/anthropics/anthropic-sdk-go/v2#OrganizationAnalyticsArtifactService.List">List</a>(ctx <a href="https://pkg.go.dev/context">context</a>.<a href="https://pkg.go.dev/context#Context">Context</a>, query <a href="https://pkg.go.dev/github.com/anthropics/anthropic-sdk-go/v2">anthropic</a>.<a href="https://pkg.go.dev/github.com/anthropics/anthropic-sdk-go/v2#OrganizationAnalyticsArtifactListParams">OrganizationAnalyticsArtifactListParams</a>) (\*<a href="https://pkg.go.dev/github.com/anthropics/anthropic-sdk-go/v2/packages/pagination">pagination</a>.<a href="https://pkg.go.dev/github.com/anthropics/anthropic-sdk-go/v2/packages/pagination#PageCursor">PageCursor</a>[<a href="https://pkg.go.dev/github.com/anthropics/anthropic-sdk-go/v2">anthropic</a>.<a href="https://pkg.go.dev/github.com/anthropics/anthropic-sdk-go/v2#AnalyticsArtifactActivity">AnalyticsArtifactActivity</a>], <a href="https://pkg.go.dev/builtin#error">error</a>)</code>

## SpendLimits

Params Types:

- <a href="https://pkg.go.dev/github.com/anthropics/anthropic-sdk-go/v2">anthropic</a>.<a href="https://pkg.go.dev/github.com/anthropics/anthropic-sdk-go/v2#SpendLimitPeriod">SpendLimitPeriod</a>

Response Types:

- <a href="https://pkg.go.dev/github.com/anthropics/anthropic-sdk-go/v2">anthropic</a>.<a href="https://pkg.go.dev/github.com/anthropics/anthropic-sdk-go/v2#SpendLimit">SpendLimit</a>
- <a href="https://pkg.go.dev/github.com/anthropics/anthropic-sdk-go/v2">anthropic</a>.<a href="https://pkg.go.dev/github.com/anthropics/anthropic-sdk-go/v2#SpendLimitAutoRaise">SpendLimitAutoRaise</a>
- <a href="https://pkg.go.dev/github.com/anthropics/anthropic-sdk-go/v2">anthropic</a>.<a href="https://pkg.go.dev/github.com/anthropics/anthropic-sdk-go/v2#SpendLimitAutoRaiseRevertsToUnion">SpendLimitAutoRaiseRevertsToUnion</a>
- <a href="https://pkg.go.dev/github.com/anthropics/anthropic-sdk-go/v2">anthropic</a>.<a href="https://pkg.go.dev/github.com/anthropics/anthropic-sdk-go/v2#SpendLimitAutoRaiseRevertsToAmount">SpendLimitAutoRaiseRevertsToAmount</a>
- <a href="https://pkg.go.dev/github.com/anthropics/anthropic-sdk-go/v2">anthropic</a>.<a href="https://pkg.go.dev/github.com/anthropics/anthropic-sdk-go/v2#SpendLimitAutoRaiseRevertsToInherited">SpendLimitAutoRaiseRevertsToInherited</a>
- <a href="https://pkg.go.dev/github.com/anthropics/anthropic-sdk-go/v2">anthropic</a>.<a href="https://pkg.go.dev/github.com/anthropics/anthropic-sdk-go/v2#SpendLimitOrganizationScope">SpendLimitOrganizationScope</a>
- <a href="https://pkg.go.dev/github.com/anthropics/anthropic-sdk-go/v2">anthropic</a>.<a href="https://pkg.go.dev/github.com/anthropics/anthropic-sdk-go/v2#SpendLimitOrganizationServiceScope">SpendLimitOrganizationServiceScope</a>
- <a href="https://pkg.go.dev/github.com/anthropics/anthropic-sdk-go/v2">anthropic</a>.<a href="https://pkg.go.dev/github.com/anthropics/anthropic-sdk-go/v2#SpendLimitPeriod">SpendLimitPeriod</a>
- <a href="https://pkg.go.dev/github.com/anthropics/anthropic-sdk-go/v2">anthropic</a>.<a href="https://pkg.go.dev/github.com/anthropics/anthropic-sdk-go/v2#SpendLimitRBACGroupScope">SpendLimitRBACGroupScope</a>
- <a href="https://pkg.go.dev/github.com/anthropics/anthropic-sdk-go/v2">anthropic</a>.<a href="https://pkg.go.dev/github.com/anthropics/anthropic-sdk-go/v2#SpendLimitScopedAPIKeyActor">SpendLimitScopedAPIKeyActor</a>
- <a href="https://pkg.go.dev/github.com/anthropics/anthropic-sdk-go/v2">anthropic</a>.<a href="https://pkg.go.dev/github.com/anthropics/anthropic-sdk-go/v2#SpendLimitSeatTierScope">SpendLimitSeatTierScope</a>
- <a href="https://pkg.go.dev/github.com/anthropics/anthropic-sdk-go/v2">anthropic</a>.<a href="https://pkg.go.dev/github.com/anthropics/anthropic-sdk-go/v2#SpendLimitUsageTierScope">SpendLimitUsageTierScope</a>
- <a href="https://pkg.go.dev/github.com/anthropics/anthropic-sdk-go/v2">anthropic</a>.<a href="https://pkg.go.dev/github.com/anthropics/anthropic-sdk-go/v2#SpendLimitUserActor">SpendLimitUserActor</a>
- <a href="https://pkg.go.dev/github.com/anthropics/anthropic-sdk-go/v2">anthropic</a>.<a href="https://pkg.go.dev/github.com/anthropics/anthropic-sdk-go/v2#SpendLimitUserScope">SpendLimitUserScope</a>
- <a href="https://pkg.go.dev/github.com/anthropics/anthropic-sdk-go/v2">anthropic</a>.<a href="https://pkg.go.dev/github.com/anthropics/anthropic-sdk-go/v2#SpendLimitWorkspaceScope">SpendLimitWorkspaceScope</a>
- <a href="https://pkg.go.dev/github.com/anthropics/anthropic-sdk-go/v2">anthropic</a>.<a href="https://pkg.go.dev/github.com/anthropics/anthropic-sdk-go/v2#SpendSummary">SpendSummary</a>

### Effective

Methods:

- <code title="get /v1/organizations/spend_limits/effective">client.Organization.SpendLimits.Effective.<a href="https://pkg.go.dev/github.com/anthropics/anthropic-sdk-go/v2#OrganizationSpendLimitEffectiveService.List">List</a>(ctx <a href="https://pkg.go.dev/context">context</a>.<a href="https://pkg.go.dev/context#Context">Context</a>, query <a href="https://pkg.go.dev/github.com/anthropics/anthropic-sdk-go/v2">anthropic</a>.<a href="https://pkg.go.dev/github.com/anthropics/anthropic-sdk-go/v2#OrganizationSpendLimitEffectiveListParams">OrganizationSpendLimitEffectiveListParams</a>) (\*<a href="https://pkg.go.dev/github.com/anthropics/anthropic-sdk-go/v2/packages/pagination">pagination</a>.<a href="https://pkg.go.dev/github.com/anthropics/anthropic-sdk-go/v2/packages/pagination#PageCursor">PageCursor</a>[<a href="https://pkg.go.dev/github.com/anthropics/anthropic-sdk-go/v2">anthropic</a>.<a href="https://pkg.go.dev/github.com/anthropics/anthropic-sdk-go/v2#SpendSummary">SpendSummary</a>], <a href="https://pkg.go.dev/builtin#error">error</a>)</code>

### IncreaseRequests

Params Types:

- <a href="https://pkg.go.dev/github.com/anthropics/anthropic-sdk-go/v2">anthropic</a>.<a href="https://pkg.go.dev/github.com/anthropics/anthropic-sdk-go/v2#SpendLimitIncreaseRequestStatus">SpendLimitIncreaseRequestStatus</a>

Response Types:

- <a href="https://pkg.go.dev/github.com/anthropics/anthropic-sdk-go/v2">anthropic</a>.<a href="https://pkg.go.dev/github.com/anthropics/anthropic-sdk-go/v2#SpendLimitIncreaseRequest">SpendLimitIncreaseRequest</a>
- <a href="https://pkg.go.dev/github.com/anthropics/anthropic-sdk-go/v2">anthropic</a>.<a href="https://pkg.go.dev/github.com/anthropics/anthropic-sdk-go/v2#SpendLimitIncreaseRequestActorUnion">SpendLimitIncreaseRequestActorUnion</a>
- <a href="https://pkg.go.dev/github.com/anthropics/anthropic-sdk-go/v2">anthropic</a>.<a href="https://pkg.go.dev/github.com/anthropics/anthropic-sdk-go/v2#SpendLimitIncreaseRequestAutoApprovalResolution">SpendLimitIncreaseRequestAutoApprovalResolution</a>
- <a href="https://pkg.go.dev/github.com/anthropics/anthropic-sdk-go/v2">anthropic</a>.<a href="https://pkg.go.dev/github.com/anthropics/anthropic-sdk-go/v2#SpendLimitIncreaseRequestDecisionResolution">SpendLimitIncreaseRequestDecisionResolution</a>
- <a href="https://pkg.go.dev/github.com/anthropics/anthropic-sdk-go/v2">anthropic</a>.<a href="https://pkg.go.dev/github.com/anthropics/anthropic-sdk-go/v2#SpendLimitIncreaseRequestResolutionUnion">SpendLimitIncreaseRequestResolutionUnion</a>
- <a href="https://pkg.go.dev/github.com/anthropics/anthropic-sdk-go/v2">anthropic</a>.<a href="https://pkg.go.dev/github.com/anthropics/anthropic-sdk-go/v2#SpendLimitIncreaseRequestResolvedByUnion">SpendLimitIncreaseRequestResolvedByUnion</a>
- <a href="https://pkg.go.dev/github.com/anthropics/anthropic-sdk-go/v2">anthropic</a>.<a href="https://pkg.go.dev/github.com/anthropics/anthropic-sdk-go/v2#SpendLimitIncreaseRequestStatus">SpendLimitIncreaseRequestStatus</a>
- <a href="https://pkg.go.dev/github.com/anthropics/anthropic-sdk-go/v2">anthropic</a>.<a href="https://pkg.go.dev/github.com/anthropics/anthropic-sdk-go/v2#OrganizationSpendLimitIncreaseRequestApproveResponse">OrganizationSpendLimitIncreaseRequestApproveResponse</a>

Methods:

- <code title="get /v1/organizations/spend_limit_increase_requests/{spend_limit_increase_request_id}">client.Organization.SpendLimits.IncreaseRequests.<a href="https://pkg.go.dev/github.com/anthropics/anthropic-sdk-go/v2#OrganizationSpendLimitIncreaseRequestService.Get">Get</a>(ctx <a href="https://pkg.go.dev/context">context</a>.<a href="https://pkg.go.dev/context#Context">Context</a>, spendLimitIncreaseRequestID <a href="https://pkg.go.dev/builtin#string">string</a>) (\*<a href="https://pkg.go.dev/github.com/anthropics/anthropic-sdk-go/v2">anthropic</a>.<a href="https://pkg.go.dev/github.com/anthropics/anthropic-sdk-go/v2#SpendLimitIncreaseRequest">SpendLimitIncreaseRequest</a>, <a href="https://pkg.go.dev/builtin#error">error</a>)</code>
- <code title="get /v1/organizations/spend_limit_increase_requests">client.Organization.SpendLimits.IncreaseRequests.<a href="https://pkg.go.dev/github.com/anthropics/anthropic-sdk-go/v2#OrganizationSpendLimitIncreaseRequestService.List">List</a>(ctx <a href="https://pkg.go.dev/context">context</a>.<a href="https://pkg.go.dev/context#Context">Context</a>, query <a href="https://pkg.go.dev/github.com/anthropics/anthropic-sdk-go/v2">anthropic</a>.<a href="https://pkg.go.dev/github.com/anthropics/anthropic-sdk-go/v2#OrganizationSpendLimitIncreaseRequestListParams">OrganizationSpendLimitIncreaseRequestListParams</a>) (\*<a href="https://pkg.go.dev/github.com/anthropics/anthropic-sdk-go/v2/packages/pagination">pagination</a>.<a href="https://pkg.go.dev/github.com/anthropics/anthropic-sdk-go/v2/packages/pagination#PageCursor">PageCursor</a>[<a href="https://pkg.go.dev/github.com/anthropics/anthropic-sdk-go/v2">anthropic</a>.<a href="https://pkg.go.dev/github.com/anthropics/anthropic-sdk-go/v2#SpendLimitIncreaseRequest">SpendLimitIncreaseRequest</a>], <a href="https://pkg.go.dev/builtin#error">error</a>)</code>
- <code title="post /v1/organizations/spend_limit_increase_requests/{spend_limit_increase_request_id}/approve">client.Organization.SpendLimits.IncreaseRequests.<a href="https://pkg.go.dev/github.com/anthropics/anthropic-sdk-go/v2#OrganizationSpendLimitIncreaseRequestService.Approve">Approve</a>(ctx <a href="https://pkg.go.dev/context">context</a>.<a href="https://pkg.go.dev/context#Context">Context</a>, spendLimitIncreaseRequestID <a href="https://pkg.go.dev/builtin#string">string</a>, body <a href="https://pkg.go.dev/github.com/anthropics/anthropic-sdk-go/v2">anthropic</a>.<a href="https://pkg.go.dev/github.com/anthropics/anthropic-sdk-go/v2#OrganizationSpendLimitIncreaseRequestApproveParams">OrganizationSpendLimitIncreaseRequestApproveParams</a>) (\*<a href="https://pkg.go.dev/github.com/anthropics/anthropic-sdk-go/v2">anthropic</a>.<a href="https://pkg.go.dev/github.com/anthropics/anthropic-sdk-go/v2#OrganizationSpendLimitIncreaseRequestApproveResponse">OrganizationSpendLimitIncreaseRequestApproveResponse</a>, <a href="https://pkg.go.dev/builtin#error">error</a>)</code>
- <code title="post /v1/organizations/spend_limit_increase_requests/{spend_limit_increase_request_id}/deny">client.Organization.SpendLimits.IncreaseRequests.<a href="https://pkg.go.dev/github.com/anthropics/anthropic-sdk-go/v2#OrganizationSpendLimitIncreaseRequestService.Deny">Deny</a>(ctx <a href="https://pkg.go.dev/context">context</a>.<a href="https://pkg.go.dev/context#Context">Context</a>, spendLimitIncreaseRequestID <a href="https://pkg.go.dev/builtin#string">string</a>, body <a href="https://pkg.go.dev/github.com/anthropics/anthropic-sdk-go/v2">anthropic</a>.<a href="https://pkg.go.dev/github.com/anthropics/anthropic-sdk-go/v2#OrganizationSpendLimitIncreaseRequestDenyParams">OrganizationSpendLimitIncreaseRequestDenyParams</a>) (\*<a href="https://pkg.go.dev/github.com/anthropics/anthropic-sdk-go/v2">anthropic</a>.<a href="https://pkg.go.dev/github.com/anthropics/anthropic-sdk-go/v2#SpendLimitIncreaseRequest">SpendLimitIncreaseRequest</a>, <a href="https://pkg.go.dev/builtin#error">error</a>)</code>
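
`Approve` and `Deny` take different params types and return different response types, so code that chooses between them needs a separate branch for each. A minimal sketch of a fetch-then-decide flow that mirrors the argument order listed above; every type here, the `resolve` helper, and the `allow` policy are hypothetical stand-ins for illustration, with the SDK's struct fields left out.

```go
package main

import (
	"context"
	"fmt"
)

// Hypothetical stand-ins for the SDK types; their real fields are omitted.
type (
	increaseRequest struct{} // SpendLimitIncreaseRequest
	approveParams   struct{} // OrganizationSpendLimitIncreaseRequestApproveParams
	approveResponse struct{} // OrganizationSpendLimitIncreaseRequestApproveResponse
	denyParams      struct{} // OrganizationSpendLimitIncreaseRequestDenyParams
)

// increaseRequestCalls (hypothetical) holds the three calls the flow needs.
type increaseRequestCalls struct {
	Get     func(ctx context.Context, id string) (*increaseRequest, error)
	Approve func(ctx context.Context, id string, body approveParams) (*approveResponse, error)
	Deny    func(ctx context.Context, id string, body denyParams) (*increaseRequest, error)
}

// resolve (hypothetical helper) fetches the request, asks allow for a decision,
// then approves or denies it. It reports whether the request was approved.
func resolve(ctx context.Context, c increaseRequestCalls, id string, allow func(*increaseRequest) bool) (bool, error) {
	req, err := c.Get(ctx, id)
	if err != nil {
		return false, fmt.Errorf("get %s: %w", id, err)
	}
	if allow(req) {
		if _, err := c.Approve(ctx, id, approveParams{}); err != nil {
			return false, fmt.Errorf("approve %s: %w", id, err)
		}
		return true, nil
	}
	if _, err := c.Deny(ctx, id, denyParams{}); err != nil {
		return false, fmt.Errorf("deny %s: %w", id, err)
	}
	return false, nil
}
```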

## RBACGroups

Response Types:

- <a href="https://pkg.go.dev/github.com/anthropics/anthropic-sdk-go/v2">anthropic</a>.<a href="https://pkg.go.dev/github.com/anthropics/anthropic-sdk-go/v2#DeletedRBACGroup">DeletedRBACGroup</a>
- <a href="https://pkg.go.dev/github.com/anthropics/anthropic-sdk-go/v2">anthropic</a>.<a href="https://pkg.go.dev/github.com/anthropics/anthropic-sdk-go/v2#RBACGroup">RBACGroup</a>
- <a href="https://pkg.go.dev/github.com/anthropics/anthropic-sdk-go/v2">anthropic</a>.<a href="https://pkg.go.dev/github.com/anthropics/anthropic-sdk-go/v2#RBACGroupGrantsOwnerAccessErrorDetails">RBACGroupGrantsOwnerAccessErrorDetails</a>
- <a href="https://pkg.go.dev/github.com/anthropics/anthropic-sdk-go/v2">anthropic</a>.<a href="https://pkg.go.dev/github.com/anthropics/anthropic-sdk-go/v2#RBACGroupOwnerAccessUnconfirmedErrorDetails">RBACGroupOwnerAccessUnconfirmedErrorDetails</a>

Methods:

- <code title="post /v1/organizations/rbac_groups">client.Organization.RBACGroups.<a href="https://pkg.go.dev/github.com/anthropics/anthropic-sdk-go/v2#OrganizationRBACGroupService.New">New</a>(ctx <a href="https://pkg.go.dev/context">context</a>.<a href="https://pkg.go.dev/context#Context">Context</a>, body <a href="https://pkg.go.dev/github.com/anthropics/anthropic-sdk-go/v2">anthropic</a>.<a href="https://pkg.go.dev/github.com/anthropics/anthropic-sdk-go/v2#OrganizationRBACGroupNewParams">OrganizationRBACGroupNewParams</a>) (\*<a href="https://pkg.go.dev/github.com/anthropics/anthropic-sdk-go/v2">anthropic</a>.<a href="https://pkg.go.dev/github.com/anthropics/anthropic-sdk-go/v2#RBACGroup">RBACGroup</a>, <a href="https://pkg.go.dev/builtin#error">error</a>)</code>
- <code title="get /v1/organizations/rbac_groups/{rbac_group_id}">client.Organization.RBACGroups.<a href="https://pkg.go.dev/github.com/anthropics/anthropic-sdk-go/v2#OrganizationRBACGroupService.Get">Get</a>(ctx <a href="https://pkg.go.dev/context">context</a>.<a href="https://pkg.go.dev/context#Context">Context</a>, rbacGroupID <a href="https://pkg.go.dev/builtin#string">string</a>) (\*<a href="https://pkg.go.dev/github.com/anthropics/anthropic-sdk-go/v2">anthropic</a>.<a href="https://pkg.go.dev/github.com/anthropics/anthropic-sdk-go/v2#RBACGroup">RBACGroup</a>, <a href="https://pkg.go.dev/builtin#error">error</a>)</code>
- <code title="post /v1/organizations/rbac_groups/{rbac_group_id}">client.Organization.RBACGroups.<a href="https://pkg.go.dev/github.com/anthropics/anthropic-sdk-go/v2#OrganizationRBACGroupService.Update">Update</a>(ctx <a href="https://pkg.go.dev/context">context</a>.<a href="https://pkg.go.dev/context#Context">Context</a>, rbacGroupID <a href="https://pkg.go.dev/builtin#string">string</a>, body <a href="https://pkg.go.dev/github.com/anthropics/anthropic-sdk-go/v2">anthropic</a>.<a href="https://pkg.go.dev/github.com/anthropics/anthropic-sdk-go/v2#OrganizationRBACGroupUpdateParams">OrganizationRBACGroupUpdateParams</a>) (\*<a href="https://pkg.go.dev/github.com/anthropics/anthropic-sdk-go/v2">anthropic</a>.<a href="https://pkg.go.dev/github.com/anthropics/anthropic-sdk-go/v2#RBACGroup">RBACGroup</a>, <a href="https://pkg.go.dev/builtin#error">error</a>)</code>
- <code title="get /v1/organizations/rbac_groups">client.Organization.RBACGroups.<a href="https://pkg.go.dev/github.com/anthropics/anthropic-sdk-go/v2#OrganizationRBACGroupService.List">List</a>(ctx <a href="https://pkg.go.dev/context">context</a>.<a href="https://pkg.go.dev/context#Context">Context</a>, query <a href="https://pkg.go.dev/github.com/anthropics/anthropic-sdk-go/v2">anthropic</a>.<a href="https://pkg.go.dev/github.com/anthropics/anthropic-sdk-go/v2#OrganizationRBACGroupListParams">OrganizationRBACGroupListParams</a>) (\*<a href="https://pkg.go.dev/github.com/anthropics/anthropic-sdk-go/v2/packages/pagination">pagination</a>.<a href="https://pkg.go.dev/github.com/anthropics/anthropic-sdk-go/v2/packages/pagination#PageCursor">PageCursor</a>[<a href="https://pkg.go.dev/github.com/anthropics/anthropic-sdk-go/v2">anthropic</a>.<a href="https://pkg.go.dev/github.com/anthropics/anthropic-sdk-go/v2#RBACGroup">RBACGroup</a>], <a href="https://pkg.go.dev/builtin#error">error</a>)</code>
- <code title="delete /v1/organizations/rbac_groups/{rbac_group_id}">client.Organization.RBACGroups.<a href="https://pkg.go.dev/github.com/anthropics/anthropic-sdk-go/v2#OrganizationRBACGroupService.Delete">Delete</a>(ctx <a href="https://pkg.go.dev/context">context</a>.<a href="https://pkg.go.dev/context#Context">Context</a>, rbacGroupID <a href="https://pkg.go.dev/builtin#string">string</a>) (\*<a href="https://pkg.go.dev/github.com/anthropics/anthropic-sdk-go/v2">anthropic</a>.<a href="https://pkg.go.dev/github.com/anthropics/anthropic-sdk-go/v2#DeletedRBACGroup">DeletedRBACGroup</a>, <a href="https://pkg.go.dev/builtin#error">error</a>)</code>

### Members

Response Types:

- <a href="https://pkg.go.dev/github.com/anthropics/anthropic-sdk-go/v2">anthropic</a>.<a href="https://pkg.go.dev/github.com/anthropics/anthropic-sdk-go/v2#DeletedRBACGroupMember">DeletedRBACGroupMember</a>
- <a href="https://pkg.go.dev/github.com/anthropics/anthropic-sdk-go/v2">anthropic</a>.<a href="https://pkg.go.dev/github.com/anthropics/anthropic-sdk-go/v2#RBACGroupMember">RBACGroupMember</a>

Methods:

- <code title="get /v1/organizations/rbac_groups/{rbac_group_id}/members">client.Organization.RBACGroups.Members.<a href="https://pkg.go.dev/github.com/anthropics/anthropic-sdk-go/v2#OrganizationRBACGroupMemberService.List">List</a>(ctx <a href="https://pkg.go.dev/context">context</a>.<a href="https://pkg.go.dev/context#Context">Context</a>, rbacGroupID <a href="https://pkg.go.dev/builtin#string">string</a>, query <a href="https://pkg.go.dev/github.com/anthropics/anthropic-sdk-go/v2">anthropic</a>.<a href="https://pkg.go.dev/github.com/anthropics/anthropic-sdk-go/v2#OrganizationRBACGroupMemberListParams">OrganizationRBACGroupMemberListParams</a>) (\*<a href="https://pkg.go.dev/github.com/anthropics/anthropic-sdk-go/v2/packages/pagination">pagination</a>.<a href="https://pkg.go.dev/github.com/anthropics/anthropic-sdk-go/v2/packages/pagination#PageCursor">PageCursor</a>[<a href="https://pkg.go.dev/github.com/anthropics/anthropic-sdk-go/v2">anthropic</a>.<a href="https://pkg.go.dev/github.com/anthropics/anthropic-sdk-go/v2#RBACGroupMember">RBACGroupMember</a>], <a href="https://pkg.go.dev/builtin#error">error</a>)</code>
- <code title="post /v1/organizations/rbac_groups/{rbac_group_id}/members">client.Organization.RBACGroups.Members.<a href="https://pkg.go.dev/github.com/anthropics/anthropic-sdk-go/v2#OrganizationRBACGroupMemberService.Add">Add</a>(ctx <a href="https://pkg.go.dev/context">context</a>.<a href="https://pkg.go.dev/context#Context">Context</a>, rbacGroupID <a href="https://pkg.go.dev/builtin#string">string</a>, body <a href="https://pkg.go.dev/github.com/anthropics/anthropic-sdk-go/v2">anthropic</a>.<a href="https://pkg.go.dev/github.com/anthropics/anthropic-sdk-go/v2#OrganizationRBACGroupMemberAddParams">OrganizationRBACGroupMemberAddParams</a>) (\*<a href="https://pkg.go.dev/github.com/anthropics/anthropic-sdk-go/v2">anthropic</a>.<a href="https://pkg.go.dev/github.com/anthropics/anthropic-sdk-go/v2#RBACGroupMember">RBACGroupMember</a>, <a href="https://pkg.go.dev/builtin#error">error</a>)</code>
- <code title="delete /v1/organizations/rbac_groups/{rbac_group_id}/members/{user_id}">client.Organization.RBACGroups.Members.<a href="https://pkg.go.dev/github.com/anthropics/anthropic-sdk-go/v2#OrganizationRBACGroupMemberService.Remove">Remove</a>(ctx <a href="https://pkg.go.dev/context">context</a>.<a href="https://pkg.go.dev/context#Context">Context</a>, userID <a href="https://pkg.go.dev/builtin#string">string</a>, body <a href="https://pkg.go.dev/github.com/anthropics/anthropic-sdk-go/v2">anthropic</a>.<a href="https://pkg.go.dev/github.com/anthropics/anthropic-sdk-go/v2#OrganizationRBACGroupMemberRemoveParams">OrganizationRBACGroupMemberRemoveParams</a>) (\*<a href="https://pkg.go.dev/github.com/anthropics/anthropic-sdk-go/v2">anthropic</a>.<a href="https://pkg.go.dev/github.com/anthropics/anthropic-sdk-go/v2#DeletedRBACGroupMember">DeletedRBACGroupMember</a>, <a href="https://pkg.go.dev/builtin#error">error</a>)</code>
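
`List` and `Add` take `rbacGroupID` positionally, but `Remove` takes only `userID` even though its path also contains `{rbac_group_id}`. A minimal sketch of how that path could be assembled, assuming the group ID travels in the params struct; `memberRemoveParams`, its `RBACGroupID` field, and `removeMemberPath` are hypothetical, so confirm the field name on `OrganizationRBACGroupMemberRemoveParams`.

```go
package main

import (
	"errors"
	"net/url"
)

// memberRemoveParams is a hypothetical stand-in for
// OrganizationRBACGroupMemberRemoveParams.
type memberRemoveParams struct {
	RBACGroupID string // Assumption: supplies {rbac_group_id}.
}

// removeMemberPath (hypothetical helper) fills both placeholders of
// /v1/organizations/rbac_groups/{rbac_group_id}/members/{user_id}.
func removeMemberPath(userID string, body memberRemoveParams) (string, error) {
	// An empty segment would produce a malformed route, so reject it early.
	if body.RBACGroupID == "" || userID == "" {
		return "", errors.New("rbac_group_id and user_id are both required")
	}
	return "/v1/organizations/rbac_groups/" + url.PathEscape(body.RBACGroupID) +
		"/members/" + url.PathEscape(userID), nil
}
```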

## RBACRoles

Response Types:

- <a href="https://pkg.go.dev/github.com/anthropics/anthropic-sdk-go/v2">anthropic</a>.<a href="https://pkg.go.dev/github.com/anthropics/anthropic-sdk-go/v2#RBACRole">RBACRole</a>
- <a href="https://pkg.go.dev/github.com/anthropics/anthropic-sdk-go/v2">anthropic</a>.<a href="https://pkg.go.dev/github.com/anthropics/anthropic-sdk-go/v2#RBACRoleSourceUnion">RBACRoleSourceUnion</a>
- <a href="https://pkg.go.dev/github.com/anthropics/anthropic-sdk-go/v2">anthropic</a>.<a href="https://pkg.go.dev/github.com/anthropics/anthropic-sdk-go/v2#RBACRoleSourceBuiltIn">RBACRoleSourceBuiltIn</a>
- <a href="https://pkg.go.dev/github.com/anthropics/anthropic-sdk-go/v2">anthropic</a>.<a href="https://pkg.go.dev/github.com/anthropics/anthropic-sdk-go/v2#RBACRoleSourceCustom">RBACRoleSourceCustom</a>

Methods:

- <code title="get /v1/organizations/rbac_roles/{rbac_role_id}">client.Organization.RBACRoles.<a href="https://pkg.go.dev/github.com/anthropics/anthropic-sdk-go/v2#OrganizationRBACRoleService.Get">Get</a>(ctx <a href="https://pkg.go.dev/context">context</a>.<a href="https://pkg.go.dev/context#Context">Context</a>, rbacRoleID <a href="https://pkg.go.dev/builtin#string">string</a>) (\*<a href="https://pkg.go.dev/github.com/anthropics/anthropic-sdk-go/v2">anthropic</a>.<a href="https://pkg.go.dev/github.com/anthropics/anthropic-sdk-go/v2#RBACRole">RBACRole</a>, <a href="https://pkg.go.dev/builtin#error">error</a>)</code>
- <code title="get /v1/organizations/rbac_roles">client.Organization.RBACRoles.<a href="https://pkg.go.dev/github.com/anthropics/anthropic-sdk-go/v2#OrganizationRBACRoleService.List">List</a>(ctx <a href="https://pkg.go.dev/context">context</a>.<a href="https://pkg.go.dev/context#Context">Context</a>, query <a href="https://pkg.go.dev/github.com/anthropics/anthropic-sdk-go/v2">anthropic</a>.<a href="https://pkg.go.dev/github.com/anthropics/anthropic-sdk-go/v2#OrganizationRBACRoleListParams">OrganizationRBACRoleListParams</a>) (\*<a href="https://pkg.go.dev/github.com/anthropics/anthropic-sdk-go/v2/packages/pagination">pagination</a>.<a href="https://pkg.go.dev/github.com/anthropics/anthropic-sdk-go/v2/packages/pagination#PageCursor">PageCursor</a>[<a href="https://pkg.go.dev/github.com/anthropics/anthropic-sdk-go/v2">anthropic</a>.<a href="https://pkg.go.dev/github.com/anthropics/anthropic-sdk-go/v2#RBACRole">RBACRole</a>], <a href="https://pkg.go.dev/builtin#error">error</a>)</code>

### Permissions

Response Types:

- <a href="https://pkg.go.dev/github.com/anthropics/anthropic-sdk-go/v2">anthropic</a>.<a href="https://pkg.go.dev/github.com/anthropics/anthropic-sdk-go/v2#RBACAllConnectorsPermissionResource">RBACAllConnectorsPermissionResource</a>
- <a href="https://pkg.go.dev/github.com/anthropics/anthropic-sdk-go/v2">anthropic</a>.<a href="https://pkg.go.dev/github.com/anthropics/anthropic-sdk-go/v2#RBACConnectorPermissionResource">RBACConnectorPermissionResource</a>
- <a href="https://pkg.go.dev/github.com/anthropics/anthropic-sdk-go/v2">anthropic</a>.<a href="https://pkg.go.dev/github.com/anthropics/anthropic-sdk-go/v2#RBACConnectorScopePermissionResource">RBACConnectorScopePermissionResource</a>
- <a href="https://pkg.go.dev/github.com/anthropics/anthropic-sdk-go/v2">anthropic</a>.<a href="https://pkg.go.dev/github.com/anthropics/anthropic-sdk-go/v2#RBACConnectorToolPermissionResource">RBACConnectorToolPermissionResource</a>
- <a href="https://pkg.go.dev/github.com/anthropics/anthropic-sdk-go/v2">anthropic</a>.<a href="https://pkg.go.dev/github.com/anthropics/anthropic-sdk-go/v2#RBACOrganizationPermissionResource">RBACOrganizationPermissionResource</a>
- <a href="https://pkg.go.dev/github.com/anthropics/anthropic-sdk-go/v2">anthropic</a>.<a href="https://pkg.go.dev/github.com/anthropics/anthropic-sdk-go/v2#RBACRolePermission">RBACRolePermission</a>

Methods:

- <code title="get /v1/organizations/rbac_roles/{rbac_role_id}/permissions">client.Organization.RBACRoles.Permissions.<a href="https://pkg.go.dev/github.com/anthropics/anthropic-sdk-go/v2#OrganizationRBACRolePermissionService.List">List</a>(ctx <a href="https://pkg.go.dev/context">context</a>.<a href="https://pkg.go.dev/context#Context">Context</a>, rbacRoleID <a href="https://pkg.go.dev/builtin#string">string</a>, query <a href="https://pkg.go.dev/github.com/anthropics/anthropic-sdk-go/v2">anthropic</a>.<a href="https://pkg.go.dev/github.com/anthropics/anthropic-sdk-go/v2#OrganizationRBACRolePermissionListParams">OrganizationRBACRolePermissionListParams</a>) (\*<a href="https://pkg.go.dev/github.com/anthropics/anthropic-sdk-go/v2/packages/pagination">pagination</a>.<a href="https://pkg.go.dev/github.com/anthropics/anthropic-sdk-go/v2/packages/pagination#PageCursor">PageCursor</a>[<a href="https://pkg.go.dev/github.com/anthropics/anthropic-sdk-go/v2">anthropic</a>.<a href="https://pkg.go.dev/github.com/anthropics/anthropic-sdk-go/v2#RBACRolePermission">RBACRolePermission</a>], <a href="https://pkg.go.dev/builtin#error">error</a>)</code>

## Plugins

Params Types:

- <a href="https://pkg.go.dev/github.com/anthropics/anthropic-sdk-go/v2">anthropic</a>.<a href="https://pkg.go.dev/github.com/anthropics/anthropic-sdk-go/v2#PluginInstallationPreference">PluginInstallationPreference</a>
- <a href="https://pkg.go.dev/github.com/anthropics/anthropic-sdk-go/v2">anthropic</a>.<a href="https://pkg.go.dev/github.com/anthropics/anthropic-sdk-go/v2#PluginOwnerType">PluginOwnerType</a>

Response Types:

- <a href="https://pkg.go.dev/github.com/anthropics/anthropic-sdk-go/v2">anthropic</a>.<a href="https://pkg.go.dev/github.com/anthropics/anthropic-sdk-go/v2#DeletedPlugin">DeletedPlugin</a>
- <a href="https://pkg.go.dev/github.com/anthropics/anthropic-sdk-go/v2">anthropic</a>.<a href="https://pkg.go.dev/github.com/anthropics/anthropic-sdk-go/v2#Plugin">Plugin</a>
- <a href="https://pkg.go.dev/github.com/anthropics/anthropic-sdk-go/v2">anthropic</a>.<a href="https://pkg.go.dev/github.com/anthropics/anthropic-sdk-go/v2#PluginActorUnion">PluginActorUnion</a>
- <a href="https://pkg.go.dev/github.com/anthropics/anthropic-sdk-go/v2">anthropic</a>.<a href="https://pkg.go.dev/github.com/anthropics/anthropic-sdk-go/v2#PluginAPIActor">PluginAPIActor</a>
- <a href="https://pkg.go.dev/github.com/anthropics/anthropic-sdk-go/v2">anthropic</a>.<a href="https://pkg.go.dev/github.com/anthropics/anthropic-sdk-go/v2#PluginComponent">PluginComponent</a>
- <a href="https://pkg.go.dev/github.com/anthropics/anthropic-sdk-go/v2">anthropic</a>.<a href="https://pkg.go.dev/github.com/anthropics/anthropic-sdk-go/v2#PluginContentScan">PluginContentScan</a>
- <a href="https://pkg.go.dev/github.com/anthropics/anthropic-sdk-go/v2">anthropic</a>.<a href="https://pkg.go.dev/github.com/anthropics/anthropic-sdk-go/v2#PluginInstallationPreference">PluginInstallationPreference</a>
- <a href="https://pkg.go.dev/github.com/anthropics/anthropic-sdk-go/v2">anthropic</a>.<a href="https://pkg.go.dev/github.com/anthropics/anthropic-sdk-go/v2#PluginInstallationTargetUnion">PluginInstallationTargetUnion</a>
- <a href="https://pkg.go.dev/github.com/anthropics/anthropic-sdk-go/v2">anthropic</a>.<a href="https://pkg.go.dev/github.com/anthropics/anthropic-sdk-go/v2#PluginNameTakenErrorDetails">PluginNameTakenErrorDetails</a>
- <a href="https://pkg.go.dev/github.com/anthropics/anthropic-sdk-go/v2">anthropic</a>.<a href="https://pkg.go.dev/github.com/anthropics/anthropic-sdk-go/v2#PluginOwnerUnion">PluginOwnerUnion</a>
- <a href="https://pkg.go.dev/github.com/anthropics/anthropic-sdk-go/v2">anthropic</a>.<a href="https://pkg.go.dev/github.com/anthropics/anthropic-sdk-go/v2#PluginOwnerOrganization">PluginOwnerOrganization</a>
- <a href="https://pkg.go.dev/github.com/anthropics/anthropic-sdk-go/v2">anthropic</a>.<a href="https://pkg.go.dev/github.com/anthropics/anthropic-sdk-go/v2#PluginOwnerUser">PluginOwnerUser</a>
- <a href="https://pkg.go.dev/github.com/anthropics/anthropic-sdk-go/v2">anthropic</a>.<a href="https://pkg.go.dev/github.com/anthropics/anthropic-sdk-go/v2#PluginReach">PluginReach</a>
- <a href="https://pkg.go.dev/github.com/anthropics/anthropic-sdk-go/v2">anthropic</a>.<a href="https://pkg.go.dev/github.com/anthropics/anthropic-sdk-go/v2#PluginShareTargetUnion">PluginShareTargetUnion</a>
- <a href="https://pkg.go.dev/github.com/anthropics/anthropic-sdk-go/v2">anthropic</a>.<a href="https://pkg.go.dev/github.com/anthropics/anthropic-sdk-go/v2#PluginTargetOrganization">PluginTargetOrganization</a>
- <a href="https://pkg.go.dev/github.com/anthropics/anthropic-sdk-go/v2">anthropic</a>.<a href="https://pkg.go.dev/github.com/anthropics/anthropic-sdk-go/v2#PluginTargetOrganizationMember">PluginTargetOrganizationMember</a>
- <a href="https://pkg.go.dev/github.com/anthropics/anthropic-sdk-go/v2">anthropic</a>.<a href="https://pkg.go.dev/github.com/anthropics/anthropic-sdk-go/v2#PluginTargetRBACGroup">PluginTargetRBACGroup</a>
- <a href="https://pkg.go.dev/github.com/anthropics/anthropic-sdk-go/v2">anthropic</a>.<a href="https://pkg.go.dev/github.com/anthropics/anthropic-sdk-go/v2#PluginUserActor">PluginUserActor</a>
- <a href="https://pkg.go.dev/github.com/anthropics/anthropic-sdk-go/v2">anthropic</a>.<a href="https://pkg.go.dev/github.com/anthropics/anthropic-sdk-go/v2#RegistrationPendingErrorDetails">RegistrationPendingErrorDetails</a>
- <a href="https://pkg.go.dev/github.com/anthropics/anthropic-sdk-go/v2">anthropic</a>.<a href="https://pkg.go.dev/github.com/anthropics/anthropic-sdk-go/v2#ScanFailedErrorDetails">ScanFailedErrorDetails</a>
- <a href="https://pkg.go.dev/github.com/anthropics/anthropic-sdk-go/v2">anthropic</a>.<a href="https://pkg.go.dev/github.com/anthropics/anthropic-sdk-go/v2#ScanPendingErrorDetails">ScanPendingErrorDetails</a>

Methods:

- <code title="post /v1/organizations/plugins">client.Organization.Plugins.<a href="https://pkg.go.dev/github.com/anthropics/anthropic-sdk-go/v2#OrganizationPluginService.New">New</a>(ctx <a href="https://pkg.go.dev/context">context</a>.<a href="https://pkg.go.dev/context#Context">Context</a>, body <a href="https://pkg.go.dev/github.com/anthropics/anthropic-sdk-go/v2">anthropic</a>.<a href="https://pkg.go.dev/github.com/anthropics/anthropic-sdk-go/v2#OrganizationPluginNewParams">OrganizationPluginNewParams</a>) (\*<a href="https://pkg.go.dev/github.com/anthropics/anthropic-sdk-go/v2">anthropic</a>.<a href="https://pkg.go.dev/github.com/anthropics/anthropic-sdk-go/v2#Plugin">Plugin</a>, <a href="https://pkg.go.dev/builtin#error">error</a>)</code>
- <code title="get /v1/organizations/plugins/{plugin_id}">client.Organization.Plugins.<a href="https://pkg.go.dev/github.com/anthropics/anthropic-sdk-go/v2#OrganizationPluginService.Get">Get</a>(ctx <a href="https://pkg.go.dev/context">context</a>.<a href="https://pkg.go.dev/context#Context">Context</a>, pluginID <a href="https://pkg.go.dev/builtin#string">string</a>, query <a href="https://pkg.go.dev/github.com/anthropics/anthropic-sdk-go/v2">anthropic</a>.<a href="https://pkg.go.dev/github.com/anthropics/anthropic-sdk-go/v2#OrganizationPluginGetParams">OrganizationPluginGetParams</a>) (\*<a href="https://pkg.go.dev/github.com/anthropics/anthropic-sdk-go/v2">anthropic</a>.<a href="https://pkg.go.dev/github.com/anthropics/anthropic-sdk-go/v2#Plugin">Plugin</a>, <a href="https://pkg.go.dev/builtin#error">error</a>)</code>
- <code title="post /v1/organizations/plugins/{plugin_id}">client.Organization.Plugins.<a href="https://pkg.go.dev/github.com/anthropics/anthropic-sdk-go/v2#OrganizationPluginService.Update">Update</a>(ctx <a href="https://pkg.go.dev/context">context</a>.<a href="https://pkg.go.dev/context#Context">Context</a>, pluginID <a href="https://pkg.go.dev/builtin#string">string</a>, body <a href="https://pkg.go.dev/github.com/anthropics/anthropic-sdk-go/v2">anthropic</a>.<a href="https://pkg.go.dev/github.com/anthropics/anthropic-sdk-go/v2#OrganizationPluginUpdateParams">OrganizationPluginUpdateParams</a>) (\*<a href="https://pkg.go.dev/github.com/anthropics/anthropic-sdk-go/v2">anthropic</a>.<a href="https://pkg.go.dev/github.com/anthropics/anthropic-sdk-go/v2#Plugin">Plugin</a>, <a href="https://pkg.go.dev/builtin#error">error</a>)</code>
- <code title="get /v1/organizations/plugins">client.Organization.Plugins.<a href="https://pkg.go.dev/github.com/anthropics/anthropic-sdk-go/v2#OrganizationPluginService.List">List</a>(ctx <a href="https://pkg.go.dev/context">context</a>.<a href="https://pkg.go.dev/context#Context">Context</a>, query <a href="https://pkg.go.dev/github.com/anthropics/anthropic-sdk-go/v2">anthropic</a>.<a href="https://pkg.go.dev/github.com/anthropics/anthropic-sdk-go/v2#OrganizationPluginListParams">OrganizationPluginListParams</a>) (\*<a href="https://pkg.go.dev/github.com/anthropics/anthropic-sdk-go/v2/packages/pagination">pagination</a>.<a href="https://pkg.go.dev/github.com/anthropics/anthropic-sdk-go/v2/packages/pagination#PageCursor">PageCursor</a>[<a href="https://pkg.go.dev/github.com/anthropics/anthropic-sdk-go/v2">anthropic</a>.<a href="https://pkg.go.dev/github.com/anthropics/anthropic-sdk-go/v2#Plugin">Plugin</a>], <a href="https://pkg.go.dev/builtin#error">error</a>)</code>
- <code title="delete /v1/organizations/plugins/{plugin_id}">client.Organization.Plugins.<a href="https://pkg.go.dev/github.com/anthropics/anthropic-sdk-go/v2#OrganizationPluginService.Delete">Delete</a>(ctx <a href="https://pkg.go.dev/context">context</a>.<a href="https://pkg.go.dev/context#Context">Context</a>, pluginID <a href="https://pkg.go.dev/builtin#string">string</a>) (\*<a href="https://pkg.go.dev/github.com/anthropics/anthropic-sdk-go/v2">anthropic</a>.<a href="https://pkg.go.dev/github.com/anthropics/anthropic-sdk-go/v2#DeletedPlugin">DeletedPlugin</a>, <a href="https://pkg.go.dev/builtin#error">error</a>)</code>

### Versions

Response Types:

- <a href="https://pkg.go.dev/github.com/anthropics/anthropic-sdk-go/v2">anthropic</a>.<a href="https://pkg.go.dev/github.com/anthropics/anthropic-sdk-go/v2#PluginVersion">PluginVersion</a>

Methods:

- <code title="post /v1/organizations/plugins/{plugin_id}/versions">client.Organization.Plugins.Versions.<a href="https://pkg.go.dev/github.com/anthropics/anthropic-sdk-go/v2#OrganizationPluginVersionService.New">New</a>(ctx <a href="https://pkg.go.dev/context">context</a>.<a href="https://pkg.go.dev/context#Context">Context</a>, pluginID <a href="https://pkg.go.dev/builtin#string">string</a>, body <a href="https://pkg.go.dev/github.com/anthropics/anthropic-sdk-go/v2">anthropic</a>.<a href="https://pkg.go.dev/github.com/anthropics/anthropic-sdk-go/v2#OrganizationPluginVersionNewParams">OrganizationPluginVersionNewParams</a>) (\*<a href="https://pkg.go.dev/github.com/anthropics/anthropic-sdk-go/v2">anthropic</a>.<a href="https://pkg.go.dev/github.com/anthropics/anthropic-sdk-go/v2#PluginVersion">PluginVersion</a>, <a href="https://pkg.go.dev/builtin#error">error</a>)</code>
- <code title="get /v1/organizations/plugins/{plugin_id}/versions/{version}">client.Organization.Plugins.Versions.<a href="https://pkg.go.dev/github.com/anthropics/anthropic-sdk-go/v2#OrganizationPluginVersionService.Get">Get</a>(ctx <a href="https://pkg.go.dev/context">context</a>.<a href="https://pkg.go.dev/context#Context">Context</a>, version <a href="https://pkg.go.dev/builtin#string">string</a>, params <a href="https://pkg.go.dev/github.com/anthropics/anthropic-sdk-go/v2">anthropic</a>.<a href="https://pkg.go.dev/github.com/anthropics/anthropic-sdk-go/v2#OrganizationPluginVersionGetParams">OrganizationPluginVersionGetParams</a>) (\*<a href="https://pkg.go.dev/github.com/anthropics/anthropic-sdk-go/v2">anthropic</a>.<a href="https://pkg.go.dev/github.com/anthropics/anthropic-sdk-go/v2#PluginVersion">PluginVersion</a>, <a href="https://pkg.go.dev/builtin#error">error</a>)</code>
- <code title="get /v1/organizations/plugins/{plugin_id}/versions">client.Organization.Plugins.Versions.<a href="https://pkg.go.dev/github.com/anthropics/anthropic-sdk-go/v2#OrganizationPluginVersionService.List">List</a>(ctx <a href="https://pkg.go.dev/context">context</a>.<a href="https://pkg.go.dev/context#Context">Context</a>, pluginID <a href="https://pkg.go.dev/builtin#string">string</a>, query <a href="https://pkg.go.dev/github.com/anthropics/anthropic-sdk-go/v2">anthropic</a>.<a href="https://pkg.go.dev/github.com/anthropics/anthropic-sdk-go/v2#OrganizationPluginVersionListParams">OrganizationPluginVersionListParams</a>) (\*<a href="https://pkg.go.dev/github.com/anthropics/anthropic-sdk-go/v2/packages/pagination">pagination</a>.<a href="https://pkg.go.dev/github.com/anthropics/anthropic-sdk-go/v2/packages/pagination#PageCursor">PageCursor</a>[<a href="https://pkg.go.dev/github.com/anthropics/anthropic-sdk-go/v2">anthropic</a>.<a href="https://pkg.go.dev/github.com/anthropics/anthropic-sdk-go/v2#PluginVersion">PluginVersion</a>], <a href="https://pkg.go.dev/builtin#error">error</a>)</code>
- <code title="get /v1/organizations/plugins/{plugin_id}/versions/{version}/content">client.Organization.Plugins.Versions.<a href="https://pkg.go.dev/github.com/anthropics/anthropic-sdk-go/v2#OrganizationPluginVersionService.Download">Download</a>(ctx <a href="https://pkg.go.dev/context">context</a>.<a href="https://pkg.go.dev/context#Context">Context</a>, version <a href="https://pkg.go.dev/builtin#string">string</a>, params <a href="https://pkg.go.dev/github.com/anthropics/anthropic-sdk-go/v2">anthropic</a>.<a href="https://pkg.go.dev/github.com/anthropics/anthropic-sdk-go/v2#OrganizationPluginVersionDownloadParams">OrganizationPluginVersionDownloadParams</a>) (\*<a href="https://pkg.go.dev/net/http">http</a>.<a href="https://pkg.go.dev/net/http#Response">Response</a>, <a href="https://pkg.go.dev/builtin#error">error</a>)</code>

### InstallationSettings

Response Types:

- <a href="https://pkg.go.dev/github.com/anthropics/anthropic-sdk-go/v2">anthropic</a>.<a href="https://pkg.go.dev/github.com/anthropics/anthropic-sdk-go/v2#DeletedPluginInstallationSetting">DeletedPluginInstallationSetting</a>
- <a href="https://pkg.go.dev/github.com/anthropics/anthropic-sdk-go/v2">anthropic</a>.<a href="https://pkg.go.dev/github.com/anthropics/anthropic-sdk-go/v2#PluginInstallationSetting">PluginInstallationSetting</a>

Methods:

- <code title="post /v1/organizations/plugins/{plugin_id}/installation_settings/{target}">client.Organization.Plugins.InstallationSettings.<a href="https://pkg.go.dev/github.com/anthropics/anthropic-sdk-go/v2#OrganizationPluginInstallationSettingService.Update">Update</a>(ctx <a href="https://pkg.go.dev/context">context</a>.<a href="https://pkg.go.dev/context#Context">Context</a>, target <a href="https://pkg.go.dev/builtin#string">string</a>, params <a href="https://pkg.go.dev/github.com/anthropics/anthropic-sdk-go/v2">anthropic</a>.<a href="https://pkg.go.dev/github.com/anthropics/anthropic-sdk-go/v2#OrganizationPluginInstallationSettingUpdateParams">OrganizationPluginInstallationSettingUpdateParams</a>) (\*<a href="https://pkg.go.dev/github.com/anthropics/anthropic-sdk-go/v2">anthropic</a>.<a href="https://pkg.go.dev/github.com/anthropics/anthropic-sdk-go/v2#PluginInstallationSetting">PluginInstallationSetting</a>, <a href="https://pkg.go.dev/builtin#error">error</a>)</code>
- <code title="get /v1/organizations/plugins/{plugin_id}/installation_settings">client.Organization.Plugins.InstallationSettings.<a href="https://pkg.go.dev/github.com/anthropics/anthropic-sdk-go/v2#OrganizationPluginInstallationSettingService.List">List</a>(ctx <a href="https://pkg.go.dev/context">context</a>.<a href="https://pkg.go.dev/context#Context">Context</a>, pluginID <a href="https://pkg.go.dev/builtin#string">string</a>, query <a href="https://pkg.go.dev/github.com/anthropics/anthropic-sdk-go/v2">anthropic</a>.<a href="https://pkg.go.dev/github.com/anthropics/anthropic-sdk-go/v2#OrganizationPluginInstallationSettingListParams">OrganizationPluginInstallationSettingListParams</a>) (\*<a href="https://pkg.go.dev/github.com/anthropics/anthropic-sdk-go/v2/packages/pagination">pagination</a>.<a href="https://pkg.go.dev/github.com/anthropics/anthropic-sdk-go/v2/packages/pagination#PageCursor">PageCursor</a>[<a href="https://pkg.go.dev/github.com/anthropics/anthropic-sdk-go/v2">anthropic</a>.<a href="https://pkg.go.dev/github.com/anthropics/anthropic-sdk-go/v2#PluginInstallationSetting">PluginInstallationSetting</a>], <a href="https://pkg.go.dev/builtin#error">error</a>)</code>
- <code title="delete /v1/organizations/plugins/{plugin_id}/installation_settings/{target}">client.Organization.Plugins.InstallationSettings.<a href="https://pkg.go.dev/github.com/anthropics/anthropic-sdk-go/v2#OrganizationPluginInstallationSettingService.Remove">Remove</a>(ctx <a href="https://pkg.go.dev/context">context</a>.<a href="https://pkg.go.dev/context#Context">Context</a>, target <a href="https://pkg.go.dev/builtin#string">string</a>, body <a href="https://pkg.go.dev/github.com/anthropics/anthropic-sdk-go/v2">anthropic</a>.<a href="https://pkg.go.dev/github.com/anthropics/anthropic-sdk-go/v2#OrganizationPluginInstallationSettingRemoveParams">OrganizationPluginInstallationSettingRemoveParams</a>) (\*<a href="https://pkg.go.dev/github.com/anthropics/anthropic-sdk-go/v2">anthropic</a>.<a href="https://pkg.go.dev/github.com/anthropics/anthropic-sdk-go/v2#DeletedPluginInstallationSetting">DeletedPluginInstallationSetting</a>, <a href="https://pkg.go.dev/builtin#error">error</a>)</code>
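
The `Update` and `Remove` routes have two path parameters, yet only `target` is a positional argument, so `plugin_id` presumably travels in the params struct. A minimal sketch of how the route could be assembled under that assumption; `settingParams`, its `PluginID` field, `settingPath`, and the sample values are hypothetical.

```go
package main

import (
	"errors"
	"fmt"
	"net/url"
)

// settingParams is a hypothetical stand-in for the params struct.
// Carrying plugin_id in a PluginID field is an assumption.
type settingParams struct {
	PluginID string
}

// settingPath (hypothetical helper) fills in
// /v1/organizations/plugins/{plugin_id}/installation_settings/{target},
// escaping each value so it stays a single path segment.
func settingPath(target string, params settingParams) (string, error) {
	if params.PluginID == "" || target == "" {
		return "", errors.New("plugin ID and target are both required")
	}
	return "/v1/organizations/plugins/" + url.PathEscape(params.PluginID) +
		"/installation_settings/" + url.PathEscape(target), nil
}

func main() {
	path, err := settingPath("target-abc", settingParams{PluginID: "plugin-123"})
	if err != nil {
		panic(err)
	}
	fmt.Println(path) // /v1/organizations/plugins/plugin-123/installation_settings/target-abc
}
```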

### Shares

Response Types:

- <a href="https://pkg.go.dev/github.com/anthropics/anthropic-sdk-go/v2">anthropic</a>.<a href="https://pkg.go.dev/github.com/anthropics/anthropic-sdk-go/v2#PluginShare">PluginShare</a>

Methods:

- <code title="get /v1/organizations/plugins/{plugin_id}/shares">client.Organization.Plugins.Shares.<a href="https://pkg.go.dev/github.com/anthropics/anthropic-sdk-go/v2#OrganizationPluginShareService.List">List</a>(ctx <a href="https://pkg.go.dev/context">context</a>.<a href="https://pkg.go.dev/context#Context">Context</a>, pluginID <a href="https://pkg.go.dev/builtin#string">string</a>, query <a href="https://pkg.go.dev/github.com/anthropics/anthropic-sdk-go/v2">anthropic</a>.<a href="https://pkg.go.dev/github.com/anthropics/anthropic-sdk-go/v2#OrganizationPluginShareListParams">OrganizationPluginShareListParams</a>) (\*<a href="https://pkg.go.dev/github.com/anthropics/anthropic-sdk-go/v2/packages/pagination">pagination</a>.<a href="https://pkg.go.dev/github.com/anthropics/anthropic-sdk-go/v2/packages/pagination#PageCursor">PageCursor</a>[<a href="https://pkg.go.dev/github.com/anthropics/anthropic-sdk-go/v2">anthropic</a>.<a href="https://pkg.go.dev/github.com/anthropics/anthropic-sdk-go/v2#PluginShare">PluginShare</a>], <a href="https://pkg.go.dev/builtin#error">error</a>)</code>

## PluginMarketplaces

Params Types:

- <a href="https://pkg.go.dev/github.com/anthropics/anthropic-sdk-go/v2">anthropic</a>.<a href="https://pkg.go.dev/github.com/anthropics/anthropic-sdk-go/v2#PluginMarketplaceSource">PluginMarketplaceSource</a>

Response Types:

- <a href="https://pkg.go.dev/github.com/anthropics/anthropic-sdk-go/v2">anthropic</a>.<a href="https://pkg.go.dev/github.com/anthropics/anthropic-sdk-go/v2#PluginMarketplace">PluginMarketplace</a>
- <a href="https://pkg.go.dev/github.com/anthropics/anthropic-sdk-go/v2">anthropic</a>.<a href="https://pkg.go.dev/github.com/anthropics/anthropic-sdk-go/v2#PluginMarketplaceSource">PluginMarketplaceSource</a>
- <a href="https://pkg.go.dev/github.com/anthropics/anthropic-sdk-go/v2">anthropic</a>.<a href="https://pkg.go.dev/github.com/anthropics/anthropic-sdk-go/v2#PluginMarketplaceValidationPluginErrorObject">PluginMarketplaceValidationPluginErrorObject</a>
- <a href="https://pkg.go.dev/github.com/anthropics/anthropic-sdk-go/v2">anthropic</a>.<a href="https://pkg.go.dev/github.com/anthropics/anthropic-sdk-go/v2#PluginMarketplaceValidationPluginWarning">PluginMarketplaceValidationPluginWarning</a>
- <a href="https://pkg.go.dev/github.com/anthropics/anthropic-sdk-go/v2">anthropic</a>.<a href="https://pkg.go.dev/github.com/anthropics/anthropic-sdk-go/v2#PluginMarketplaceValidationPluginWarnings">PluginMarketplaceValidationPluginWarnings</a>
- <a href="https://pkg.go.dev/github.com/anthropics/anthropic-sdk-go/v2">anthropic</a>.<a href="https://pkg.go.dev/github.com/anthropics/anthropic-sdk-go/v2#PluginMarketplaceValidationReport">PluginMarketplaceValidationReport</a>

Methods:

- <code title="get /v1/organizations/plugin_marketplaces/{marketplace_id}">client.Organization.PluginMarketplaces.<a href="https://pkg.go.dev/github.com/anthropics/anthropic-sdk-go/v2#OrganizationPluginMarketplaceService.Get">Get</a>(ctx <a href="https://pkg.go.dev/context">context</a>.<a href="https://pkg.go.dev/context#Context">Context</a>, marketplaceID <a href="https://pkg.go.dev/builtin#string">string</a>, query <a href="https://pkg.go.dev/github.com/anthropics/anthropic-sdk-go/v2">anthropic</a>.<a href="https://pkg.go.dev/github.com/anthropics/anthropic-sdk-go/v2#OrganizationPluginMarketplaceGetParams">OrganizationPluginMarketplaceGetParams</a>) (\*<a href="https://pkg.go.dev/github.com/anthropics/anthropic-sdk-go/v2">anthropic</a>.<a href="https://pkg.go.dev/github.com/anthropics/anthropic-sdk-go/v2#PluginMarketplace">PluginMarketplace</a>, <a href="https://pkg.go.dev/builtin#error">error</a>)</code>
- <code title="post /v1/organizations/plugin_marketplaces/{marketplace_id}">client.Organization.PluginMarketplaces.<a href="https://pkg.go.dev/github.com/anthropics/anthropic-sdk-go/v2#OrganizationPluginMarketplaceService.Update">Update</a>(ctx <a href="https://pkg.go.dev/context">context</a>.<a href="https://pkg.go.dev/context#Context">Context</a>, marketplaceID <a href="https://pkg.go.dev/builtin#string">string</a>, body <a href="https://pkg.go.dev/github.com/anthropics/anthropic-sdk-go/v2">anthropic</a>.<a href="https://pkg.go.dev/github.com/anthropics/anthropic-sdk-go/v2#OrganizationPluginMarketplaceUpdateParams">OrganizationPluginMarketplaceUpdateParams</a>) (\*<a href="https://pkg.go.dev/github.com/anthropics/anthropic-sdk-go/v2">anthropic</a>.<a href="https://pkg.go.dev/github.com/anthropics/anthropic-sdk-go/v2#PluginMarketplace">PluginMarketplace</a>, <a href="https://pkg.go.dev/builtin#error">error</a>)</code>
- <code title="get /v1/organizations/plugin_marketplaces">client.Organization.PluginMarketplaces.<a href="https://pkg.go.dev/github.com/anthropics/anthropic-sdk-go/v2#OrganizationPluginMarketplaceService.List">List</a>(ctx <a href="https://pkg.go.dev/context">context</a>.<a href="https://pkg.go.dev/context#Context">Context</a>, query <a href="https://pkg.go.dev/github.com/anthropics/anthropic-sdk-go/v2">anthropic</a>.<a href="https://pkg.go.dev/github.com/anthropics/anthropic-sdk-go/v2#OrganizationPluginMarketplaceListParams">OrganizationPluginMarketplaceListParams</a>) (\*<a href="https://pkg.go.dev/github.com/anthropics/anthropic-sdk-go/v2/packages/pagination">pagination</a>.<a href="https://pkg.go.dev/github.com/anthropics/anthropic-sdk-go/v2/packages/pagination#PageCursor">PageCursor</a>[<a href="https://pkg.go.dev/github.com/anthropics/anthropic-sdk-go/v2">anthropic</a>.<a href="https://pkg.go.dev/github.com/anthropics/anthropic-sdk-go/v2#PluginMarketplace">PluginMarketplace</a>], <a href="https://pkg.go.dev/builtin#error">error</a>)</code>
- <code title="post /v1/organizations/plugin_marketplaces/validate_archive">client.Organization.PluginMarketplaces.<a href="https://pkg.go.dev/github.com/anthropics/anthropic-sdk-go/v2#OrganizationPluginMarketplaceService.ValidateArchive">ValidateArchive</a>(ctx <a href="https://pkg.go.dev/context">context</a>.<a href="https://pkg.go.dev/context#Context">Context</a>, body <a href="https://pkg.go.dev/github.com/anthropics/anthropic-sdk-go/v2">anthropic</a>.<a href="https://pkg.go.dev/github.com/anthropics/anthropic-sdk-go/v2#OrganizationPluginMarketplaceValidateArchiveParams">OrganizationPluginMarketplaceValidateArchiveParams</a>) (\*<a href="https://pkg.go.dev/github.com/anthropics/anthropic-sdk-go/v2">anthropic</a>.<a href="https://pkg.go.dev/github.com/anthropics/anthropic-sdk-go/v2#PluginMarketplaceValidationReport">PluginMarketplaceValidationReport</a>, <a href="https://pkg.go.dev/builtin#error">error</a>)</code>
- <code title="post /v1/organizations/plugin_marketplaces/validate_repository">client.Organization.PluginMarketplaces.<a href="https://pkg.go.dev/github.com/anthropics/anthropic-sdk-go/v2#OrganizationPluginMarketplaceService.ValidateRepository">ValidateRepository</a>(ctx <a href="https://pkg.go.dev/context">context</a>.<a href="https://pkg.go.dev/context#Context">Context</a>, body <a href="https://pkg.go.dev/github.com/anthropics/anthropic-sdk-go/v2">anthropic</a>.<a href="https://pkg.go.dev/github.com/anthropics/anthropic-sdk-go/v2#OrganizationPluginMarketplaceValidateRepositoryParams">OrganizationPluginMarketplaceValidateRepositoryParams</a>) (\*<a href="https://pkg.go.dev/github.com/anthropics/anthropic-sdk-go/v2">anthropic</a>.<a href="https://pkg.go.dev/github.com/anthropics/anthropic-sdk-go/v2#PluginMarketplaceValidationReport">PluginMarketplaceValidationReport</a>, <a href="https://pkg.go.dev/builtin#error">error</a>)</code>

## TelemetryDestinations

Params Types:

- <a href="https://pkg.go.dev/github.com/anthropics/anthropic-sdk-go/v2">anthropic</a>.<a href="https://pkg.go.dev/github.com/anthropics/anthropic-sdk-go/v2#TelemetryDestinationContentMode">TelemetryDestinationContentMode</a>
- <a href="https://pkg.go.dev/github.com/anthropics/anthropic-sdk-go/v2">anthropic</a>.<a href="https://pkg.go.dev/github.com/anthropics/anthropic-sdk-go/v2#TelemetryDestinationStateDisabledParams">TelemetryDestinationStateDisabledParams</a>
- <a href="https://pkg.go.dev/github.com/anthropics/anthropic-sdk-go/v2">anthropic</a>.<a href="https://pkg.go.dev/github.com/anthropics/anthropic-sdk-go/v2#TelemetryDestinationStateEnabledParams">TelemetryDestinationStateEnabledParams</a>
- <a href="https://pkg.go.dev/github.com/anthropics/anthropic-sdk-go/v2">anthropic</a>.<a href="https://pkg.go.dev/github.com/anthropics/anthropic-sdk-go/v2#TelemetryDestinationStateParamsUnion">TelemetryDestinationStateParamsUnion</a>
- <a href="https://pkg.go.dev/github.com/anthropics/anthropic-sdk-go/v2">anthropic</a>.<a href="https://pkg.go.dev/github.com/anthropics/anthropic-sdk-go/v2#TelemetryDestinationTracesParams">TelemetryDestinationTracesParams</a>
- <a href="https://pkg.go.dev/github.com/anthropics/anthropic-sdk-go/v2">anthropic</a>.<a href="https://pkg.go.dev/github.com/anthropics/anthropic-sdk-go/v2#TelemetryDestinationWorkspacesAllParams">TelemetryDestinationWorkspacesAllParams</a>
- <a href="https://pkg.go.dev/github.com/anthropics/anthropic-sdk-go/v2">anthropic</a>.<a href="https://pkg.go.dev/github.com/anthropics/anthropic-sdk-go/v2#TelemetryDestinationWorkspacesExcludeParams">TelemetryDestinationWorkspacesExcludeParams</a>
- <a href="https://pkg.go.dev/github.com/anthropics/anthropic-sdk-go/v2">anthropic</a>.<a href="https://pkg.go.dev/github.com/anthropics/anthropic-sdk-go/v2#TelemetryDestinationWorkspacesIncludeParams">TelemetryDestinationWorkspacesIncludeParams</a>
- <a href="https://pkg.go.dev/github.com/anthropics/anthropic-sdk-go/v2">anthropic</a>.<a href="https://pkg.go.dev/github.com/anthropics/anthropic-sdk-go/v2#TelemetryDestinationWorkspacesParamsUnion">TelemetryDestinationWorkspacesParamsUnion</a>

Response Types:

- <a href="https://pkg.go.dev/github.com/anthropics/anthropic-sdk-go/v2">anthropic</a>.<a href="https://pkg.go.dev/github.com/anthropics/anthropic-sdk-go/v2#DeletedTelemetryDestination">DeletedTelemetryDestination</a>
- <a href="https://pkg.go.dev/github.com/anthropics/anthropic-sdk-go/v2">anthropic</a>.<a href="https://pkg.go.dev/github.com/anthropics/anthropic-sdk-go/v2#TelemetryDestination">TelemetryDestination</a>
- <a href="https://pkg.go.dev/github.com/anthropics/anthropic-sdk-go/v2">anthropic</a>.<a href="https://pkg.go.dev/github.com/anthropics/anthropic-sdk-go/v2#TelemetryDestinationContentMode">TelemetryDestinationContentMode</a>
- <a href="https://pkg.go.dev/github.com/anthropics/anthropic-sdk-go/v2">anthropic</a>.<a href="https://pkg.go.dev/github.com/anthropics/anthropic-sdk-go/v2#TelemetryDestinationDeliveryHealth">TelemetryDestinationDeliveryHealth</a>
- <a href="https://pkg.go.dev/github.com/anthropics/anthropic-sdk-go/v2">anthropic</a>.<a href="https://pkg.go.dev/github.com/anthropics/anthropic-sdk-go/v2#TelemetryDestinationDisabledReasonUnion">TelemetryDestinationDisabledReasonUnion</a>
- <a href="https://pkg.go.dev/github.com/anthropics/anthropic-sdk-go/v2">anthropic</a>.<a href="https://pkg.go.dev/github.com/anthropics/anthropic-sdk-go/v2#TelemetryDestinationDisabledReasonCaller">TelemetryDestinationDisabledReasonCaller</a>
- <a href="https://pkg.go.dev/github.com/anthropics/anthropic-sdk-go/v2">anthropic</a>.<a href="https://pkg.go.dev/github.com/anthropics/anthropic-sdk-go/v2#TelemetryDestinationDisabledReasonInvalidAddress">TelemetryDestinationDisabledReasonInvalidAddress</a>
- <a href="https://pkg.go.dev/github.com/anthropics/anthropic-sdk-go/v2">anthropic</a>.<a href="https://pkg.go.dev/github.com/anthropics/anthropic-sdk-go/v2#TelemetryDestinationDisabledReasonRedirect">TelemetryDestinationDisabledReasonRedirect</a>
- <a href="https://pkg.go.dev/github.com/anthropics/anthropic-sdk-go/v2">anthropic</a>.<a href="https://pkg.go.dev/github.com/anthropics/anthropic-sdk-go/v2#TelemetryDestinationDisabledReasonSustainedFailure">TelemetryDestinationDisabledReasonSustainedFailure</a>
- <a href="https://pkg.go.dev/github.com/anthropics/anthropic-sdk-go/v2">anthropic</a>.<a href="https://pkg.go.dev/github.com/anthropics/anthropic-sdk-go/v2#TelemetryDestinationSignalDeliveryHealth">TelemetryDestinationSignalDeliveryHealth</a>
- <a href="https://pkg.go.dev/github.com/anthropics/anthropic-sdk-go/v2">anthropic</a>.<a href="https://pkg.go.dev/github.com/anthropics/anthropic-sdk-go/v2#TelemetryDestinationStateUnion">TelemetryDestinationStateUnion</a>
- <a href="https://pkg.go.dev/github.com/anthropics/anthropic-sdk-go/v2">anthropic</a>.<a href="https://pkg.go.dev/github.com/anthropics/anthropic-sdk-go/v2#TelemetryDestinationStateDisabled">TelemetryDestinationStateDisabled</a>
- <a href="https://pkg.go.dev/github.com/anthropics/anthropic-sdk-go/v2">anthropic</a>.<a href="https://pkg.go.dev/github.com/anthropics/anthropic-sdk-go/v2#TelemetryDestinationStateEnabled">TelemetryDestinationStateEnabled</a>
- <a href="https://pkg.go.dev/github.com/anthropics/anthropic-sdk-go/v2">anthropic</a>.<a href="https://pkg.go.dev/github.com/anthropics/anthropic-sdk-go/v2#TelemetryDestinationTestFailure">TelemetryDestinationTestFailure</a>
- <a href="https://pkg.go.dev/github.com/anthropics/anthropic-sdk-go/v2">anthropic</a>.<a href="https://pkg.go.dev/github.com/anthropics/anthropic-sdk-go/v2#TelemetryDestinationTestResponse">TelemetryDestinationTestResponse</a>
- <a href="https://pkg.go.dev/github.com/anthropics/anthropic-sdk-go/v2">anthropic</a>.<a href="https://pkg.go.dev/github.com/anthropics/anthropic-sdk-go/v2#TelemetryDestinationTestResultUnion">TelemetryDestinationTestResultUnion</a>
- <a href="https://pkg.go.dev/github.com/anthropics/anthropic-sdk-go/v2">anthropic</a>.<a href="https://pkg.go.dev/github.com/anthropics/anthropic-sdk-go/v2#TelemetryDestinationTestSuccess">TelemetryDestinationTestSuccess</a>
- <a href="https://pkg.go.dev/github.com/anthropics/anthropic-sdk-go/v2">anthropic</a>.<a href="https://pkg.go.dev/github.com/anthropics/anthropic-sdk-go/v2#TelemetryDestinationTraces">TelemetryDestinationTraces</a>
- <a href="https://pkg.go.dev/github.com/anthropics/anthropic-sdk-go/v2">anthropic</a>.<a href="https://pkg.go.dev/github.com/anthropics/anthropic-sdk-go/v2#TelemetryDestinationWorkspacesUnion">TelemetryDestinationWorkspacesUnion</a>
- <a href="https://pkg.go.dev/github.com/anthropics/anthropic-sdk-go/v2">anthropic</a>.<a href="https://pkg.go.dev/github.com/anthropics/anthropic-sdk-go/v2#TelemetryDestinationWorkspacesAll">TelemetryDestinationWorkspacesAll</a>
- <a href="https://pkg.go.dev/github.com/anthropics/anthropic-sdk-go/v2">anthropic</a>.<a href="https://pkg.go.dev/github.com/anthropics/anthropic-sdk-go/v2#TelemetryDestinationWorkspacesExclude">TelemetryDestinationWorkspacesExclude</a>
- <a href="https://pkg.go.dev/github.com/anthropics/anthropic-sdk-go/v2">anthropic</a>.<a href="https://pkg.go.dev/github.com/anthropics/anthropic-sdk-go/v2#TelemetryDestinationWorkspacesInclude">TelemetryDestinationWorkspacesInclude</a>

Methods:

- <code title="post /v1/organizations/telemetry_destinations">client.Organization.TelemetryDestinations.<a href="https://pkg.go.dev/github.com/anthropics/anthropic-sdk-go/v2#OrganizationTelemetryDestinationService.New">New</a>(ctx <a href="https://pkg.go.dev/context">context</a>.<a href="https://pkg.go.dev/context#Context">Context</a>, body <a href="https://pkg.go.dev/github.com/anthropics/anthropic-sdk-go/v2">anthropic</a>.<a href="https://pkg.go.dev/github.com/anthropics/anthropic-sdk-go/v2#OrganizationTelemetryDestinationNewParams">OrganizationTelemetryDestinationNewParams</a>) (\*<a href="https://pkg.go.dev/github.com/anthropics/anthropic-sdk-go/v2">anthropic</a>.<a href="https://pkg.go.dev/github.com/anthropics/anthropic-sdk-go/v2#TelemetryDestination">TelemetryDestination</a>, <a href="https://pkg.go.dev/builtin#error">error</a>)</code>
- <code title="get /v1/organizations/telemetry_destinations/{destination_id}">client.Organization.TelemetryDestinations.<a href="https://pkg.go.dev/github.com/anthropics/anthropic-sdk-go/v2#OrganizationTelemetryDestinationService.Get">Get</a>(ctx <a href="https://pkg.go.dev/context">context</a>.<a href="https://pkg.go.dev/context#Context">Context</a>, destinationID <a href="https://pkg.go.dev/builtin#string">string</a>) (\*<a href="https://pkg.go.dev/github.com/anthropics/anthropic-sdk-go/v2">anthropic</a>.<a href="https://pkg.go.dev/github.com/anthropics/anthropic-sdk-go/v2#TelemetryDestination">TelemetryDestination</a>, <a href="https://pkg.go.dev/builtin#error">error</a>)</code>
- <code title="post /v1/organizations/telemetry_destinations/{destination_id}">client.Organization.TelemetryDestinations.<a href="https://pkg.go.dev/github.com/anthropics/anthropic-sdk-go/v2#OrganizationTelemetryDestinationService.Update">Update</a>(ctx <a href="https://pkg.go.dev/context">context</a>.<a href="https://pkg.go.dev/context#Context">Context</a>, destinationID <a href="https://pkg.go.dev/builtin#string">string</a>, body <a href="https://pkg.go.dev/github.com/anthropics/anthropic-sdk-go/v2">anthropic</a>.<a href="https://pkg.go.dev/github.com/anthropics/anthropic-sdk-go/v2#OrganizationTelemetryDestinationUpdateParams">OrganizationTelemetryDestinationUpdateParams</a>) (\*<a href="https://pkg.go.dev/github.com/anthropics/anthropic-sdk-go/v2">anthropic</a>.<a href="https://pkg.go.dev/github.com/anthropics/anthropic-sdk-go/v2#TelemetryDestination">TelemetryDestination</a>, <a href="https://pkg.go.dev/builtin#error">error</a>)</code>
- <code title="get /v1/organizations/telemetry_destinations">client.Organization.TelemetryDestinations.<a href="https://pkg.go.dev/github.com/anthropics/anthropic-sdk-go/v2#OrganizationTelemetryDestinationService.List">List</a>(ctx <a href="https://pkg.go.dev/context">context</a>.<a href="https://pkg.go.dev/context#Context">Context</a>, query <a href="https://pkg.go.dev/github.com/anthropics/anthropic-sdk-go/v2">anthropic</a>.<a href="https://pkg.go.dev/github.com/anthropics/anthropic-sdk-go/v2#OrganizationTelemetryDestinationListParams">OrganizationTelemetryDestinationListParams</a>) (\*<a href="https://pkg.go.dev/github.com/anthropics/anthropic-sdk-go/v2/packages/pagination">pagination</a>.<a href="https://pkg.go.dev/github.com/anthropics/anthropic-sdk-go/v2/packages/pagination#PageCursor">PageCursor</a>[<a href="https://pkg.go.dev/github.com/anthropics/anthropic-sdk-go/v2">anthropic</a>.<a href="https://pkg.go.dev/github.com/anthropics/anthropic-sdk-go/v2#TelemetryDestination">TelemetryDestination</a>], <a href="https://pkg.go.dev/builtin#error">error</a>)</code>
- <code title="delete /v1/organizations/telemetry_destinations/{destination_id}">client.Organization.TelemetryDestinations.<a href="https://pkg.go.dev/github.com/anthropics/anthropic-sdk-go/v2#OrganizationTelemetryDestinationService.Delete">Delete</a>(ctx <a href="https://pkg.go.dev/context">context</a>.<a href="https://pkg.go.dev/context#Context">Context</a>, destinationID <a href="https://pkg.go.dev/builtin#string">string</a>) (\*<a href="https://pkg.go.dev/github.com/anthropics/anthropic-sdk-go/v2">anthropic</a>.<a href="https://pkg.go.dev/github.com/anthropics/anthropic-sdk-go/v2#DeletedTelemetryDestination">DeletedTelemetryDestination</a>, <a href="https://pkg.go.dev/builtin#error">error</a>)</code>
- <code title="post /v1/organizations/telemetry_destinations/{destination_id}/test">client.Organization.TelemetryDestinations.<a href="https://pkg.go.dev/github.com/anthropics/anthropic-sdk-go/v2#OrganizationTelemetryDestinationService.Test">Test</a>(ctx <a href="https://pkg.go.dev/context">context</a>.<a href="https://pkg.go.dev/context#Context">Context</a>, destinationID <a href="https://pkg.go.dev/builtin#string">string</a>) (\*<a href="https://pkg.go.dev/github.com/anthropics/anthropic-sdk-go/v2">anthropic</a>.<a href="https://pkg.go.dev/github.com/anthropics/anthropic-sdk-go/v2#TelemetryDestinationTestResponse">TelemetryDestinationTestResponse</a>, <a href="https://pkg.go.dev/builtin#error">error</a>)</code>
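
A failed test is reported inside the response, separately from the Go `error` returned when the call itself fails: the test result is a `TelemetryDestinationTestSuccess` (`success`) or a `TelemetryDestinationTestFailure` (`failure`, with the reason). A minimal sketch of checking both cases under a context deadline; `testResponse`, `testResult`, `testFunc`, `errTestFailed`, and `checkDestination` are hypothetical.

```go
package main

import (
	"context"
	"errors"
	"fmt"
	"time"
)

// testResult is a hypothetical stand-in for TelemetryDestinationTestResultUnion.
// Type is "success" or "failure"; a failure also carries the reason in Error.
type testResult struct {
	Type  string
	Error string
}

// testResponse is a hypothetical stand-in for TelemetryDestinationTestResponse.
type testResponse struct {
	Result testResult
}

// testFunc (hypothetical) mirrors the shape of the Test method's signature.
type testFunc func(ctx context.Context, destinationID string) (*testResponse, error)

var errTestFailed = errors.New("destination test failed")

// checkDestination (hypothetical helper) bounds the call with a timeout and
// distinguishes a failed call from a failed test result.
func checkDestination(ctx context.Context, id string, timeout time.Duration, test testFunc) error {
	ctx, cancel := context.WithTimeout(ctx, timeout)
	defer cancel()

	resp, err := test(ctx, id)
	if err != nil {
		return fmt.Errorf("calling test for %s: %w", id, err)
	}
	if resp.Result.Type == "failure" {
		return fmt.Errorf("%s: %w: %s", id, errTestFailed, resp.Result.Error)
	}
	return nil
}

func main() {
	// Fake call that completes normally but reports a failed test.
	failing := func(context.Context, string) (*testResponse, error) {
		return &testResponse{Result: testResult{Type: "failure", Error: "timeout"}}, nil
	}
	err := checkDestination(context.Background(), "example-destination-id", time.Second, failing)
	fmt.Println(errors.Is(err, errTestFailed)) // true
}
```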

### Workspaces

Response Types:

- <a href="https://pkg.go.dev/github.com/anthropics/anthropic-sdk-go/v2">anthropic</a>.<a href="https://pkg.go.dev/github.com/anthropics/anthropic-sdk-go/v2#DeletedTelemetryDestinationWorkspace">DeletedTelemetryDestinationWorkspace</a>
- <a href="https://pkg.go.dev/github.com/anthropics/anthropic-sdk-go/v2">anthropic</a>.<a href="https://pkg.go.dev/github.com/anthropics/anthropic-sdk-go/v2#TelemetryDestinationWorkspace">TelemetryDestinationWorkspace</a>

Methods:

- <code title="get /v1/organizations/telemetry_destinations/{destination_id}/workspaces">client.Organization.TelemetryDestinations.Workspaces.<a href="https://pkg.go.dev/github.com/anthropics/anthropic-sdk-go/v2#OrganizationTelemetryDestinationWorkspaceService.List">List</a>(ctx <a href="https://pkg.go.dev/context">context</a>.<a href="https://pkg.go.dev/context#Context">Context</a>, destinationID <a href="https://pkg.go.dev/builtin#string">string</a>, query <a href="https://pkg.go.dev/github.com/anthropics/anthropic-sdk-go/v2">anthropic</a>.<a href="https://pkg.go.dev/github.com/anthropics/anthropic-sdk-go/v2#OrganizationTelemetryDestinationWorkspaceListParams">OrganizationTelemetryDestinationWorkspaceListParams</a>) (\*<a href="https://pkg.go.dev/github.com/anthropics/anthropic-sdk-go/v2/packages/pagination">pagination</a>.<a href="https://pkg.go.dev/github.com/anthropics/anthropic-sdk-go/v2/packages/pagination#PageCursor">PageCursor</a>[<a href="https://pkg.go.dev/github.com/anthropics/anthropic-sdk-go/v2">anthropic</a>.<a href="https://pkg.go.dev/github.com/anthropics/anthropic-sdk-go/v2#TelemetryDestinationWorkspace">TelemetryDestinationWorkspace</a>], <a href="https://pkg.go.dev/builtin#error">error</a>)</code>
- <code title="post /v1/organizations/telemetry_destinations/{destination_id}/workspaces/{workspace_id}">client.Organization.TelemetryDestinations.Workspaces.<a href="https://pkg.go.dev/github.com/anthropics/anthropic-sdk-go/v2#OrganizationTelemetryDestinationWorkspaceService.Add">Add</a>(ctx <a href="https://pkg.go.dev/context">context</a>.<a href="https://pkg.go.dev/context#Context">Context</a>, workspaceID <a href="https://pkg.go.dev/builtin#string">string</a>, body <a href="https://pkg.go.dev/github.com/anthropics/anthropic-sdk-go/v2">anthropic</a>.<a href="https://pkg.go.dev/github.com/anthropics/anthropic-sdk-go/v2#OrganizationTelemetryDestinationWorkspaceAddParams">OrganizationTelemetryDestinationWorkspaceAddParams</a>) (\*<a href="https://pkg.go.dev/github.com/anthropics/anthropic-sdk-go/v2">anthropic</a>.<a href="https://pkg.go.dev/github.com/anthropics/anthropic-sdk-go/v2#TelemetryDestinationWorkspace">TelemetryDestinationWorkspace</a>, <a href="https://pkg.go.dev/builtin#error">error</a>)</code>
- <code title="delete /v1/organizations/telemetry_destinations/{destination_id}/workspaces/{workspace_id}">client.Organization.TelemetryDestinations.Workspaces.<a href="https://pkg.go.dev/github.com/anthropics/anthropic-sdk-go/v2#OrganizationTelemetryDestinationWorkspaceService.Remove">Remove</a>(ctx <a href="https://pkg.go.dev/context">context</a>.<a href="https://pkg.go.dev/context#Context">Context</a>, workspaceID <a href="https://pkg.go.dev/builtin#string">string</a>, body <a href="https://pkg.go.dev/github.com/anthropics/anthropic-sdk-go/v2">anthropic</a>.<a href="https://pkg.go.dev/github.com/anthropics/anthropic-sdk-go/v2#OrganizationTelemetryDestinationWorkspaceRemoveParams">OrganizationTelemetryDestinationWorkspaceRemoveParams</a>) (\*<a href="https://pkg.go.dev/github.com/anthropics/anthropic-sdk-go/v2">anthropic</a>.<a href="https://pkg.go.dev/github.com/anthropics/anthropic-sdk-go/v2#DeletedTelemetryDestinationWorkspace">DeletedTelemetryDestinationWorkspace</a>, <a href="https://pkg.go.dev/builtin#error">error</a>)</code>

## Academy

### Enrollments

Response Types:

- <a href="https://pkg.go.dev/github.com/anthropics/anthropic-sdk-go/v2">anthropic</a>.<a href="https://pkg.go.dev/github.com/anthropics/anthropic-sdk-go/v2#AcademyEnrollment">AcademyEnrollment</a>
- <a href="https://pkg.go.dev/github.com/anthropics/anthropic-sdk-go/v2">anthropic</a>.<a href="https://pkg.go.dev/github.com/anthropics/anthropic-sdk-go/v2#AcademyEnrollmentActorUnion">AcademyEnrollmentActorUnion</a>
- <a href="https://pkg.go.dev/github.com/anthropics/anthropic-sdk-go/v2">anthropic</a>.<a href="https://pkg.go.dev/github.com/anthropics/anthropic-sdk-go/v2#AcademyEnrollmentCompletedStatus">AcademyEnrollmentCompletedStatus</a>
- <a href="https://pkg.go.dev/github.com/anthropics/anthropic-sdk-go/v2">anthropic</a>.<a href="https://pkg.go.dev/github.com/anthropics/anthropic-sdk-go/v2#AcademyEnrollmentEnrolledStatus">AcademyEnrollmentEnrolledStatus</a>
- <a href="https://pkg.go.dev/github.com/anthropics/anthropic-sdk-go/v2">anthropic</a>.<a href="https://pkg.go.dev/github.com/anthropics/anthropic-sdk-go/v2#AcademyEnrollmentInProgressStatus">AcademyEnrollmentInProgressStatus</a>
- <a href="https://pkg.go.dev/github.com/anthropics/anthropic-sdk-go/v2">anthropic</a>.<a href="https://pkg.go.dev/github.com/anthropics/anthropic-sdk-go/v2#AcademyEnrollmentStatusUnion">AcademyEnrollmentStatusUnion</a>
- <a href="https://pkg.go.dev/github.com/anthropics/anthropic-sdk-go/v2">anthropic</a>.<a href="https://pkg.go.dev/github.com/anthropics/anthropic-sdk-go/v2#AcademyEnrollmentUserActor">AcademyEnrollmentUserActor</a>
- <a href="https://pkg.go.dev/github.com/anthropics/anthropic-sdk-go/v2">anthropic</a>.<a href="https://pkg.go.dev/github.com/anthropics/anthropic-sdk-go/v2#AcademyEnrollmentWithdrawnStatus">AcademyEnrollmentWithdrawnStatus</a>

Methods:

- <code title="get /v1/organizations/academy/enrollments">client.Organization.Academy.Enrollments.<a href="https://pkg.go.dev/github.com/anthropics/anthropic-sdk-go/v2#OrganizationAcademyEnrollmentService.List">List</a>(ctx <a href="https://pkg.go.dev/context">context</a>.<a href="https://pkg.go.dev/context#Context">Context</a>, query <a href="https://pkg.go.dev/github.com/anthropics/anthropic-sdk-go/v2">anthropic</a>.<a href="https://pkg.go.dev/github.com/anthropics/anthropic-sdk-go/v2#OrganizationAcademyEnrollmentListParams">OrganizationAcademyEnrollmentListParams</a>) (\*<a href="https://pkg.go.dev/github.com/anthropics/anthropic-sdk-go/v2/packages/pagination">pagination</a>.<a href="https://pkg.go.dev/github.com/anthropics/anthropic-sdk-go/v2/packages/pagination#PageCursor">PageCursor</a>[<a href="https://pkg.go.dev/github.com/anthropics/anthropic-sdk-go/v2">anthropic</a>.<a href="https://pkg.go.dev/github.com/anthropics/anthropic-sdk-go/v2#AcademyEnrollment">AcademyEnrollment</a>], <a href="https://pkg.go.dev/builtin#error">error</a>)</code>
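
`List` returns a single `PageCursor` page rather than every enrollment. A minimal sketch of draining a cursor-paginated listing follows, assuming each page carries its items plus an opaque cursor that is empty on the last page. The `cursorPage`, `enrollment`, `collectAll`, and `fakeList` names and their fields are hypothetical stand-ins, not SDK definitions.

```go
package main

import (
	"context"
	"fmt"
)

// enrollment is a hypothetical stand-in for AcademyEnrollment.
type enrollment struct {
	ID string
}

// cursorPage is a hypothetical stand-in for pagination.PageCursor.
// Assumption: an empty NextPage marks the final page.
type cursorPage[T any] struct {
	Data     []T
	NextPage string
}

// collectAll calls fetch repeatedly, passing each page's cursor to the next
// call, and returns the concatenated items.
func collectAll[T any](ctx context.Context, fetch func(context.Context, string) (*cursorPage[T], error)) ([]T, error) {
	var all []T
	cursor := "" // an empty cursor requests the first page
	for {
		page, err := fetch(ctx, cursor)
		if err != nil {
			return nil, fmt.Errorf("fetch page %q: %w", cursor, err)
		}
		all = append(all, page.Data...)
		if page.NextPage == "" {
			return all, nil
		}
		cursor = page.NextPage
	}
}

// fakeList serves two in-memory pages in place of the real endpoint.
func fakeList(_ context.Context, cursor string) (*cursorPage[enrollment], error) {
	switch cursor {
	case "":
		return &cursorPage[enrollment]{Data: []enrollment{{ID: "e1"}, {ID: "e2"}}, NextPage: "p2"}, nil
	case "p2":
		return &cursorPage[enrollment]{Data: []enrollment{{ID: "e3"}}}, nil
	}
	return nil, fmt.Errorf("unknown cursor %q", cursor)
}

func main() {
	all, err := collectAll(context.Background(), fakeList)
	if err != nil {
		panic(err)
	}
	fmt.Println(len(all)) // 3
}
```

The cursor is passed back unchanged and never parsed. If the `pagination` package provides its own next-page helper, prefer it over a hand-written loop.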

# Beta

Params Types:

- <a href="https://pkg.go.dev/github.com/anthropics/anthropic-sdk-go/v2">anthropic</a>.<a href="https://pkg.go.dev/github.com/anthropics/anthropic-sdk-go/v2#AnthropicBeta">AnthropicBeta</a>
- <a href="https://pkg.go.dev/github.com/anthropics/anthropic-sdk-go/v2">anthropic</a>.<a href="https://pkg.go.dev/github.com/anthropics/anthropic-sdk-go/v2#BetaCurrency">BetaCurrency</a>
- <a href="https://pkg.go.dev/github.com/anthropics/anthropic-sdk-go/v2">anthropic</a>.<a href="https://pkg.go.dev/github.com/anthropics/anthropic-sdk-go/v2#BetaMonetaryAmountParam">BetaMonetaryAmountParam</a>

Response Types:

- <a href="https://pkg.go.dev/github.com/anthropics/anthropic-sdk-go/v2">anthropic</a>.<a href="https://pkg.go.dev/github.com/anthropics/anthropic-sdk-go/v2#BetaAPIErrorObject">BetaAPIErrorObject</a>
- <a href="https://pkg.go.dev/github.com/anthropics/anthropic-sdk-go/v2">anthropic</a>.<a href="https://pkg.go.dev/github.com/anthropics/anthropic-sdk-go/v2#BetaAuthenticationErrorObject">BetaAuthenticationErrorObject</a>
- <a href="https://pkg.go.dev/github.com/anthropics/anthropic-sdk-go/v2">anthropic</a>.<a href="https://pkg.go.dev/github.com/anthropics/anthropic-sdk-go/v2#BetaBillingErrorObject">BetaBillingErrorObject</a>
- <a href="https://pkg.go.dev/github.com/anthropics/anthropic-sdk-go/v2">anthropic</a>.<a href="https://pkg.go.dev/github.com/anthropics/anthropic-sdk-go/v2#BetaCMEKNotRuledOutErrorDetails">BetaCMEKNotRuledOutErrorDetails</a>
- <a href="https://pkg.go.dev/github.com/anthropics/anthropic-sdk-go/v2">anthropic</a>.<a href="https://pkg.go.dev/github.com/anthropics/anthropic-sdk-go/v2#BetaCMEKOperationUnsupportedErrorDetails">BetaCMEKOperationUnsupportedErrorDetails</a>
- <a href="https://pkg.go.dev/github.com/anthropics/anthropic-sdk-go/v2">anthropic</a>.<a href="https://pkg.go.dev/github.com/anthropics/anthropic-sdk-go/v2#BetaCredentialAlreadyExistsErrorDetails">BetaCredentialAlreadyExistsErrorDetails</a>
- <a href="https://pkg.go.dev/github.com/anthropics/anthropic-sdk-go/v2">anthropic</a>.<a href="https://pkg.go.dev/github.com/anthropics/anthropic-sdk-go/v2#BetaCredentialAuthRequiredErrorDetails">BetaCredentialAuthRequiredErrorDetails</a>
- <a href="https://pkg.go.dev/github.com/anthropics/anthropic-sdk-go/v2">anthropic</a>.<a href="https://pkg.go.dev/github.com/anthropics/anthropic-sdk-go/v2#BetaCredentialHostInUseErrorDetails">BetaCredentialHostInUseErrorDetails</a>
- <a href="https://pkg.go.dev/github.com/anthropics/anthropic-sdk-go/v2">anthropic</a>.<a href="https://pkg.go.dev/github.com/anthropics/anthropic-sdk-go/v2#BetaCredentialHostNotAllowedErrorDetails">BetaCredentialHostNotAllowedErrorDetails</a>
- <a href="https://pkg.go.dev/github.com/anthropics/anthropic-sdk-go/v2">anthropic</a>.<a href="https://pkg.go.dev/github.com/anthropics/anthropic-sdk-go/v2#BetaCredentialHostRestrictedErrorDetails">BetaCredentialHostRestrictedErrorDetails</a>
- <a href="https://pkg.go.dev/github.com/anthropics/anthropic-sdk-go/v2">anthropic</a>.<a href="https://pkg.go.dev/github.com/anthropics/anthropic-sdk-go/v2#BetaCredentialLimitExceededErrorDetails">BetaCredentialLimitExceededErrorDetails</a>
- <a href="https://pkg.go.dev/github.com/anthropics/anthropic-sdk-go/v2">anthropic</a>.<a href="https://pkg.go.dev/github.com/anthropics/anthropic-sdk-go/v2#BetaCredentialReadOnlyErrorDetails">BetaCredentialReadOnlyErrorDetails</a>
- <a href="https://pkg.go.dev/github.com/anthropics/anthropic-sdk-go/v2">anthropic</a>.<a href="https://pkg.go.dev/github.com/anthropics/anthropic-sdk-go/v2#BetaCurrency">BetaCurrency</a>
- <a href="https://pkg.go.dev/github.com/anthropics/anthropic-sdk-go/v2">anthropic</a>.<a href="https://pkg.go.dev/github.com/anthropics/anthropic-sdk-go/v2#BetaErrorObjectUnion">BetaErrorObjectUnion</a>
- <a href="https://pkg.go.dev/github.com/anthropics/anthropic-sdk-go/v2">anthropic</a>.<a href="https://pkg.go.dev/github.com/anthropics/anthropic-sdk-go/v2#BetaErrorResponse">BetaErrorResponse</a>
- <a href="https://pkg.go.dev/github.com/anthropics/anthropic-sdk-go/v2">anthropic</a>.<a href="https://pkg.go.dev/github.com/anthropics/anthropic-sdk-go/v2#BetaExternalKeyNotFoundErrorDetails">BetaExternalKeyNotFoundErrorDetails</a>
- <a href="https://pkg.go.dev/github.com/anthropics/anthropic-sdk-go/v2">anthropic</a>.<a href="https://pkg.go.dev/github.com/anthropics/anthropic-sdk-go/v2#BetaExternalKeyProviderMismatchErrorDetails">BetaExternalKeyProviderMismatchErrorDetails</a>
- <a href="https://pkg.go.dev/github.com/anthropics/anthropic-sdk-go/v2">anthropic</a>.<a href="https://pkg.go.dev/github.com/anthropics/anthropic-sdk-go/v2#BetaGatewayTimeoutErrorObject">BetaGatewayTimeoutErrorObject</a>
- <a href="https://pkg.go.dev/github.com/anthropics/anthropic-sdk-go/v2">anthropic</a>.<a href="https://pkg.go.dev/github.com/anthropics/anthropic-sdk-go/v2#BetaGCPProjectControlledByAnotherOrganizationErrorDetails">BetaGCPProjectControlledByAnotherOrganizationErrorDetails</a>
- <a href="https://pkg.go.dev/github.com/anthropics/anthropic-sdk-go/v2">anthropic</a>.<a href="https://pkg.go.dev/github.com/anthropics/anthropic-sdk-go/v2#BetaGCPProjectNotVerifiedErrorDetails">BetaGCPProjectNotVerifiedErrorDetails</a>
- <a href="https://pkg.go.dev/github.com/anthropics/anthropic-sdk-go/v2">anthropic</a>.<a href="https://pkg.go.dev/github.com/anthropics/anthropic-sdk-go/v2#BetaInvalidRequestErrorObject">BetaInvalidRequestErrorObject</a>
- <a href="https://pkg.go.dev/github.com/anthropics/anthropic-sdk-go/v2">anthropic</a>.<a href="https://pkg.go.dev/github.com/anthropics/anthropic-sdk-go/v2#BetaIPNotInAllowedRangeErrorDetails">BetaIPNotInAllowedRangeErrorDetails</a>
- <a href="https://pkg.go.dev/github.com/anthropics/anthropic-sdk-go/v2">anthropic</a>.<a href="https://pkg.go.dev/github.com/anthropics/anthropic-sdk-go/v2#BetaMCPServerNameInvalidErrorDetails">BetaMCPServerNameInvalidErrorDetails</a>
- <a href="https://pkg.go.dev/github.com/anthropics/anthropic-sdk-go/v2">anthropic</a>.<a href="https://pkg.go.dev/github.com/anthropics/anthropic-sdk-go/v2#BetaMonetaryAmount">BetaMonetaryAmount</a>
- <a href="https://pkg.go.dev/github.com/anthropics/anthropic-sdk-go/v2">anthropic</a>.<a href="https://pkg.go.dev/github.com/anthropics/anthropic-sdk-go/v2#BetaNotFoundErrorObject">BetaNotFoundErrorObject</a>
- <a href="https://pkg.go.dev/github.com/anthropics/anthropic-sdk-go/v2">anthropic</a>.<a href="https://pkg.go.dev/github.com/anthropics/anthropic-sdk-go/v2#BetaOrganizationMCPServersDisabledErrorDetails">BetaOrganizationMCPServersDisabledErrorDetails</a>
- <a href="https://pkg.go.dev/github.com/anthropics/anthropic-sdk-go/v2">anthropic</a>.<a href="https://pkg.go.dev/github.com/anthropics/anthropic-sdk-go/v2#BetaOrganizationNotEnrolledInBetaErrorDetails">BetaOrganizationNotEnrolledInBetaErrorDetails</a>
- <a href="https://pkg.go.dev/github.com/anthropics/anthropic-sdk-go/v2">anthropic</a>.<a href="https://pkg.go.dev/github.com/anthropics/anthropic-sdk-go/v2#BetaOverloadedErrorObject">BetaOverloadedErrorObject</a>
- <a href="https://pkg.go.dev/github.com/anthropics/anthropic-sdk-go/v2">anthropic</a>.<a href="https://pkg.go.dev/github.com/anthropics/anthropic-sdk-go/v2#BetaPermissionErrorObject">BetaPermissionErrorObject</a>
- <a href="https://pkg.go.dev/github.com/anthropics/anthropic-sdk-go/v2">anthropic</a>.<a href="https://pkg.go.dev/github.com/anthropics/anthropic-sdk-go/v2#BetaRateLimitErrorObject">BetaRateLimitErrorObject</a>
- <a href="https://pkg.go.dev/github.com/anthropics/anthropic-sdk-go/v2">anthropic</a>.<a href="https://pkg.go.dev/github.com/anthropics/anthropic-sdk-go/v2#BetaRegionNotSupportedErrorDetails">BetaRegionNotSupportedErrorDetails</a>
- <a href="https://pkg.go.dev/github.com/anthropics/anthropic-sdk-go/v2">anthropic</a>.<a href="https://pkg.go.dev/github.com/anthropics/anthropic-sdk-go/v2#BetaRemoteSessionsNotEnabledErrorDetails">BetaRemoteSessionsNotEnabledErrorDetails</a>
- <a href="https://pkg.go.dev/github.com/anthropics/anthropic-sdk-go/v2">anthropic</a>.<a href="https://pkg.go.dev/github.com/anthropics/anthropic-sdk-go/v2#BetaRequestBodyTimeoutErrorDetails">BetaRequestBodyTimeoutErrorDetails</a>
- <a href="https://pkg.go.dev/github.com/anthropics/anthropic-sdk-go/v2">anthropic</a>.<a href="https://pkg.go.dev/github.com/anthropics/anthropic-sdk-go/v2#BetaStorageInUseErrorDetails">BetaStorageInUseErrorDetails</a>
- <a href="https://pkg.go.dev/github.com/anthropics/anthropic-sdk-go/v2">anthropic</a>.<a href="https://pkg.go.dev/github.com/anthropics/anthropic-sdk-go/v2#BetaStorageNotApprovedErrorDetails">BetaStorageNotApprovedErrorDetails</a>
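
The names above suggest that `BetaErrorResponse` wraps a `BetaErrorObjectUnion` whose variants are the `Beta…ErrorObject` types. The sketch below decodes such an envelope and branches on the variant, assuming a JSON shape of `{"type":"error","error":{"type":…,"message":…}}` and snake_case discriminator values such as `rate_limit_error`. The `errorEnvelope` type and `retryable` function are hypothetical, and the retry policy is an illustrative choice rather than the SDK's.

```go
package main

import (
	"encoding/json"
	"fmt"
)

// errorEnvelope is a hypothetical stand-in for BetaErrorResponse.
// Assumption: the inner "type" field selects the union variant.
type errorEnvelope struct {
	Type  string `json:"type"`
	Error struct {
		Type    string `json:"type"`
		Message string `json:"message"`
	} `json:"error"`
}

// retryable reports whether an error body describes a condition that may
// clear on its own. The discriminator strings are assumed values.
func retryable(body []byte) (bool, error) {
	var env errorEnvelope
	if err := json.Unmarshal(body, &env); err != nil {
		return false, fmt.Errorf("decode error body: %w", err)
	}
	switch env.Error.Type {
	case "rate_limit_error", "overloaded_error", "timeout_error", "api_error":
		return true, nil
	default:
		// Authentication, permission, billing, not-found, invalid-request,
		// and unrecognized errors are treated as not worth retrying.
		return false, nil
	}
}

func main() {
	body := []byte(`{"type":"error","error":{"type":"rate_limit_error","message":"example"}}`)
	ok, err := retryable(body)
	if err != nil {
		panic(err)
	}
	fmt.Println(ok) // true
}
```

Defaulting to "do not retry" keeps the code conservative when a response contains a variant it does not recognize.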

## Models

Response Types:

- <a href="https://pkg.go.dev/github.com/anthropics/anthropic-sdk-go/v2">anthropic</a>.<a href="https://pkg.go.dev/github.com/anthropics/anthropic-sdk-go/v2#BetaCapabilitySupport">BetaCapabilitySupport</a>
- <a href="https://pkg.go.dev/github.com/anthropics/anthropic-sdk-go/v2">anthropic</a>.<a href="https://pkg.go.dev/github.com/anthropics/anthropic-sdk-go/v2#BetaCompactionCapability">BetaCompactionCapability</a>
- <a href="https://pkg.go.dev/github.com/anthropics/anthropic-sdk-go/v2">anthropic</a>.<a href="https://pkg.go.dev/github.com/anthropics/anthropic-sdk-go/v2#BetaContextManagementCapability">BetaContextManagementCapability</a>
- <a href="https://pkg.go.dev/github.com/anthropics/anthropic-sdk-go/v2">anthropic</a>.<a href="https://pkg.go.dev/github.com/anthropics/anthropic-sdk-go/v2#BetaEffortCapability">BetaEffortCapability</a>
- <a href="https://pkg.go.dev/github.com/anthropics/anthropic-sdk-go/v2">anthropic</a>.<a href="https://pkg.go.dev/github.com/anthropics/anthropic-sdk-go/v2#BetaModelCapabilities">BetaModelCapabilities</a>
- <a href="https://pkg.go.dev/github.com/anthropics/anthropic-sdk-go/v2">anthropic</a>.<a href="https://pkg.go.dev/github.com/anthropics/anthropic-sdk-go/v2#BetaModelInfo">BetaModelInfo</a>
- <a href="https://pkg.go.dev/github.com/anthropics/anthropic-sdk-go/v2">anthropic</a>.<a href="https://pkg.go.dev/github.com/anthropics/anthropic-sdk-go/v2#BetaModelLine">BetaModelLine</a>
- <a href="https://pkg.go.dev/github.com/anthropics/anthropic-sdk-go/v2">anthropic</a>.<a href="https://pkg.go.dev/github.com/anthropics/anthropic-sdk-go/v2#BetaServerToolsCapability">BetaServerToolsCapability</a>
- <a href="https://pkg.go.dev/github.com/anthropics/anthropic-sdk-go/v2">anthropic</a>.<a href="https://pkg.go.dev/github.com/anthropics/anthropic-sdk-go/v2#BetaThinkingCapability">BetaThinkingCapability</a>
- <a href="https://pkg.go.dev/github.com/anthropics/anthropic-sdk-go/v2">anthropic</a>.<a href="https://pkg.go.dev/github.com/anthropics/anthropic-sdk-go/v2#BetaThinkingTypes">BetaThinkingTypes</a>

Methods:

- <code title="get /v1/models/{model_id}">client.Beta.Models.<a href="https://pkg.go.dev/github.com/anthropics/anthropic-sdk-go/v2#BetaModelService.Get">Get</a>(ctx <a href="https://pkg.go.dev/context">context</a>.<a href="https://pkg.go.dev/context#Context">Context</a>, modelID <a href="https://pkg.go.dev/builtin#string">string</a>, query <a href="https://pkg.go.dev/github.com/anthropics/anthropic-sdk-go/v2">anthropic</a>.<a href="https://pkg.go.dev/github.com/anthropics/anthropic-sdk-go/v2#BetaModelGetParams">BetaModelGetParams</a>) (\*<a href="https://pkg.go.dev/github.com/anthropics/anthropic-sdk-go/v2">anthropic</a>.<a href="https://pkg.go.dev/github.com/anthropics/anthropic-sdk-go/v2#BetaModelInfo">BetaModelInfo</a>, <a href="https://pkg.go.dev/builtin#error">error</a>)</code>
- <code title="get /v1/models">client.Beta.Models.<a href="https://pkg.go.dev/github.com/anthropics/anthropic-sdk-go/v2#BetaModelService.List">List</a>(ctx <a href="https://pkg.go.dev/context">context</a>.<a href="https://pkg.go.dev/context#Context">Context</a>, params <a href="https://pkg.go.dev/github.com/anthropics/anthropic-sdk-go/v2">anthropic</a>.<a href="https://pkg.go.dev/github.com/anthropics/anthropic-sdk-go/v2#BetaModelListParams">BetaModelListParams</a>) (\*<a href="https://pkg.go.dev/github.com/anthropics/anthropic-sdk-go/v2/packages/pagination">pagination</a>.<a href="https://pkg.go.dev/github.com/anthropics/anthropic-sdk-go/v2/packages/pagination#Page">Page</a>[<a href="https://pkg.go.dev/github.com/anthropics/anthropic-sdk-go/v2">anthropic</a>.<a href="https://pkg.go.dev/github.com/anthropics/anthropic-sdk-go/v2#BetaModelInfo">BetaModelInfo</a>], <a href="https://pkg.go.dev/builtin#error">error</a>)</code>
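
`List` returns a `Page` of `BetaModelInfo` values, which appears to be ID-based pagination. The sketch below walks `GET /v1/models` under the assumption that each page reports `has_more` and `last_id` and that the next page is requested with an `after_id` query parameter. The `modelPage`, `listModelIDs`, and `fakeFetch` names and the model IDs are hypothetical, and the HTTP layer is replaced by an in-memory function.

```go
package main

import (
	"encoding/json"
	"fmt"
	"net/url"
)

// modelPage is a hypothetical stand-in for pagination.Page[BetaModelInfo].
// Assumption: the JSON field names below match the response body.
type modelPage struct {
	Data []struct {
		ID string `json:"id"`
	} `json:"data"`
	HasMore bool   `json:"has_more"`
	LastID  string `json:"last_id"`
}

// listModelIDs follows last_id from page to page and returns every model ID.
func listModelIDs(fetch func(path string) (string, error)) ([]string, error) {
	var ids []string
	path := "/v1/models"
	for {
		body, err := fetch(path)
		if err != nil {
			return nil, err
		}
		var page modelPage
		if err := json.Unmarshal([]byte(body), &page); err != nil {
			return nil, fmt.Errorf("decode %s: %w", path, err)
		}
		for _, m := range page.Data {
			ids = append(ids, m.ID)
		}
		if !page.HasMore || page.LastID == "" {
			return ids, nil
		}
		// Assumed query parameter: resume after the last ID seen.
		path = "/v1/models?" + url.Values{"after_id": {page.LastID}}.Encode()
	}
}

// fakeFetch serves two canned pages with placeholder model IDs.
func fakeFetch(path string) (string, error) {
	switch path {
	case "/v1/models":
		return `{"data":[{"id":"model-a"},{"id":"model-b"}],"has_more":true,"last_id":"model-b"}`, nil
	case "/v1/models?after_id=model-b":
		return `{"data":[{"id":"model-c"}],"has_more":false,"last_id":"model-c"}`, nil
	}
	return "", fmt.Errorf("unexpected path %q", path)
}

func main() {
	ids, err := listModelIDs(fakeFetch)
	if err != nil {
		panic(err)
	}
	fmt.Println(ids) // [model-a model-b model-c]
}
```

An ID collected this way is presumably what `Get` expects as its `modelID` argument.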

## Messages

Params Types:

- <a href="https://pkg.go.dev/github.com/anthropics/anthropic-sdk-go/v2">anthropic</a>.<a href="https://pkg.go.dev/github.com/anthropics/anthropic-sdk-go/v2#BetaAdvisorRedactedResultBlockParam">BetaAdvisorRedactedResultBlockParam</a>
- <a href="https://pkg.go.dev/github.com/anthropics/anthropic-sdk-go/v2">anthropic</a>.<a href="https://pkg.go.dev/github.com/anthropics/anthropic-sdk-go/v2#BetaAdvisorResultBlockParam">BetaAdvisorResultBlockParam</a>
- <a href="https://pkg.go.dev/github.com/anthropics/anthropic-sdk-go/v2">anthropic</a>.<a href="https://pkg.go.dev/github.com/anthropics/anthropic-sdk-go/v2#BetaAdvisorTool20260301Param">BetaAdvisorTool20260301Param</a>
- <a href="https://pkg.go.dev/github.com/anthropics/anthropic-sdk-go/v2">anthropic</a>.<a href="https://pkg.go.dev/github.com/anthropics/anthropic-sdk-go/v2#BetaAdvisorToolResultBlockParam">BetaAdvisorToolResultBlockParam</a>
- <a href="https://pkg.go.dev/github.com/anthropics/anthropic-sdk-go/v2">anthropic</a>.<a href="https://pkg.go.dev/github.com/anthropics/anthropic-sdk-go/v2#BetaAdvisorToolResultErrorParam">BetaAdvisorToolResultErrorParam</a>
- <a href="https://pkg.go.dev/github.com/anthropics/anthropic-sdk-go/v2">anthropic</a>.<a href="https://pkg.go.dev/github.com/anthropics/anthropic-sdk-go/v2#BetaAllThinkingTurnsParam">BetaAllThinkingTurnsParam</a>
- <a href="https://pkg.go.dev/github.com/anthropics/anthropic-sdk-go/v2">anthropic</a>.<a href="https://pkg.go.dev/github.com/anthropics/anthropic-sdk-go/v2#BetaAssistantMessageParam">BetaAssistantMessageParam</a>
- <a href="https://pkg.go.dev/github.com/anthropics/anthropic-sdk-go/v2">anthropic</a>.<a href="https://pkg.go.dev/github.com/anthropics/anthropic-sdk-go/v2#BetaBase64ImageSourceParam">BetaBase64ImageSourceParam</a>
- <a href="https://pkg.go.dev/github.com/anthropics/anthropic-sdk-go/v2">anthropic</a>.<a href="https://pkg.go.dev/github.com/anthropics/anthropic-sdk-go/v2#BetaBase64PDFSourceParam">BetaBase64PDFSourceParam</a>
- <a href="https://pkg.go.dev/github.com/anthropics/anthropic-sdk-go/v2">anthropic</a>.<a href="https://pkg.go.dev/github.com/anthropics/anthropic-sdk-go/v2#BetaBashCodeExecutionOutputBlockParam">BetaBashCodeExecutionOutputBlockParam</a>
- <a href="https://pkg.go.dev/github.com/anthropics/anthropic-sdk-go/v2">anthropic</a>.<a href="https://pkg.go.dev/github.com/anthropics/anthropic-sdk-go/v2#BetaBashCodeExecutionResultBlockParam">BetaBashCodeExecutionResultBlockParam</a>
- <a href="https://pkg.go.dev/github.com/anthropics/anthropic-sdk-go/v2">anthropic</a>.<a href="https://pkg.go.dev/github.com/anthropics/anthropic-sdk-go/v2#BetaBashCodeExecutionToolResultBlockParam">BetaBashCodeExecutionToolResultBlockParam</a>
- <a href="https://pkg.go.dev/github.com/anthropics/anthropic-sdk-go/v2">anthropic</a>.<a href="https://pkg.go.dev/github.com/anthropics/anthropic-sdk-go/v2#BetaBashCodeExecutionToolResultErrorParam">BetaBashCodeExecutionToolResultErrorParam</a>
- <a href="https://pkg.go.dev/github.com/anthropics/anthropic-sdk-go/v2">anthropic</a>.<a href="https://pkg.go.dev/github.com/anthropics/anthropic-sdk-go/v2#BetaBillTo">BetaBillTo</a>
- <a href="https://pkg.go.dev/github.com/anthropics/anthropic-sdk-go/v2">anthropic</a>.<a href="https://pkg.go.dev/github.com/anthropics/anthropic-sdk-go/v2#BetaBillingPolicyParam">BetaBillingPolicyParam</a>
- <a href="https://pkg.go.dev/github.com/anthropics/anthropic-sdk-go/v2">anthropic</a>.<a href="https://pkg.go.dev/github.com/anthropics/anthropic-sdk-go/v2#BetaBrowserCloseTabConfigParam">BetaBrowserCloseTabConfigParam</a>
- <a href="https://pkg.go.dev/github.com/anthropics/anthropic-sdk-go/v2">anthropic</a>.<a href="https://pkg.go.dev/github.com/anthropics/anthropic-sdk-go/v2#BetaBrowserDoubleClickConfigParam">BetaBrowserDoubleClickConfigParam</a>
- <a href="https://pkg.go.dev/github.com/anthropics/anthropic-sdk-go/v2">anthropic</a>.<a href="https://pkg.go.dev/github.com/anthropics/anthropic-sdk-go/v2#BetaBrowserFileUploadConfigParam">BetaBrowserFileUploadConfigParam</a>
- <a href="https://pkg.go.dev/github.com/anthropics/anthropic-sdk-go/v2">anthropic</a>.<a href="https://pkg.go.dev/github.com/anthropics/anthropic-sdk-go/v2#BetaBrowserFindConfigParam">BetaBrowserFindConfigParam</a>
- <a href="https://pkg.go.dev/github.com/anthropics/anthropic-sdk-go/v2">anthropic</a>.<a href="https://pkg.go.dev/github.com/anthropics/anthropic-sdk-go/v2#BetaBrowserFormInputConfigParam">BetaBrowserFormInputConfigParam</a>
- <a href="https://pkg.go.dev/github.com/anthropics/anthropic-sdk-go/v2">anthropic</a>.<a href="https://pkg.go.dev/github.com/anthropics/anthropic-sdk-go/v2#BetaBrowserGetPageTextConfigParam">BetaBrowserGetPageTextConfigParam</a>
- <a href="https://pkg.go.dev/github.com/anthropics/anthropic-sdk-go/v2">anthropic</a>.<a href="https://pkg.go.dev/github.com/anthropics/anthropic-sdk-go/v2#BetaBrowserHoldKeyConfigParam">BetaBrowserHoldKeyConfigParam</a>
- <a href="https://pkg.go.dev/github.com/anthropics/anthropic-sdk-go/v2">anthropic</a>.<a href="https://pkg.go.dev/github.com/anthropics/anthropic-sdk-go/v2#BetaBrowserHoverConfigParam">BetaBrowserHoverConfigParam</a>
- <a href="https://pkg.go.dev/github.com/anthropics/anthropic-sdk-go/v2">anthropic</a>.<a href="https://pkg.go.dev/github.com/anthropics/anthropic-sdk-go/v2#BetaBrowserJavascriptExecConfigParam">BetaBrowserJavascriptExecConfigParam</a>
- <a href="https://pkg.go.dev/github.com/anthropics/anthropic-sdk-go/v2">anthropic</a>.<a href="https://pkg.go.dev/github.com/anthropics/anthropic-sdk-go/v2#BetaBrowserKeyConfigParam">BetaBrowserKeyConfigParam</a>
- <a href="https://pkg.go.dev/github.com/anthropics/anthropic-sdk-go/v2">anthropic</a>.<a href="https://pkg.go.dev/github.com/anthropics/anthropic-sdk-go/v2#BetaBrowserLeftClickConfigParam">BetaBrowserLeftClickConfigParam</a>
- <a href="https://pkg.go.dev/github.com/anthropics/anthropic-sdk-go/v2">anthropic</a>.<a href="https://pkg.go.dev/github.com/anthropics/anthropic-sdk-go/v2#BetaBrowserLeftClickDragConfigParam">BetaBrowserLeftClickDragConfigParam</a>
- <a href="https://pkg.go.dev/github.com/anthropics/anthropic-sdk-go/v2">anthropic</a>.<a href="https://pkg.go.dev/github.com/anthropics/anthropic-sdk-go/v2#BetaBrowserLeftMouseDownConfigParam">BetaBrowserLeftMouseDownConfigParam</a>
- <a href="https://pkg.go.dev/github.com/anthropics/anthropic-sdk-go/v2">anthropic</a>.<a href="https://pkg.go.dev/github.com/anthropics/anthropic-sdk-go/v2#BetaBrowserLeftMouseUpConfigParam">BetaBrowserLeftMouseUpConfigParam</a>
- <a href="https://pkg.go.dev/github.com/anthropics/anthropic-sdk-go/v2">anthropic</a>.<a href="https://pkg.go.dev/github.com/anthropics/anthropic-sdk-go/v2#BetaBrowserListTabsConfigParam">BetaBrowserListTabsConfigParam</a>
- <a href="https://pkg.go.dev/github.com/anthropics/anthropic-sdk-go/v2">anthropic</a>.<a href="https://pkg.go.dev/github.com/anthropics/anthropic-sdk-go/v2#BetaBrowserMiddleClickConfigParam">BetaBrowserMiddleClickConfigParam</a>
- <a href="https://pkg.go.dev/github.com/anthropics/anthropic-sdk-go/v2">anthropic</a>.<a href="https://pkg.go.dev/github.com/anthropics/anthropic-sdk-go/v2#BetaBrowserMouseMoveConfigParam">BetaBrowserMouseMoveConfigParam</a>
- <a href="https://pkg.go.dev/github.com/anthropics/anthropic-sdk-go/v2">anthropic</a>.<a href="https://pkg.go.dev/github.com/anthropics/anthropic-sdk-go/v2#BetaBrowserNavigateConfigParam">BetaBrowserNavigateConfigParam</a>
- <a href="https://pkg.go.dev/github.com/anthropics/anthropic-sdk-go/v2">anthropic</a>.<a href="https://pkg.go.dev/github.com/anthropics/anthropic-sdk-go/v2#BetaBrowserNewTabConfigParam">BetaBrowserNewTabConfigParam</a>
- <a href="https://pkg.go.dev/github.com/anthropics/anthropic-sdk-go/v2">anthropic</a>.<a href="https://pkg.go.dev/github.com/anthropics/anthropic-sdk-go/v2#BetaBrowserReadConsoleConfigParam">BetaBrowserReadConsoleConfigParam</a>
- <a href="https://pkg.go.dev/github.com/anthropics/anthropic-sdk-go/v2">anthropic</a>.<a href="https://pkg.go.dev/github.com/anthropics/anthropic-sdk-go/v2#BetaBrowserReadNetworkConfigParam">BetaBrowserReadNetworkConfigParam</a>
- <a href="https://pkg.go.dev/github.com/anthropics/anthropic-sdk-go/v2">anthropic</a>.<a href="https://pkg.go.dev/github.com/anthropics/anthropic-sdk-go/v2#BetaBrowserReadPageConfigParam">BetaBrowserReadPageConfigParam</a>
- <a href="https://pkg.go.dev/github.com/anthropics/anthropic-sdk-go/v2">anthropic</a>.<a href="https://pkg.go.dev/github.com/anthropics/anthropic-sdk-go/v2#BetaBrowserRightClickConfigParam">BetaBrowserRightClickConfigParam</a>
- <a href="https://pkg.go.dev/github.com/anthropics/anthropic-sdk-go/v2">anthropic</a>.<a href="https://pkg.go.dev/github.com/anthropics/anthropic-sdk-go/v2#BetaBrowserScreenshotConfigParam">BetaBrowserScreenshotConfigParam</a>
- <a href="https://pkg.go.dev/github.com/anthropics/anthropic-sdk-go/v2">anthropic</a>.<a href="https://pkg.go.dev/github.com/anthropics/anthropic-sdk-go/v2#BetaBrowserScrollConfigParam">BetaBrowserScrollConfigParam</a>
- <a href="https://pkg.go.dev/github.com/anthropics/anthropic-sdk-go/v2">anthropic</a>.<a href="https://pkg.go.dev/github.com/anthropics/anthropic-sdk-go/v2#BetaBrowserScrollToConfigParam">BetaBrowserScrollToConfigParam</a>
- <a href="https://pkg.go.dev/github.com/anthropics/anthropic-sdk-go/v2">anthropic</a>.<a href="https://pkg.go.dev/github.com/anthropics/anthropic-sdk-go/v2#BetaBrowserStateBlockParam">BetaBrowserStateBlockParam</a>
- <a href="https://pkg.go.dev/github.com/anthropics/anthropic-sdk-go/v2">anthropic</a>.<a href="https://pkg.go.dev/github.com/anthropics/anthropic-sdk-go/v2#BetaBrowserStateChangeUnionParam">BetaBrowserStateChangeUnionParam</a>
- <a href="https://pkg.go.dev/github.com/anthropics/anthropic-sdk-go/v2">anthropic</a>.<a href="https://pkg.go.dev/github.com/anthropics/anthropic-sdk-go/v2#BetaBrowserStateChangeDownloadCompletedParam">BetaBrowserStateChangeDownloadCompletedParam</a>
- <a href="https://pkg.go.dev/github.com/anthropics/anthropic-sdk-go/v2">anthropic</a>.<a href="https://pkg.go.dev/github.com/anthropics/anthropic-sdk-go/v2#BetaBrowserStateChangeDownloadFailedParam">BetaBrowserStateChangeDownloadFailedParam</a>
- <a href="https://pkg.go.dev/github.com/anthropics/anthropic-sdk-go/v2">anthropic</a>.<a href="https://pkg.go.dev/github.com/anthropics/anthropic-sdk-go/v2#BetaBrowserStateChangeDownloadStartedParam">BetaBrowserStateChangeDownloadStartedParam</a>
- <a href="https://pkg.go.dev/github.com/anthropics/anthropic-sdk-go/v2">anthropic</a>.<a href="https://pkg.go.dev/github.com/anthropics/anthropic-sdk-go/v2#BetaBrowserStateChangeTabOpenedParam">BetaBrowserStateChangeTabOpenedParam</a>
- <a href="https://pkg.go.dev/github.com/anthropics/anthropic-sdk-go/v2">anthropic</a>.<a href="https://pkg.go.dev/github.com/anthropics/anthropic-sdk-go/v2#BetaBrowserStateTabEntryParam">BetaBrowserStateTabEntryParam</a>
- <a href="https://pkg.go.dev/github.com/anthropics/anthropic-sdk-go/v2">anthropic</a>.<a href="https://pkg.go.dev/github.com/anthropics/anthropic-sdk-go/v2#BetaBrowserSwitchTabConfigParam">BetaBrowserSwitchTabConfigParam</a>
- <a href="https://pkg.go.dev/github.com/anthropics/anthropic-sdk-go/v2">anthropic</a>.<a href="https://pkg.go.dev/github.com/anthropics/anthropic-sdk-go/v2#BetaBrowserToolset20260801Param">BetaBrowserToolset20260801Param</a>
- <a href="https://pkg.go.dev/github.com/anthropics/anthropic-sdk-go/v2">anthropic</a>.<a href="https://pkg.go.dev/github.com/anthropics/anthropic-sdk-go/v2#BetaBrowserToolsetConfigsParam">BetaBrowserToolsetConfigsParam</a>
- <a href="https://pkg.go.dev/github.com/anthropics/anthropic-sdk-go/v2">anthropic</a>.<a href="https://pkg.go.dev/github.com/anthropics/anthropic-sdk-go/v2#BetaBrowserTripleClickConfigParam">BetaBrowserTripleClickConfigParam</a>
- <a href="https://pkg.go.dev/github.com/anthropics/anthropic-sdk-go/v2">anthropic</a>.<a href="https://pkg.go.dev/github.com/anthropics/anthropic-sdk-go/v2#BetaBrowserTypeConfigParam">BetaBrowserTypeConfigParam</a>
- <a href="https://pkg.go.dev/github.com/anthropics/anthropic-sdk-go/v2">anthropic</a>.<a href="https://pkg.go.dev/github.com/anthropics/anthropic-sdk-go/v2#BetaBrowserWaitConfigParam">BetaBrowserWaitConfigParam</a>
- <a href="https://pkg.go.dev/github.com/anthropics/anthropic-sdk-go/v2">anthropic</a>.<a href="https://pkg.go.dev/github.com/anthropics/anthropic-sdk-go/v2#BetaBrowserZoomConfigParam">BetaBrowserZoomConfigParam</a>
- <a href="https://pkg.go.dev/github.com/anthropics/anthropic-sdk-go/v2">anthropic</a>.<a href="https://pkg.go.dev/github.com/anthropics/anthropic-sdk-go/v2#BetaCacheControlEphemeralParam">BetaCacheControlEphemeralParam</a>
- <a href="https://pkg.go.dev/github.com/anthropics/anthropic-sdk-go/v2">anthropic</a>.<a href="https://pkg.go.dev/github.com/anthropics/anthropic-sdk-go/v2#BetaCitationCharLocationParam">BetaCitationCharLocationParam</a>
- <a href="https://pkg.go.dev/github.com/anthropics/anthropic-sdk-go/v2">anthropic</a>.<a href="https://pkg.go.dev/github.com/anthropics/anthropic-sdk-go/v2#BetaCitationContentBlockLocationParam">BetaCitationContentBlockLocationParam</a>
- <a href="https://pkg.go.dev/github.com/anthropics/anthropic-sdk-go/v2">anthropic</a>.<a href="https://pkg.go.dev/github.com/anthropics/anthropic-sdk-go/v2#BetaCitationPageLocationParam">BetaCitationPageLocationParam</a>
- <a href="https://pkg.go.dev/github.com/anthropics/anthropic-sdk-go/v2">anthropic</a>.<a href="https://pkg.go.dev/github.com/anthropics/anthropic-sdk-go/v2#BetaCitationSearchResultLocationParam">BetaCitationSearchResultLocationParam</a>
- <a href="https://pkg.go.dev/github.com/anthropics/anthropic-sdk-go/v2">anthropic</a>.<a href="https://pkg.go.dev/github.com/anthropics/anthropic-sdk-go/v2#BetaCitationWebSearchResultLocationParam">BetaCitationWebSearchResultLocationParam</a>
- <a href="https://pkg.go.dev/github.com/anthropics/anthropic-sdk-go/v2">anthropic</a>.<a href="https://pkg.go.dev/github.com/anthropics/anthropic-sdk-go/v2#BetaCitationsConfigParam">BetaCitationsConfigParam</a>
- <a href="https://pkg.go.dev/github.com/anthropics/anthropic-sdk-go/v2">anthropic</a>.<a href="https://pkg.go.dev/github.com/anthropics/anthropic-sdk-go/v2#BetaClearThinking20251015EditParam">BetaClearThinking20251015EditParam</a>
- <a href="https://pkg.go.dev/github.com/anthropics/anthropic-sdk-go/v2">anthropic</a>.<a href="https://pkg.go.dev/github.com/anthropics/anthropic-sdk-go/v2#BetaClearToolUses20250919EditParam">BetaClearToolUses20250919EditParam</a>
- <a href="https://pkg.go.dev/github.com/anthropics/anthropic-sdk-go/v2">anthropic</a>.<a href="https://pkg.go.dev/github.com/anthropics/anthropic-sdk-go/v2#BetaCodeExecutionOutputBlockParam">BetaCodeExecutionOutputBlockParam</a>
- <a href="https://pkg.go.dev/github.com/anthropics/anthropic-sdk-go/v2">anthropic</a>.<a href="https://pkg.go.dev/github.com/anthropics/anthropic-sdk-go/v2#BetaCodeExecutionResultBlockParam">BetaCodeExecutionResultBlockParam</a>
- <a href="https://pkg.go.dev/github.com/anthropics/anthropic-sdk-go/v2">anthropic</a>.<a href="https://pkg.go.dev/github.com/anthropics/anthropic-sdk-go/v2#BetaCodeExecutionTool20250522Param">BetaCodeExecutionTool20250522Param</a>
- <a href="https://pkg.go.dev/github.com/anthropics/anthropic-sdk-go/v2">anthropic</a>.<a href="https://pkg.go.dev/github.com/anthropics/anthropic-sdk-go/v2#BetaCodeExecutionTool20250825Param">BetaCodeExecutionTool20250825Param</a>
- <a href="https://pkg.go.dev/github.com/anthropics/anthropic-sdk-go/v2">anthropic</a>.<a href="https://pkg.go.dev/github.com/anthropics/anthropic-sdk-go/v2#BetaCodeExecutionTool20260120Param">BetaCodeExecutionTool20260120Param</a>
- <a href="https://pkg.go.dev/github.com/anthropics/anthropic-sdk-go/v2">anthropic</a>.<a href="https://pkg.go.dev/github.com/anthropics/anthropic-sdk-go/v2#BetaCodeExecutionTool20260521Param">BetaCodeExecutionTool20260521Param</a>
- <a href="https://pkg.go.dev/github.com/anthropics/anthropic-sdk-go/v2">anthropic</a>.<a href="https://pkg.go.dev/github.com/anthropics/anthropic-sdk-go/v2#BetaCodeExecutionToolResultBlockParam">BetaCodeExecutionToolResultBlockParam</a>
- <a href="https://pkg.go.dev/github.com/anthropics/anthropic-sdk-go/v2">anthropic</a>.<a href="https://pkg.go.dev/github.com/anthropics/anthropic-sdk-go/v2#BetaCodeExecutionToolResultBlockParamContentUnion">BetaCodeExecutionToolResultBlockParamContentUnion</a>
- <a href="https://pkg.go.dev/github.com/anthropics/anthropic-sdk-go/v2">anthropic</a>.<a href="https://pkg.go.dev/github.com/anthropics/anthropic-sdk-go/v2#BetaCodeExecutionToolResultErrorCode">BetaCodeExecutionToolResultErrorCode</a>
- <a href="https://pkg.go.dev/github.com/anthropics/anthropic-sdk-go/v2">anthropic</a>.<a href="https://pkg.go.dev/github.com/anthropics/anthropic-sdk-go/v2#BetaCodeExecutionToolResultErrorParam">BetaCodeExecutionToolResultErrorParam</a>
- <a href="https://pkg.go.dev/github.com/anthropics/anthropic-sdk-go/v2">anthropic</a>.<a href="https://pkg.go.dev/github.com/anthropics/anthropic-sdk-go/v2#BetaCompact20260112EditParam">BetaCompact20260112EditParam</a>
- <a href="https://pkg.go.dev/github.com/anthropics/anthropic-sdk-go/v2">anthropic</a>.<a href="https://pkg.go.dev/github.com/anthropics/anthropic-sdk-go/v2#BetaCompactionBlockParam">BetaCompactionBlockParam</a>
- <a href="https://pkg.go.dev/github.com/anthropics/anthropic-sdk-go/v2">anthropic</a>.<a href="https://pkg.go.dev/github.com/anthropics/anthropic-sdk-go/v2#BetaCompactionConfigUnionParam">BetaCompactionConfigUnionParam</a>
- <a href="https://pkg.go.dev/github.com/anthropics/anthropic-sdk-go/v2">anthropic</a>.<a href="https://pkg.go.dev/github.com/anthropics/anthropic-sdk-go/v2#BetaComputerCursorPositionConfigParam">BetaComputerCursorPositionConfigParam</a>
- <a href="https://pkg.go.dev/github.com/anthropics/anthropic-sdk-go/v2">anthropic</a>.<a href="https://pkg.go.dev/github.com/anthropics/anthropic-sdk-go/v2#BetaComputerDoubleClickConfigParam">BetaComputerDoubleClickConfigParam</a>
- <a href="https://pkg.go.dev/github.com/anthropics/anthropic-sdk-go/v2">anthropic</a>.<a href="https://pkg.go.dev/github.com/anthropics/anthropic-sdk-go/v2#BetaComputerHoldKeyConfigParam">BetaComputerHoldKeyConfigParam</a>
- <a href="https://pkg.go.dev/github.com/anthropics/anthropic-sdk-go/v2">anthropic</a>.<a href="https://pkg.go.dev/github.com/anthropics/anthropic-sdk-go/v2#BetaComputerKeyConfigParam">BetaComputerKeyConfigParam</a>
- <a href="https://pkg.go.dev/github.com/anthropics/anthropic-sdk-go/v2">anthropic</a>.<a href="https://pkg.go.dev/github.com/anthropics/anthropic-sdk-go/v2#BetaComputerLeftClickConfigParam">BetaComputerLeftClickConfigParam</a>
- <a href="https://pkg.go.dev/github.com/anthropics/anthropic-sdk-go/v2">anthropic</a>.<a href="https://pkg.go.dev/github.com/anthropics/anthropic-sdk-go/v2#BetaComputerLeftClickDragConfigParam">BetaComputerLeftClickDragConfigParam</a>
- <a href="https://pkg.go.dev/github.com/anthropics/anthropic-sdk-go/v2">anthropic</a>.<a href="https://pkg.go.dev/github.com/anthropics/anthropic-sdk-go/v2#BetaComputerLeftMouseDownConfigParam">BetaComputerLeftMouseDownConfigParam</a>
- <a href="https://pkg.go.dev/github.com/anthropics/anthropic-sdk-go/v2">anthropic</a>.<a href="https://pkg.go.dev/github.com/anthropics/anthropic-sdk-go/v2#BetaComputerLeftMouseUpConfigParam">BetaComputerLeftMouseUpConfigParam</a>
- <a href="https://pkg.go.dev/github.com/anthropics/anthropic-sdk-go/v2">anthropic</a>.<a href="https://pkg.go.dev/github.com/anthropics/anthropic-sdk-go/v2#BetaComputerMiddleClickConfigParam">BetaComputerMiddleClickConfigParam</a>
- <a href="https://pkg.go.dev/github.com/anthropics/anthropic-sdk-go/v2">anthropic</a>.<a href="https://pkg.go.dev/github.com/anthropics/anthropic-sdk-go/v2#BetaComputerMouseMoveConfigParam">BetaComputerMouseMoveConfigParam</a>
- <a href="https://pkg.go.dev/github.com/anthropics/anthropic-sdk-go/v2">anthropic</a>.<a href="https://pkg.go.dev/github.com/anthropics/anthropic-sdk-go/v2#BetaComputerRightClickConfigParam">BetaComputerRightClickConfigParam</a>
- <a href="https://pkg.go.dev/github.com/anthropics/anthropic-sdk-go/v2">anthropic</a>.<a href="https://pkg.go.dev/github.com/anthropics/anthropic-sdk-go/v2#BetaComputerScreenshotConfigParam">BetaComputerScreenshotConfigParam</a>
- <a href="https://pkg.go.dev/github.com/anthropics/anthropic-sdk-go/v2">anthropic</a>.<a href="https://pkg.go.dev/github.com/anthropics/anthropic-sdk-go/v2#BetaComputerScrollConfigParam">BetaComputerScrollConfigParam</a>
- <a href="https://pkg.go.dev/github.com/anthropics/anthropic-sdk-go/v2">anthropic</a>.<a href="https://pkg.go.dev/github.com/anthropics/anthropic-sdk-go/v2#BetaComputerToolset20260801Param">BetaComputerToolset20260801Param</a>
- <a href="https://pkg.go.dev/github.com/anthropics/anthropic-sdk-go/v2">anthropic</a>.<a href="https://pkg.go.dev/github.com/anthropics/anthropic-sdk-go/v2#BetaComputerToolsetConfigsParam">BetaComputerToolsetConfigsParam</a>
- <a href="https://pkg.go.dev/github.com/anthropics/anthropic-sdk-go/v2">anthropic</a>.<a href="https://pkg.go.dev/github.com/anthropics/anthropic-sdk-go/v2#BetaComputerTripleClickConfigParam">BetaComputerTripleClickConfigParam</a>
- <a href="https://pkg.go.dev/github.com/anthropics/anthropic-sdk-go/v2">anthropic</a>.<a href="https://pkg.go.dev/github.com/anthropics/anthropic-sdk-go/v2#BetaComputerTypeConfigParam">BetaComputerTypeConfigParam</a>
- <a href="https://pkg.go.dev/github.com/anthropics/anthropic-sdk-go/v2">anthropic</a>.<a href="https://pkg.go.dev/github.com/anthropics/anthropic-sdk-go/v2#BetaComputerWaitConfigParam">BetaComputerWaitConfigParam</a>
- <a href="https://pkg.go.dev/github.com/anthropics/anthropic-sdk-go/v2">anthropic</a>.<a href="https://pkg.go.dev/github.com/anthropics/anthropic-sdk-go/v2#BetaComputerZoomConfigParam">BetaComputerZoomConfigParam</a>
- <a href="https://pkg.go.dev/github.com/anthropics/anthropic-sdk-go/v2">anthropic</a>.<a href="https://pkg.go.dev/github.com/anthropics/anthropic-sdk-go/v2#BetaContainerParams">BetaContainerParams</a>
- <a href="https://pkg.go.dev/github.com/anthropics/anthropic-sdk-go/v2">anthropic</a>.<a href="https://pkg.go.dev/github.com/anthropics/anthropic-sdk-go/v2#BetaContainerUploadBlockParam">BetaContainerUploadBlockParam</a>
- <a href="https://pkg.go.dev/github.com/anthropics/anthropic-sdk-go/v2">anthropic</a>.<a href="https://pkg.go.dev/github.com/anthropics/anthropic-sdk-go/v2#BetaContentBlockParamUnion">BetaContentBlockParamUnion</a>
- <a href="https://pkg.go.dev/github.com/anthropics/anthropic-sdk-go/v2">anthropic</a>.<a href="https://pkg.go.dev/github.com/anthropics/anthropic-sdk-go/v2#BetaContentBlockSourceParam">BetaContentBlockSourceParam</a>
- <a href="https://pkg.go.dev/github.com/anthropics/anthropic-sdk-go/v2">anthropic</a>.<a href="https://pkg.go.dev/github.com/anthropics/anthropic-sdk-go/v2#BetaContentBlockSourceContentUnionParam">BetaContentBlockSourceContentUnionParam</a>
- <a href="https://pkg.go.dev/github.com/anthropics/anthropic-sdk-go/v2">anthropic</a>.<a href="https://pkg.go.dev/github.com/anthropics/anthropic-sdk-go/v2#BetaContextManagementConfigParam">BetaContextManagementConfigParam</a>
- <a href="https://pkg.go.dev/github.com/anthropics/anthropic-sdk-go/v2">anthropic</a>.<a href="https://pkg.go.dev/github.com/anthropics/anthropic-sdk-go/v2#BetaDiagnosticsParam">BetaDiagnosticsParam</a>
- <a href="https://pkg.go.dev/github.com/anthropics/anthropic-sdk-go/v2">anthropic</a>.<a href="https://pkg.go.dev/github.com/anthropics/anthropic-sdk-go/v2#BetaDirectCallerParam">BetaDirectCallerParam</a>
- <a href="https://pkg.go.dev/github.com/anthropics/anthropic-sdk-go/v2">anthropic</a>.<a href="https://pkg.go.dev/github.com/anthropics/anthropic-sdk-go/v2#BetaEncryptedCodeExecutionResultBlockParam">BetaEncryptedCodeExecutionResultBlockParam</a>
- <a href="https://pkg.go.dev/github.com/anthropics/anthropic-sdk-go/v2">anthropic</a>.<a href="https://pkg.go.dev/github.com/anthropics/anthropic-sdk-go/v2#BetaFallbackBlockParam">BetaFallbackBlockParam</a>
- <a href="https://pkg.go.dev/github.com/anthropics/anthropic-sdk-go/v2">anthropic</a>.<a href="https://pkg.go.dev/github.com/anthropics/anthropic-sdk-go/v2#BetaFallbackCreditTokenParam">BetaFallbackCreditTokenParam</a>
- <a href="https://pkg.go.dev/github.com/anthropics/anthropic-sdk-go/v2">anthropic</a>.<a href="https://pkg.go.dev/github.com/anthropics/anthropic-sdk-go/v2#BetaFallbackInfoParam">BetaFallbackInfoParam</a>
- <a href="https://pkg.go.dev/github.com/anthropics/anthropic-sdk-go/v2">anthropic</a>.<a href="https://pkg.go.dev/github.com/anthropics/anthropic-sdk-go/v2#BetaFallbackParam">BetaFallbackParam</a>
- <a href="https://pkg.go.dev/github.com/anthropics/anthropic-sdk-go/v2">anthropic</a>.<a href="https://pkg.go.dev/github.com/anthropics/anthropic-sdk-go/v2#BetaFallbacksParamUnion">BetaFallbacksParamUnion</a>
- <a href="https://pkg.go.dev/github.com/anthropics/anthropic-sdk-go/v2">anthropic</a>.<a href="https://pkg.go.dev/github.com/anthropics/anthropic-sdk-go/v2#BetaFileDocumentSourceParam">BetaFileDocumentSourceParam</a>
- <a href="https://pkg.go.dev/github.com/anthropics/anthropic-sdk-go/v2">anthropic</a>.<a href="https://pkg.go.dev/github.com/anthropics/anthropic-sdk-go/v2#BetaFileImageSourceParam">BetaFileImageSourceParam</a>
- <a href="https://pkg.go.dev/github.com/anthropics/anthropic-sdk-go/v2">anthropic</a>.<a href="https://pkg.go.dev/github.com/anthropics/anthropic-sdk-go/v2#BetaImageBlockParam">BetaImageBlockParam</a>
- <a href="https://pkg.go.dev/github.com/anthropics/anthropic-sdk-go/v2">anthropic</a>.<a href="https://pkg.go.dev/github.com/anthropics/anthropic-sdk-go/v2#BetaImageTransformationsParam">BetaImageTransformationsParam</a>
- <a href="https://pkg.go.dev/github.com/anthropics/anthropic-sdk-go/v2">anthropic</a>.<a href="https://pkg.go.dev/github.com/anthropics/anthropic-sdk-go/v2#BetaInputTokensClearAtLeastParam">BetaInputTokensClearAtLeastParam</a>
- <a href="https://pkg.go.dev/github.com/anthropics/anthropic-sdk-go/v2">anthropic</a>.<a href="https://pkg.go.dev/github.com/anthropics/anthropic-sdk-go/v2#BetaInputTokensTriggerParam">BetaInputTokensTriggerParam</a>
- <a href="https://pkg.go.dev/github.com/anthropics/anthropic-sdk-go/v2">anthropic</a>.<a href="https://pkg.go.dev/github.com/anthropics/anthropic-sdk-go/v2#BetaJSONOutputFormatParam">BetaJSONOutputFormatParam</a>
- <a href="https://pkg.go.dev/github.com/anthropics/anthropic-sdk-go/v2">anthropic</a>.<a href="https://pkg.go.dev/github.com/anthropics/anthropic-sdk-go/v2#BetaMCPToolConfigParam">BetaMCPToolConfigParam</a>
- <a href="https://pkg.go.dev/github.com/anthropics/anthropic-sdk-go/v2">anthropic</a>.<a href="https://pkg.go.dev/github.com/anthropics/anthropic-sdk-go/v2#BetaMCPToolDefaultConfigParam">BetaMCPToolDefaultConfigParam</a>
- <a href="https://pkg.go.dev/github.com/anthropics/anthropic-sdk-go/v2">anthropic</a>.<a href="https://pkg.go.dev/github.com/anthropics/anthropic-sdk-go/v2#BetaMCPToolListingBlockParam">BetaMCPToolListingBlockParam</a>
- <a href="https://pkg.go.dev/github.com/anthropics/anthropic-sdk-go/v2">anthropic</a>.<a href="https://pkg.go.dev/github.com/anthropics/anthropic-sdk-go/v2#BetaMCPToolParam">BetaMCPToolParam</a>
- <a href="https://pkg.go.dev/github.com/anthropics/anthropic-sdk-go/v2">anthropic</a>.<a href="https://pkg.go.dev/github.com/anthropics/anthropic-sdk-go/v2#BetaMCPToolResultContentParamUnion">BetaMCPToolResultContentParamUnion</a>
- <a href="https://pkg.go.dev/github.com/anthropics/anthropic-sdk-go/v2">anthropic</a>.<a href="https://pkg.go.dev/github.com/anthropics/anthropic-sdk-go/v2#BetaMCPToolResultImageBlockParam">BetaMCPToolResultImageBlockParam</a>
- <a href="https://pkg.go.dev/github.com/anthropics/anthropic-sdk-go/v2">anthropic</a>.<a href="https://pkg.go.dev/github.com/anthropics/anthropic-sdk-go/v2#BetaMCPToolUseBlockParam">BetaMCPToolUseBlockParam</a>
- <a href="https://pkg.go.dev/github.com/anthropics/anthropic-sdk-go/v2">anthropic</a>.<a href="https://pkg.go.dev/github.com/anthropics/anthropic-sdk-go/v2#BetaMCPToolsetParam">BetaMCPToolsetParam</a>
- <a href="https://pkg.go.dev/github.com/anthropics/anthropic-sdk-go/v2">anthropic</a>.<a href="https://pkg.go.dev/github.com/anthropics/anthropic-sdk-go/v2#BetaMemoryTool20250818Param">BetaMemoryTool20250818Param</a>
- []<a href="https://pkg.go.dev/github.com/anthropics/anthropic-sdk-go/v2">anthropic</a>.<a href="https://pkg.go.dev/github.com/anthropics/anthropic-sdk-go/v2#BetaContentBlockParamUnion">BetaContentBlockParamUnion</a>
- <a href="https://pkg.go.dev/github.com/anthropics/anthropic-sdk-go/v2">anthropic</a>.<a href="https://pkg.go.dev/github.com/anthropics/anthropic-sdk-go/v2#BetaMessageParam">BetaMessageParam</a>
- <a href="https://pkg.go.dev/github.com/anthropics/anthropic-sdk-go/v2">anthropic</a>.<a href="https://pkg.go.dev/github.com/anthropics/anthropic-sdk-go/v2#BetaMessageThreadParamUnion">BetaMessageThreadParamUnion</a>
- <a href="https://pkg.go.dev/github.com/anthropics/anthropic-sdk-go/v2">anthropic</a>.<a href="https://pkg.go.dev/github.com/anthropics/anthropic-sdk-go/v2#BetaMetadataParam">BetaMetadataParam</a>
- <a href="https://pkg.go.dev/github.com/anthropics/anthropic-sdk-go/v2">anthropic</a>.<a href="https://pkg.go.dev/github.com/anthropics/anthropic-sdk-go/v2#BetaOutputConfigParam">BetaOutputConfigParam</a>
- <a href="https://pkg.go.dev/github.com/anthropics/anthropic-sdk-go/v2">anthropic</a>.<a href="https://pkg.go.dev/github.com/anthropics/anthropic-sdk-go/v2#BetaPlainTextSourceParam">BetaPlainTextSourceParam</a>
- <a href="https://pkg.go.dev/github.com/anthropics/anthropic-sdk-go/v2">anthropic</a>.<a href="https://pkg.go.dev/github.com/anthropics/anthropic-sdk-go/v2#BetaRedactedThinkingBlockParam">BetaRedactedThinkingBlockParam</a>
- <a href="https://pkg.go.dev/github.com/anthropics/anthropic-sdk-go/v2">anthropic</a>.<a href="https://pkg.go.dev/github.com/anthropics/anthropic-sdk-go/v2#BetaRequestDocumentBlockParam">BetaRequestDocumentBlockParam</a>
- <a href="https://pkg.go.dev/github.com/anthropics/anthropic-sdk-go/v2">anthropic</a>.<a href="https://pkg.go.dev/github.com/anthropics/anthropic-sdk-go/v2#BetaRequestMCPServerToolConfigurationParam">BetaRequestMCPServerToolConfigurationParam</a>
- <a href="https://pkg.go.dev/github.com/anthropics/anthropic-sdk-go/v2">anthropic</a>.<a href="https://pkg.go.dev/github.com/anthropics/anthropic-sdk-go/v2#BetaRequestMCPServerURLDefinitionParam">BetaRequestMCPServerURLDefinitionParam</a>
- <a href="https://pkg.go.dev/github.com/anthropics/anthropic-sdk-go/v2">anthropic</a>.<a href="https://pkg.go.dev/github.com/anthropics/anthropic-sdk-go/v2#BetaRequestMCPToolResultBlockParam">BetaRequestMCPToolResultBlockParam</a>
- <a href="https://pkg.go.dev/github.com/anthropics/anthropic-sdk-go/v2">anthropic</a>.<a href="https://pkg.go.dev/github.com/anthropics/anthropic-sdk-go/v2#BetaRequestToolAdditionBlockParam">BetaRequestToolAdditionBlockParam</a>
- <a href="https://pkg.go.dev/github.com/anthropics/anthropic-sdk-go/v2">anthropic</a>.<a href="https://pkg.go.dev/github.com/anthropics/anthropic-sdk-go/v2#BetaRequestToolRemovalBlockParam">BetaRequestToolRemovalBlockParam</a>
- <a href="https://pkg.go.dev/github.com/anthropics/anthropic-sdk-go/v2">anthropic</a>.<a href="https://pkg.go.dev/github.com/anthropics/anthropic-sdk-go/v2#BetaResumptionDisabledParam">BetaResumptionDisabledParam</a>
- <a href="https://pkg.go.dev/github.com/anthropics/anthropic-sdk-go/v2">anthropic</a>.<a href="https://pkg.go.dev/github.com/anthropics/anthropic-sdk-go/v2#BetaResumptionEnabledParam">BetaResumptionEnabledParam</a>
- <a href="https://pkg.go.dev/github.com/anthropics/anthropic-sdk-go/v2">anthropic</a>.<a href="https://pkg.go.dev/github.com/anthropics/anthropic-sdk-go/v2#BetaResumptionParamUnion">BetaResumptionParamUnion</a>
- <a href="https://pkg.go.dev/github.com/anthropics/anthropic-sdk-go/v2">anthropic</a>.<a href="https://pkg.go.dev/github.com/anthropics/anthropic-sdk-go/v2#BetaSearchResultBlockParam">BetaSearchResultBlockParam</a>
- <a href="https://pkg.go.dev/github.com/anthropics/anthropic-sdk-go/v2">anthropic</a>.<a href="https://pkg.go.dev/github.com/anthropics/anthropic-sdk-go/v2#BetaServerToolCallerParam">BetaServerToolCallerParam</a>
- <a href="https://pkg.go.dev/github.com/anthropics/anthropic-sdk-go/v2">anthropic</a>.<a href="https://pkg.go.dev/github.com/anthropics/anthropic-sdk-go/v2#BetaServerToolCaller20260120Param">BetaServerToolCaller20260120Param</a>
- <a href="https://pkg.go.dev/github.com/anthropics/anthropic-sdk-go/v2">anthropic</a>.<a href="https://pkg.go.dev/github.com/anthropics/anthropic-sdk-go/v2#BetaServerToolUseBlockParam">BetaServerToolUseBlockParam</a>
- <a href="https://pkg.go.dev/github.com/anthropics/anthropic-sdk-go/v2">anthropic</a>.<a href="https://pkg.go.dev/github.com/anthropics/anthropic-sdk-go/v2#BetaSkillParams">BetaSkillParams</a>
- <a href="https://pkg.go.dev/github.com/anthropics/anthropic-sdk-go/v2">anthropic</a>.<a href="https://pkg.go.dev/github.com/anthropics/anthropic-sdk-go/v2#BetaSummarizeCompactionParam">BetaSummarizeCompactionParam</a>
- <a href="https://pkg.go.dev/github.com/anthropics/anthropic-sdk-go/v2">anthropic</a>.<a href="https://pkg.go.dev/github.com/anthropics/anthropic-sdk-go/v2#BetaSystemMessageOutputConfigParam">BetaSystemMessageOutputConfigParam</a>
- <a href="https://pkg.go.dev/github.com/anthropics/anthropic-sdk-go/v2">anthropic</a>.<a href="https://pkg.go.dev/github.com/anthropics/anthropic-sdk-go/v2#BetaSystemMessageParam">BetaSystemMessageParam</a>
- <a href="https://pkg.go.dev/github.com/anthropics/anthropic-sdk-go/v2">anthropic</a>.<a href="https://pkg.go.dev/github.com/anthropics/anthropic-sdk-go/v2#BetaTextBlockParam">BetaTextBlockParam</a>
- <a href="https://pkg.go.dev/github.com/anthropics/anthropic-sdk-go/v2">anthropic</a>.<a href="https://pkg.go.dev/github.com/anthropics/anthropic-sdk-go/v2#BetaTextCitationParamUnion">BetaTextCitationParamUnion</a>
- <a href="https://pkg.go.dev/github.com/anthropics/anthropic-sdk-go/v2">anthropic</a>.<a href="https://pkg.go.dev/github.com/anthropics/anthropic-sdk-go/v2#BetaTextEditorCodeExecutionCreateResultBlockParam">BetaTextEditorCodeExecutionCreateResultBlockParam</a>
- <a href="https://pkg.go.dev/github.com/anthropics/anthropic-sdk-go/v2">anthropic</a>.<a href="https://pkg.go.dev/github.com/anthropics/anthropic-sdk-go/v2#BetaTextEditorCodeExecutionStrReplaceResultBlockParam">BetaTextEditorCodeExecutionStrReplaceResultBlockParam</a>
- <a href="https://pkg.go.dev/github.com/anthropics/anthropic-sdk-go/v2">anthropic</a>.<a href="https://pkg.go.dev/github.com/anthropics/anthropic-sdk-go/v2#BetaTextEditorCodeExecutionToolResultBlockParam">BetaTextEditorCodeExecutionToolResultBlockParam</a>
- <a href="https://pkg.go.dev/github.com/anthropics/anthropic-sdk-go/v2">anthropic</a>.<a href="https://pkg.go.dev/github.com/anthropics/anthropic-sdk-go/v2#BetaTextEditorCodeExecutionToolResultErrorParam">BetaTextEditorCodeExecutionToolResultErrorParam</a>
- <a href="https://pkg.go.dev/github.com/anthropics/anthropic-sdk-go/v2">anthropic</a>.<a href="https://pkg.go.dev/github.com/anthropics/anthropic-sdk-go/v2#BetaTextEditorCodeExecutionViewResultBlockParam">BetaTextEditorCodeExecutionViewResultBlockParam</a>
- <a href="https://pkg.go.dev/github.com/anthropics/anthropic-sdk-go/v2">anthropic</a>.<a href="https://pkg.go.dev/github.com/anthropics/anthropic-sdk-go/v2#BetaThinkingBlockBindingParam">BetaThinkingBlockBindingParam</a>
- <a href="https://pkg.go.dev/github.com/anthropics/anthropic-sdk-go/v2">anthropic</a>.<a href="https://pkg.go.dev/github.com/anthropics/anthropic-sdk-go/v2#BetaThinkingBlockParam">BetaThinkingBlockParam</a>
- <a href="https://pkg.go.dev/github.com/anthropics/anthropic-sdk-go/v2">anthropic</a>.<a href="https://pkg.go.dev/github.com/anthropics/anthropic-sdk-go/v2#BetaThinkingConfigAdaptiveParam">BetaThinkingConfigAdaptiveParam</a>
- <a href="https://pkg.go.dev/github.com/anthropics/anthropic-sdk-go/v2">anthropic</a>.<a href="https://pkg.go.dev/github.com/anthropics/anthropic-sdk-go/v2#BetaThinkingConfigBetweenToolsParam">BetaThinkingConfigBetweenToolsParam</a>
- <a href="https://pkg.go.dev/github.com/anthropics/anthropic-sdk-go/v2">anthropic</a>.<a href="https://pkg.go.dev/github.com/anthropics/anthropic-sdk-go/v2#BetaThinkingConfigDisabledParam">BetaThinkingConfigDisabledParam</a>
- <a href="https://pkg.go.dev/github.com/anthropics/anthropic-sdk-go/v2">anthropic</a>.<a href="https://pkg.go.dev/github.com/anthropics/anthropic-sdk-go/v2#BetaThinkingConfigEnabledParam">BetaThinkingConfigEnabledParam</a>
- <a href="https://pkg.go.dev/github.com/anthropics/anthropic-sdk-go/v2">anthropic</a>.<a href="https://pkg.go.dev/github.com/anthropics/anthropic-sdk-go/v2#BetaThinkingConfigParamUnion">BetaThinkingConfigParamUnion</a>
- <a href="https://pkg.go.dev/github.com/anthropics/anthropic-sdk-go/v2">anthropic</a>.<a href="https://pkg.go.dev/github.com/anthropics/anthropic-sdk-go/v2#BetaThinkingPrefixMismatchBehavior">BetaThinkingPrefixMismatchBehavior</a>
- <a href="https://pkg.go.dev/github.com/anthropics/anthropic-sdk-go/v2">anthropic</a>.<a href="https://pkg.go.dev/github.com/anthropics/anthropic-sdk-go/v2#BetaThinkingTurnsParam">BetaThinkingTurnsParam</a>
- <a href="https://pkg.go.dev/github.com/anthropics/anthropic-sdk-go/v2">anthropic</a>.<a href="https://pkg.go.dev/github.com/anthropics/anthropic-sdk-go/v2#BetaThreadContinueParams">BetaThreadContinueParams</a>
- <a href="https://pkg.go.dev/github.com/anthropics/anthropic-sdk-go/v2">anthropic</a>.<a href="https://pkg.go.dev/github.com/anthropics/anthropic-sdk-go/v2#BetaThreadCreateParams">BetaThreadCreateParams</a>
- <a href="https://pkg.go.dev/github.com/anthropics/anthropic-sdk-go/v2">anthropic</a>.<a href="https://pkg.go.dev/github.com/anthropics/anthropic-sdk-go/v2#BetaTokenTaskBudgetParam">BetaTokenTaskBudgetParam</a>
- <a href="https://pkg.go.dev/github.com/anthropics/anthropic-sdk-go/v2">anthropic</a>.<a href="https://pkg.go.dev/github.com/anthropics/anthropic-sdk-go/v2#BetaToolParam">BetaToolParam</a>
- <a href="https://pkg.go.dev/github.com/anthropics/anthropic-sdk-go/v2">anthropic</a>.<a href="https://pkg.go.dev/github.com/anthropics/anthropic-sdk-go/v2#BetaToolBash20241022Param">BetaToolBash20241022Param</a>
- <a href="https://pkg.go.dev/github.com/anthropics/anthropic-sdk-go/v2">anthropic</a>.<a href="https://pkg.go.dev/github.com/anthropics/anthropic-sdk-go/v2#BetaToolBash20250124Param">BetaToolBash20250124Param</a>
- <a href="https://pkg.go.dev/github.com/anthropics/anthropic-sdk-go/v2">anthropic</a>.<a href="https://pkg.go.dev/github.com/anthropics/anthropic-sdk-go/v2#BetaToolChangeMCPToolReferenceParam">BetaToolChangeMCPToolReferenceParam</a>
- <a href="https://pkg.go.dev/github.com/anthropics/anthropic-sdk-go/v2">anthropic</a>.<a href="https://pkg.go.dev/github.com/anthropics/anthropic-sdk-go/v2#BetaToolChangeMCPToolsetReferenceParam">BetaToolChangeMCPToolsetReferenceParam</a>
- <a href="https://pkg.go.dev/github.com/anthropics/anthropic-sdk-go/v2">anthropic</a>.<a href="https://pkg.go.dev/github.com/anthropics/anthropic-sdk-go/v2#BetaToolChangeToolDefinitionParam">BetaToolChangeToolDefinitionParam</a>
- <a href="https://pkg.go.dev/github.com/anthropics/anthropic-sdk-go/v2">anthropic</a>.<a href="https://pkg.go.dev/github.com/anthropics/anthropic-sdk-go/v2#BetaToolChangeToolReferenceParam">BetaToolChangeToolReferenceParam</a>
- <a href="https://pkg.go.dev/github.com/anthropics/anthropic-sdk-go/v2">anthropic</a>.<a href="https://pkg.go.dev/github.com/anthropics/anthropic-sdk-go/v2#BetaToolChoiceUnionParam">BetaToolChoiceUnionParam</a>
- <a href="https://pkg.go.dev/github.com/anthropics/anthropic-sdk-go/v2">anthropic</a>.<a href="https://pkg.go.dev/github.com/anthropics/anthropic-sdk-go/v2#BetaToolChoiceAnyParam">BetaToolChoiceAnyParam</a>
- <a href="https://pkg.go.dev/github.com/anthropics/anthropic-sdk-go/v2">anthropic</a>.<a href="https://pkg.go.dev/github.com/anthropics/anthropic-sdk-go/v2#BetaToolChoiceAutoParam">BetaToolChoiceAutoParam</a>
- <a href="https://pkg.go.dev/github.com/anthropics/anthropic-sdk-go/v2">anthropic</a>.<a href="https://pkg.go.dev/github.com/anthropics/anthropic-sdk-go/v2#BetaToolChoiceNoneParam">BetaToolChoiceNoneParam</a>
- <a href="https://pkg.go.dev/github.com/anthropics/anthropic-sdk-go/v2">anthropic</a>.<a href="https://pkg.go.dev/github.com/anthropics/anthropic-sdk-go/v2#BetaToolChoiceToolParam">BetaToolChoiceToolParam</a>
- <a href="https://pkg.go.dev/github.com/anthropics/anthropic-sdk-go/v2">anthropic</a>.<a href="https://pkg.go.dev/github.com/anthropics/anthropic-sdk-go/v2#BetaToolComputerUse20241022Param">BetaToolComputerUse20241022Param</a>
- <a href="https://pkg.go.dev/github.com/anthropics/anthropic-sdk-go/v2">anthropic</a>.<a href="https://pkg.go.dev/github.com/anthropics/anthropic-sdk-go/v2#BetaToolComputerUse20250124Param">BetaToolComputerUse20250124Param</a>
- <a href="https://pkg.go.dev/github.com/anthropics/anthropic-sdk-go/v2">anthropic</a>.<a href="https://pkg.go.dev/github.com/anthropics/anthropic-sdk-go/v2#BetaToolComputerUse20251124Param">BetaToolComputerUse20251124Param</a>
- <a href="https://pkg.go.dev/github.com/anthropics/anthropic-sdk-go/v2">anthropic</a>.<a href="https://pkg.go.dev/github.com/anthropics/anthropic-sdk-go/v2#BetaToolReferenceBlockParam">BetaToolReferenceBlockParam</a>
- <a href="https://pkg.go.dev/github.com/anthropics/anthropic-sdk-go/v2">anthropic</a>.<a href="https://pkg.go.dev/github.com/anthropics/anthropic-sdk-go/v2#BetaToolResultBlockParam">BetaToolResultBlockParam</a>
- <a href="https://pkg.go.dev/github.com/anthropics/anthropic-sdk-go/v2">anthropic</a>.<a href="https://pkg.go.dev/github.com/anthropics/anthropic-sdk-go/v2#BetaToolSearchToolBm25_20251119Param">BetaToolSearchToolBm25_20251119Param</a>
- <a href="https://pkg.go.dev/github.com/anthropics/anthropic-sdk-go/v2">anthropic</a>.<a href="https://pkg.go.dev/github.com/anthropics/anthropic-sdk-go/v2#BetaToolSearchToolRegex20251119Param">BetaToolSearchToolRegex20251119Param</a>
- <a href="https://pkg.go.dev/github.com/anthropics/anthropic-sdk-go/v2">anthropic</a>.<a href="https://pkg.go.dev/github.com/anthropics/anthropic-sdk-go/v2#BetaToolSearchToolResultBlockParam">BetaToolSearchToolResultBlockParam</a>
- <a href="https://pkg.go.dev/github.com/anthropics/anthropic-sdk-go/v2">anthropic</a>.<a href="https://pkg.go.dev/github.com/anthropics/anthropic-sdk-go/v2#BetaToolSearchToolResultErrorParam">BetaToolSearchToolResultErrorParam</a>
- <a href="https://pkg.go.dev/github.com/anthropics/anthropic-sdk-go/v2">anthropic</a>.<a href="https://pkg.go.dev/github.com/anthropics/anthropic-sdk-go/v2#BetaToolSearchToolSearchResultBlockParam">BetaToolSearchToolSearchResultBlockParam</a>
- <a href="https://pkg.go.dev/github.com/anthropics/anthropic-sdk-go/v2">anthropic</a>.<a href="https://pkg.go.dev/github.com/anthropics/anthropic-sdk-go/v2#BetaToolTextEditor20241022Param">BetaToolTextEditor20241022Param</a>
- <a href="https://pkg.go.dev/github.com/anthropics/anthropic-sdk-go/v2">anthropic</a>.<a href="https://pkg.go.dev/github.com/anthropics/anthropic-sdk-go/v2#BetaToolTextEditor20250124Param">BetaToolTextEditor20250124Param</a>
- <a href="https://pkg.go.dev/github.com/anthropics/anthropic-sdk-go/v2">anthropic</a>.<a href="https://pkg.go.dev/github.com/anthropics/anthropic-sdk-go/v2#BetaToolTextEditor20250429Param">BetaToolTextEditor20250429Param</a>
- <a href="https://pkg.go.dev/github.com/anthropics/anthropic-sdk-go/v2">anthropic</a>.<a href="https://pkg.go.dev/github.com/anthropics/anthropic-sdk-go/v2#BetaToolTextEditor20250728Param">BetaToolTextEditor20250728Param</a>
- <a href="https://pkg.go.dev/github.com/anthropics/anthropic-sdk-go/v2">anthropic</a>.<a href="https://pkg.go.dev/github.com/anthropics/anthropic-sdk-go/v2#BetaToolUnionParam">BetaToolUnionParam</a>
- <a href="https://pkg.go.dev/github.com/anthropics/anthropic-sdk-go/v2">anthropic</a>.<a href="https://pkg.go.dev/github.com/anthropics/anthropic-sdk-go/v2#BetaToolUseBlockParam">BetaToolUseBlockParam</a>
- <a href="https://pkg.go.dev/github.com/anthropics/anthropic-sdk-go/v2">anthropic</a>.<a href="https://pkg.go.dev/github.com/anthropics/anthropic-sdk-go/v2#BetaToolUsesKeepParam">BetaToolUsesKeepParam</a>
- <a href="https://pkg.go.dev/github.com/anthropics/anthropic-sdk-go/v2">anthropic</a>.<a href="https://pkg.go.dev/github.com/anthropics/anthropic-sdk-go/v2#BetaToolUsesTriggerParam">BetaToolUsesTriggerParam</a>
- <a href="https://pkg.go.dev/github.com/anthropics/anthropic-sdk-go/v2">anthropic</a>.<a href="https://pkg.go.dev/github.com/anthropics/anthropic-sdk-go/v2#BetaURLImageSourceParam">BetaURLImageSourceParam</a>
- <a href="https://pkg.go.dev/github.com/anthropics/anthropic-sdk-go/v2">anthropic</a>.<a href="https://pkg.go.dev/github.com/anthropics/anthropic-sdk-go/v2#BetaURLPDFSourceParam">BetaURLPDFSourceParam</a>
- <a href="https://pkg.go.dev/github.com/anthropics/anthropic-sdk-go/v2">anthropic</a>.<a href="https://pkg.go.dev/github.com/anthropics/anthropic-sdk-go/v2#BetaUserLocationParam">BetaUserLocationParam</a>
- <a href="https://pkg.go.dev/github.com/anthropics/anthropic-sdk-go/v2">anthropic</a>.<a href="https://pkg.go.dev/github.com/anthropics/anthropic-sdk-go/v2#BetaUserMessageParam">BetaUserMessageParam</a>
- <a href="https://pkg.go.dev/github.com/anthropics/anthropic-sdk-go/v2">anthropic</a>.<a href="https://pkg.go.dev/github.com/anthropics/anthropic-sdk-go/v2#BetaWaitTool20261101Param">BetaWaitTool20261101Param</a>
- <a href="https://pkg.go.dev/github.com/anthropics/anthropic-sdk-go/v2">anthropic</a>.<a href="https://pkg.go.dev/github.com/anthropics/anthropic-sdk-go/v2#BetaWebFetchBlockParam">BetaWebFetchBlockParam</a>
- <a href="https://pkg.go.dev/github.com/anthropics/anthropic-sdk-go/v2">anthropic</a>.<a href="https://pkg.go.dev/github.com/anthropics/anthropic-sdk-go/v2#BetaWebFetchTool20250910Param">BetaWebFetchTool20250910Param</a>
- <a href="https://pkg.go.dev/github.com/anthropics/anthropic-sdk-go/v2">anthropic</a>.<a href="https://pkg.go.dev/github.com/anthropics/anthropic-sdk-go/v2#BetaWebFetchTool20260209Param">BetaWebFetchTool20260209Param</a>
- <a href="https://pkg.go.dev/github.com/anthropics/anthropic-sdk-go/v2">anthropic</a>.<a href="https://pkg.go.dev/github.com/anthropics/anthropic-sdk-go/v2#BetaWebFetchTool20260309Param">BetaWebFetchTool20260309Param</a>
- <a href="https://pkg.go.dev/github.com/anthropics/anthropic-sdk-go/v2">anthropic</a>.<a href="https://pkg.go.dev/github.com/anthropics/anthropic-sdk-go/v2#BetaWebFetchTool20260318Param">BetaWebFetchTool20260318Param</a>
- <a href="https://pkg.go.dev/github.com/anthropics/anthropic-sdk-go/v2">anthropic</a>.<a href="https://pkg.go.dev/github.com/anthropics/anthropic-sdk-go/v2#BetaWebFetchToolResultBlockParam">BetaWebFetchToolResultBlockParam</a>
- <a href="https://pkg.go.dev/github.com/anthropics/anthropic-sdk-go/v2">anthropic</a>.<a href="https://pkg.go.dev/github.com/anthropics/anthropic-sdk-go/v2#BetaWebFetchToolResultErrorBlockParam">BetaWebFetchToolResultErrorBlockParam</a>
- <a href="https://pkg.go.dev/github.com/anthropics/anthropic-sdk-go/v2">anthropic</a>.<a href="https://pkg.go.dev/github.com/anthropics/anthropic-sdk-go/v2#BetaWebFetchToolResultErrorCode">BetaWebFetchToolResultErrorCode</a>
- <a href="https://pkg.go.dev/github.com/anthropics/anthropic-sdk-go/v2">anthropic</a>.<a href="https://pkg.go.dev/github.com/anthropics/anthropic-sdk-go/v2#BetaWebFetchURLSourceAllParam">BetaWebFetchURLSourceAllParam</a>
- <a href="https://pkg.go.dev/github.com/anthropics/anthropic-sdk-go/v2">anthropic</a>.<a href="https://pkg.go.dev/github.com/anthropics/anthropic-sdk-go/v2#BetaWebFetchURLSourceExceptParam">BetaWebFetchURLSourceExceptParam</a>
- <a href="https://pkg.go.dev/github.com/anthropics/anthropic-sdk-go/v2">anthropic</a>.<a href="https://pkg.go.dev/github.com/anthropics/anthropic-sdk-go/v2#BetaWebFetchURLSourceNoneParam">BetaWebFetchURLSourceNoneParam</a>
- <a href="https://pkg.go.dev/github.com/anthropics/anthropic-sdk-go/v2">anthropic</a>.<a href="https://pkg.go.dev/github.com/anthropics/anthropic-sdk-go/v2#BetaWebFetchURLSourceOnlyParam">BetaWebFetchURLSourceOnlyParam</a>
- <a href="https://pkg.go.dev/github.com/anthropics/anthropic-sdk-go/v2">anthropic</a>.<a href="https://pkg.go.dev/github.com/anthropics/anthropic-sdk-go/v2#BetaWebFetchURLSourceToolReferenceParam">BetaWebFetchURLSourceToolReferenceParam</a>
- <a href="https://pkg.go.dev/github.com/anthropics/anthropic-sdk-go/v2">anthropic</a>.<a href="https://pkg.go.dev/github.com/anthropics/anthropic-sdk-go/v2#BetaWebFetchURLSourcesParam">BetaWebFetchURLSourcesParam</a>
- <a href="https://pkg.go.dev/github.com/anthropics/anthropic-sdk-go/v2">anthropic</a>.<a href="https://pkg.go.dev/github.com/anthropics/anthropic-sdk-go/v2#BetaWebSearchResultBlockParam">BetaWebSearchResultBlockParam</a>
- <a href="https://pkg.go.dev/github.com/anthropics/anthropic-sdk-go/v2">anthropic</a>.<a href="https://pkg.go.dev/github.com/anthropics/anthropic-sdk-go/v2#BetaWebSearchTool20250305Param">BetaWebSearchTool20250305Param</a>
- <a href="https://pkg.go.dev/github.com/anthropics/anthropic-sdk-go/v2">anthropic</a>.<a href="https://pkg.go.dev/github.com/anthropics/anthropic-sdk-go/v2#BetaWebSearchTool20260209Param">BetaWebSearchTool20260209Param</a>
- <a href="https://pkg.go.dev/github.com/anthropics/anthropic-sdk-go/v2">anthropic</a>.<a href="https://pkg.go.dev/github.com/anthropics/anthropic-sdk-go/v2#BetaWebSearchTool20260318Param">BetaWebSearchTool20260318Param</a>
- <a href="https://pkg.go.dev/github.com/anthropics/anthropic-sdk-go/v2">anthropic</a>.<a href="https://pkg.go.dev/github.com/anthropics/anthropic-sdk-go/v2#BetaWebSearchToolRequestErrorObjectParam">BetaWebSearchToolRequestErrorObjectParam</a>
- <a href="https://pkg.go.dev/github.com/anthropics/anthropic-sdk-go/v2">anthropic</a>.<a href="https://pkg.go.dev/github.com/anthropics/anthropic-sdk-go/v2#BetaWebSearchToolResultBlockParam">BetaWebSearchToolResultBlockParam</a>
- <a href="https://pkg.go.dev/github.com/anthropics/anthropic-sdk-go/v2">anthropic</a>.<a href="https://pkg.go.dev/github.com/anthropics/anthropic-sdk-go/v2#BetaWebSearchToolResultBlockParamContentUnion">BetaWebSearchToolResultBlockParamContentUnion</a>
- <a href="https://pkg.go.dev/github.com/anthropics/anthropic-sdk-go/v2">anthropic</a>.<a href="https://pkg.go.dev/github.com/anthropics/anthropic-sdk-go/v2#BetaWebSearchToolResultErrorCode">BetaWebSearchToolResultErrorCode</a>
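
The web search tool params above come in several dated variants (`20250305`, `20260209`, `20260318`). The sketch below shows the JSON tool definition that a param such as `BetaWebSearchTool20250305Param` is assumed to serialize to, with the date suffix selecting the tool version through the `type` field. It uses only the standard library: `webSearchTool` and `encodeWebSearchTool` are hypothetical stand-ins rather than SDK identifiers, and the field set (`max_uses`, `allowed_domains`) is an assumed subset, so check the linked type pages for the actual fields.

```go
package main

import (
	"encoding/json"
	"fmt"
)

// webSearchTool is a hypothetical stand-in for a dated web search tool param.
// Its fields are an assumed subset of the wire format, not the SDK definition.
type webSearchTool struct {
	Type           string   `json:"type"`
	Name           string   `json:"name"`
	MaxUses        int64    `json:"max_uses,omitempty"`        // omitted when zero
	AllowedDomains []string `json:"allowed_domains,omitempty"` // omitted when empty
}

// encodeWebSearchTool (hypothetical helper) builds the JSON tool definition,
// assuming the version string is "web_search_" followed by the date suffix.
func encodeWebSearchTool(version string, maxUses int64, domains []string) (string, error) {
	b, err := json.Marshal(webSearchTool{
		Type:           "web_search_" + version,
		Name:           "web_search",
		MaxUses:        maxUses,
		AllowedDomains: domains,
	})
	if err != nil {
		return "", fmt.Errorf("encode web search tool: %w", err)
	}
	return string(b), nil
}

func main() {
	s, err := encodeWebSearchTool("20250305", 5, []string{"example.com"})
	if err != nil {
		panic(err)
	}
	// Prints: {"type":"web_search_20250305","name":"web_search","max_uses":5,"allowed_domains":["example.com"]}
	fmt.Println(s)
}
```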

Response Types:

- <a href="https://pkg.go.dev/github.com/anthropics/anthropic-sdk-go/v2">anthropic</a>.<a href="https://pkg.go.dev/github.com/anthropics/anthropic-sdk-go/v2#BetaAdvisorMessageIterationUsage">BetaAdvisorMessageIterationUsage</a>
- <a href="https://pkg.go.dev/github.com/anthropics/anthropic-sdk-go/v2">anthropic</a>.<a href="https://pkg.go.dev/github.com/anthropics/anthropic-sdk-go/v2#BetaAdvisorRedactedResultBlock">BetaAdvisorRedactedResultBlock</a>
- <a href="https://pkg.go.dev/github.com/anthropics/anthropic-sdk-go/v2">anthropic</a>.<a href="https://pkg.go.dev/github.com/anthropics/anthropic-sdk-go/v2#BetaAdvisorResultBlock">BetaAdvisorResultBlock</a>
- <a href="https://pkg.go.dev/github.com/anthropics/anthropic-sdk-go/v2">anthropic</a>.<a href="https://pkg.go.dev/github.com/anthropics/anthropic-sdk-go/v2#BetaAdvisorTool20260301">BetaAdvisorTool20260301</a>
- <a href="https://pkg.go.dev/github.com/anthropics/anthropic-sdk-go/v2">anthropic</a>.<a href="https://pkg.go.dev/github.com/anthropics/anthropic-sdk-go/v2#BetaAdvisorToolResultBlock">BetaAdvisorToolResultBlock</a>
- <a href="https://pkg.go.dev/github.com/anthropics/anthropic-sdk-go/v2">anthropic</a>.<a href="https://pkg.go.dev/github.com/anthropics/anthropic-sdk-go/v2#BetaAdvisorToolResultErrorObject">BetaAdvisorToolResultErrorObject</a>
- <a href="https://pkg.go.dev/github.com/anthropics/anthropic-sdk-go/v2">anthropic</a>.<a href="https://pkg.go.dev/github.com/anthropics/anthropic-sdk-go/v2#BetaBase64ImageSource">BetaBase64ImageSource</a>
- <a href="https://pkg.go.dev/github.com/anthropics/anthropic-sdk-go/v2">anthropic</a>.<a href="https://pkg.go.dev/github.com/anthropics/anthropic-sdk-go/v2#BetaBase64PDFSource">BetaBase64PDFSource</a>
- <a href="https://pkg.go.dev/github.com/anthropics/anthropic-sdk-go/v2">anthropic</a>.<a href="https://pkg.go.dev/github.com/anthropics/anthropic-sdk-go/v2#BetaBashCodeExecutionOutputBlock">BetaBashCodeExecutionOutputBlock</a>
- <a href="https://pkg.go.dev/github.com/anthropics/anthropic-sdk-go/v2">anthropic</a>.<a href="https://pkg.go.dev/github.com/anthropics/anthropic-sdk-go/v2#BetaBashCodeExecutionResultBlock">BetaBashCodeExecutionResultBlock</a>
- <a href="https://pkg.go.dev/github.com/anthropics/anthropic-sdk-go/v2">anthropic</a>.<a href="https://pkg.go.dev/github.com/anthropics/anthropic-sdk-go/v2#BetaBashCodeExecutionToolResultBlock">BetaBashCodeExecutionToolResultBlock</a>
- <a href="https://pkg.go.dev/github.com/anthropics/anthropic-sdk-go/v2">anthropic</a>.<a href="https://pkg.go.dev/github.com/anthropics/anthropic-sdk-go/v2#BetaBashCodeExecutionToolResultErrorObject">BetaBashCodeExecutionToolResultErrorObject</a>
- <a href="https://pkg.go.dev/github.com/anthropics/anthropic-sdk-go/v2">anthropic</a>.<a href="https://pkg.go.dev/github.com/anthropics/anthropic-sdk-go/v2#BetaBrowserClickTargetUnion">BetaBrowserClickTargetUnion</a>
- <a href="https://pkg.go.dev/github.com/anthropics/anthropic-sdk-go/v2">anthropic</a>.<a href="https://pkg.go.dev/github.com/anthropics/anthropic-sdk-go/v2#BetaBrowserCloseTabConfig">BetaBrowserCloseTabConfig</a>
- <a href="https://pkg.go.dev/github.com/anthropics/anthropic-sdk-go/v2">anthropic</a>.<a href="https://pkg.go.dev/github.com/anthropics/anthropic-sdk-go/v2#BetaBrowserCloseTabInput">BetaBrowserCloseTabInput</a>
- <a href="https://pkg.go.dev/github.com/anthropics/anthropic-sdk-go/v2">anthropic</a>.<a href="https://pkg.go.dev/github.com/anthropics/anthropic-sdk-go/v2#BetaBrowserCloseTabToolUseBlock">BetaBrowserCloseTabToolUseBlock</a>
- <a href="https://pkg.go.dev/github.com/anthropics/anthropic-sdk-go/v2">anthropic</a>.<a href="https://pkg.go.dev/github.com/anthropics/anthropic-sdk-go/v2#BetaBrowserCoordinateTarget">BetaBrowserCoordinateTarget</a>
- <a href="https://pkg.go.dev/github.com/anthropics/anthropic-sdk-go/v2">anthropic</a>.<a href="https://pkg.go.dev/github.com/anthropics/anthropic-sdk-go/v2#BetaBrowserDoubleClickConfig">BetaBrowserDoubleClickConfig</a>
- <a href="https://pkg.go.dev/github.com/anthropics/anthropic-sdk-go/v2">anthropic</a>.<a href="https://pkg.go.dev/github.com/anthropics/anthropic-sdk-go/v2#BetaBrowserDoubleClickInput">BetaBrowserDoubleClickInput</a>
- <a href="https://pkg.go.dev/github.com/anthropics/anthropic-sdk-go/v2">anthropic</a>.<a href="https://pkg.go.dev/github.com/anthropics/anthropic-sdk-go/v2#BetaBrowserDoubleClickToolUseBlock">BetaBrowserDoubleClickToolUseBlock</a>
- <a href="https://pkg.go.dev/github.com/anthropics/anthropic-sdk-go/v2">anthropic</a>.<a href="https://pkg.go.dev/github.com/anthropics/anthropic-sdk-go/v2#BetaBrowserFileUploadConfig">BetaBrowserFileUploadConfig</a>
- <a href="https://pkg.go.dev/github.com/anthropics/anthropic-sdk-go/v2">anthropic</a>.<a href="https://pkg.go.dev/github.com/anthropics/anthropic-sdk-go/v2#BetaBrowserFileUploadInput">BetaBrowserFileUploadInput</a>
- <a href="https://pkg.go.dev/github.com/anthropics/anthropic-sdk-go/v2">anthropic</a>.<a href="https://pkg.go.dev/github.com/anthropics/anthropic-sdk-go/v2#BetaBrowserFileUploadToolUseBlock">BetaBrowserFileUploadToolUseBlock</a>
- <a href="https://pkg.go.dev/github.com/anthropics/anthropic-sdk-go/v2">anthropic</a>.<a href="https://pkg.go.dev/github.com/anthropics/anthropic-sdk-go/v2#BetaBrowserFindConfig">BetaBrowserFindConfig</a>
- <a href="https://pkg.go.dev/github.com/anthropics/anthropic-sdk-go/v2">anthropic</a>.<a href="https://pkg.go.dev/github.com/anthropics/anthropic-sdk-go/v2#BetaBrowserFindInput">BetaBrowserFindInput</a>
- <a href="https://pkg.go.dev/github.com/anthropics/anthropic-sdk-go/v2">anthropic</a>.<a href="https://pkg.go.dev/github.com/anthropics/anthropic-sdk-go/v2#BetaBrowserFindToolUseBlock">BetaBrowserFindToolUseBlock</a>
- <a href="https://pkg.go.dev/github.com/anthropics/anthropic-sdk-go/v2">anthropic</a>.<a href="https://pkg.go.dev/github.com/anthropics/anthropic-sdk-go/v2#BetaBrowserFormInputConfig">BetaBrowserFormInputConfig</a>
- <a href="https://pkg.go.dev/github.com/anthropics/anthropic-sdk-go/v2">anthropic</a>.<a href="https://pkg.go.dev/github.com/anthropics/anthropic-sdk-go/v2#BetaBrowserFormInputInput">BetaBrowserFormInputInput</a>
- <a href="https://pkg.go.dev/github.com/anthropics/anthropic-sdk-go/v2">anthropic</a>.<a href="https://pkg.go.dev/github.com/anthropics/anthropic-sdk-go/v2#BetaBrowserFormInputToolUseBlock">BetaBrowserFormInputToolUseBlock</a>
- <a href="https://pkg.go.dev/github.com/anthropics/anthropic-sdk-go/v2">anthropic</a>.<a href="https://pkg.go.dev/github.com/anthropics/anthropic-sdk-go/v2#BetaBrowserFormInputValueUnion">BetaBrowserFormInputValueUnion</a>
- <a href="https://pkg.go.dev/github.com/anthropics/anthropic-sdk-go/v2">anthropic</a>.<a href="https://pkg.go.dev/github.com/anthropics/anthropic-sdk-go/v2#BetaBrowserGetPageTextConfig">BetaBrowserGetPageTextConfig</a>
- <a href="https://pkg.go.dev/github.com/anthropics/anthropic-sdk-go/v2">anthropic</a>.<a href="https://pkg.go.dev/github.com/anthropics/anthropic-sdk-go/v2#BetaBrowserGetPageTextInput">BetaBrowserGetPageTextInput</a>
- <a href="https://pkg.go.dev/github.com/anthropics/anthropic-sdk-go/v2">anthropic</a>.<a href="https://pkg.go.dev/github.com/anthropics/anthropic-sdk-go/v2#BetaBrowserGetPageTextToolUseBlock">BetaBrowserGetPageTextToolUseBlock</a>
- <a href="https://pkg.go.dev/github.com/anthropics/anthropic-sdk-go/v2">anthropic</a>.<a href="https://pkg.go.dev/github.com/anthropics/anthropic-sdk-go/v2#BetaBrowserHoldKeyConfig">BetaBrowserHoldKeyConfig</a>
- <a href="https://pkg.go.dev/github.com/anthropics/anthropic-sdk-go/v2">anthropic</a>.<a href="https://pkg.go.dev/github.com/anthropics/anthropic-sdk-go/v2#BetaBrowserHoldKeyInput">BetaBrowserHoldKeyInput</a>
- <a href="https://pkg.go.dev/github.com/anthropics/anthropic-sdk-go/v2">anthropic</a>.<a href="https://pkg.go.dev/github.com/anthropics/anthropic-sdk-go/v2#BetaBrowserHoldKeyToolUseBlock">BetaBrowserHoldKeyToolUseBlock</a>
- <a href="https://pkg.go.dev/github.com/anthropics/anthropic-sdk-go/v2">anthropic</a>.<a href="https://pkg.go.dev/github.com/anthropics/anthropic-sdk-go/v2#BetaBrowserHoverConfig">BetaBrowserHoverConfig</a>
- <a href="https://pkg.go.dev/github.com/anthropics/anthropic-sdk-go/v2">anthropic</a>.<a href="https://pkg.go.dev/github.com/anthropics/anthropic-sdk-go/v2#BetaBrowserHoverInput">BetaBrowserHoverInput</a>
- <a href="https://pkg.go.dev/github.com/anthropics/anthropic-sdk-go/v2">anthropic</a>.<a href="https://pkg.go.dev/github.com/anthropics/anthropic-sdk-go/v2#BetaBrowserHoverToolUseBlock">BetaBrowserHoverToolUseBlock</a>
- <a href="https://pkg.go.dev/github.com/anthropics/anthropic-sdk-go/v2">anthropic</a>.<a href="https://pkg.go.dev/github.com/anthropics/anthropic-sdk-go/v2#BetaBrowserJavascriptExecConfig">BetaBrowserJavascriptExecConfig</a>
- <a href="https://pkg.go.dev/github.com/anthropics/anthropic-sdk-go/v2">anthropic</a>.<a href="https://pkg.go.dev/github.com/anthropics/anthropic-sdk-go/v2#BetaBrowserJavascriptExecInput">BetaBrowserJavascriptExecInput</a>
- <a href="https://pkg.go.dev/github.com/anthropics/anthropic-sdk-go/v2">anthropic</a>.<a href="https://pkg.go.dev/github.com/anthropics/anthropic-sdk-go/v2#BetaBrowserJavascriptExecToolUseBlock">BetaBrowserJavascriptExecToolUseBlock</a>
- <a href="https://pkg.go.dev/github.com/anthropics/anthropic-sdk-go/v2">anthropic</a>.<a href="https://pkg.go.dev/github.com/anthropics/anthropic-sdk-go/v2#BetaBrowserKeyConfig">BetaBrowserKeyConfig</a>
- <a href="https://pkg.go.dev/github.com/anthropics/anthropic-sdk-go/v2">anthropic</a>.<a href="https://pkg.go.dev/github.com/anthropics/anthropic-sdk-go/v2#BetaBrowserKeyInput">BetaBrowserKeyInput</a>
- <a href="https://pkg.go.dev/github.com/anthropics/anthropic-sdk-go/v2">anthropic</a>.<a href="https://pkg.go.dev/github.com/anthropics/anthropic-sdk-go/v2#BetaBrowserKeyToolUseBlock">BetaBrowserKeyToolUseBlock</a>
- <a href="https://pkg.go.dev/github.com/anthropics/anthropic-sdk-go/v2">anthropic</a>.<a href="https://pkg.go.dev/github.com/anthropics/anthropic-sdk-go/v2#BetaBrowserLeftClickConfig">BetaBrowserLeftClickConfig</a>
- <a href="https://pkg.go.dev/github.com/anthropics/anthropic-sdk-go/v2">anthropic</a>.<a href="https://pkg.go.dev/github.com/anthropics/anthropic-sdk-go/v2#BetaBrowserLeftClickDragConfig">BetaBrowserLeftClickDragConfig</a>
- <a href="https://pkg.go.dev/github.com/anthropics/anthropic-sdk-go/v2">anthropic</a>.<a href="https://pkg.go.dev/github.com/anthropics/anthropic-sdk-go/v2#BetaBrowserLeftClickDragInput">BetaBrowserLeftClickDragInput</a>
- <a href="https://pkg.go.dev/github.com/anthropics/anthropic-sdk-go/v2">anthropic</a>.<a href="https://pkg.go.dev/github.com/anthropics/anthropic-sdk-go/v2#BetaBrowserLeftClickDragToolUseBlock">BetaBrowserLeftClickDragToolUseBlock</a>
- <a href="https://pkg.go.dev/github.com/anthropics/anthropic-sdk-go/v2">anthropic</a>.<a href="https://pkg.go.dev/github.com/anthropics/anthropic-sdk-go/v2#BetaBrowserLeftClickInput">BetaBrowserLeftClickInput</a>
- <a href="https://pkg.go.dev/github.com/anthropics/anthropic-sdk-go/v2">anthropic</a>.<a href="https://pkg.go.dev/github.com/anthropics/anthropic-sdk-go/v2#BetaBrowserLeftClickToolUseBlock">BetaBrowserLeftClickToolUseBlock</a>
- <a href="https://pkg.go.dev/github.com/anthropics/anthropic-sdk-go/v2">anthropic</a>.<a href="https://pkg.go.dev/github.com/anthropics/anthropic-sdk-go/v2#BetaBrowserLeftMouseDownConfig">BetaBrowserLeftMouseDownConfig</a>
- <a href="https://pkg.go.dev/github.com/anthropics/anthropic-sdk-go/v2">anthropic</a>.<a href="https://pkg.go.dev/github.com/anthropics/anthropic-sdk-go/v2#BetaBrowserLeftMouseDownInput">BetaBrowserLeftMouseDownInput</a>
- <a href="https://pkg.go.dev/github.com/anthropics/anthropic-sdk-go/v2">anthropic</a>.<a href="https://pkg.go.dev/github.com/anthropics/anthropic-sdk-go/v2#BetaBrowserLeftMouseDownToolUseBlock">BetaBrowserLeftMouseDownToolUseBlock</a>
- <a href="https://pkg.go.dev/github.com/anthropics/anthropic-sdk-go/v2">anthropic</a>.<a href="https://pkg.go.dev/github.com/anthropics/anthropic-sdk-go/v2#BetaBrowserLeftMouseUpConfig">BetaBrowserLeftMouseUpConfig</a>
- <a href="https://pkg.go.dev/github.com/anthropics/anthropic-sdk-go/v2">anthropic</a>.<a href="https://pkg.go.dev/github.com/anthropics/anthropic-sdk-go/v2#BetaBrowserLeftMouseUpInput">BetaBrowserLeftMouseUpInput</a>
- <a href="https://pkg.go.dev/github.com/anthropics/anthropic-sdk-go/v2">anthropic</a>.<a href="https://pkg.go.dev/github.com/anthropics/anthropic-sdk-go/v2#BetaBrowserLeftMouseUpToolUseBlock">BetaBrowserLeftMouseUpToolUseBlock</a>
- <a href="https://pkg.go.dev/github.com/anthropics/anthropic-sdk-go/v2">anthropic</a>.<a href="https://pkg.go.dev/github.com/anthropics/anthropic-sdk-go/v2#BetaBrowserListTabsConfig">BetaBrowserListTabsConfig</a>
- <a href="https://pkg.go.dev/github.com/anthropics/anthropic-sdk-go/v2">anthropic</a>.<a href="https://pkg.go.dev/github.com/anthropics/anthropic-sdk-go/v2#BetaBrowserListTabsInput">BetaBrowserListTabsInput</a>
- <a href="https://pkg.go.dev/github.com/anthropics/anthropic-sdk-go/v2">anthropic</a>.<a href="https://pkg.go.dev/github.com/anthropics/anthropic-sdk-go/v2#BetaBrowserListTabsToolUseBlock">BetaBrowserListTabsToolUseBlock</a>
- <a href="https://pkg.go.dev/github.com/anthropics/anthropic-sdk-go/v2">anthropic</a>.<a href="https://pkg.go.dev/github.com/anthropics/anthropic-sdk-go/v2#BetaBrowserMiddleClickConfig">BetaBrowserMiddleClickConfig</a>
- <a href="https://pkg.go.dev/github.com/anthropics/anthropic-sdk-go/v2">anthropic</a>.<a href="https://pkg.go.dev/github.com/anthropics/anthropic-sdk-go/v2#BetaBrowserMiddleClickInput">BetaBrowserMiddleClickInput</a>
- <a href="https://pkg.go.dev/github.com/anthropics/anthropic-sdk-go/v2">anthropic</a>.<a href="https://pkg.go.dev/github.com/anthropics/anthropic-sdk-go/v2#BetaBrowserMiddleClickToolUseBlock">BetaBrowserMiddleClickToolUseBlock</a>
- <a href="https://pkg.go.dev/github.com/anthropics/anthropic-sdk-go/v2">anthropic</a>.<a href="https://pkg.go.dev/github.com/anthropics/anthropic-sdk-go/v2#BetaBrowserMouseMoveConfig">BetaBrowserMouseMoveConfig</a>
- <a href="https://pkg.go.dev/github.com/anthropics/anthropic-sdk-go/v2">anthropic</a>.<a href="https://pkg.go.dev/github.com/anthropics/anthropic-sdk-go/v2#BetaBrowserMouseMoveInput">BetaBrowserMouseMoveInput</a>
- <a href="https://pkg.go.dev/github.com/anthropics/anthropic-sdk-go/v2">anthropic</a>.<a href="https://pkg.go.dev/github.com/anthropics/anthropic-sdk-go/v2#BetaBrowserMouseMoveToolUseBlock">BetaBrowserMouseMoveToolUseBlock</a>
- <a href="https://pkg.go.dev/github.com/anthropics/anthropic-sdk-go/v2">anthropic</a>.<a href="https://pkg.go.dev/github.com/anthropics/anthropic-sdk-go/v2#BetaBrowserNavigateConfig">BetaBrowserNavigateConfig</a>
- <a href="https://pkg.go.dev/github.com/anthropics/anthropic-sdk-go/v2">anthropic</a>.<a href="https://pkg.go.dev/github.com/anthropics/anthropic-sdk-go/v2#BetaBrowserNavigateInput">BetaBrowserNavigateInput</a>
- <a href="https://pkg.go.dev/github.com/anthropics/anthropic-sdk-go/v2">anthropic</a>.<a href="https://pkg.go.dev/github.com/anthropics/anthropic-sdk-go/v2#BetaBrowserNavigateToolUseBlock">BetaBrowserNavigateToolUseBlock</a>
- <a href="https://pkg.go.dev/github.com/anthropics/anthropic-sdk-go/v2">anthropic</a>.<a href="https://pkg.go.dev/github.com/anthropics/anthropic-sdk-go/v2#BetaBrowserNewTabConfig">BetaBrowserNewTabConfig</a>
- <a href="https://pkg.go.dev/github.com/anthropics/anthropic-sdk-go/v2">anthropic</a>.<a href="https://pkg.go.dev/github.com/anthropics/anthropic-sdk-go/v2#BetaBrowserNewTabInput">BetaBrowserNewTabInput</a>
- <a href="https://pkg.go.dev/github.com/anthropics/anthropic-sdk-go/v2">anthropic</a>.<a href="https://pkg.go.dev/github.com/anthropics/anthropic-sdk-go/v2#BetaBrowserNewTabToolUseBlock">BetaBrowserNewTabToolUseBlock</a>
- <a href="https://pkg.go.dev/github.com/anthropics/anthropic-sdk-go/v2">anthropic</a>.<a href="https://pkg.go.dev/github.com/anthropics/anthropic-sdk-go/v2#BetaBrowserReadConsoleConfig">BetaBrowserReadConsoleConfig</a>
- <a href="https://pkg.go.dev/github.com/anthropics/anthropic-sdk-go/v2">anthropic</a>.<a href="https://pkg.go.dev/github.com/anthropics/anthropic-sdk-go/v2#BetaBrowserReadConsoleInput">BetaBrowserReadConsoleInput</a>
- <a href="https://pkg.go.dev/github.com/anthropics/anthropic-sdk-go/v2">anthropic</a>.<a href="https://pkg.go.dev/github.com/anthropics/anthropic-sdk-go/v2#BetaBrowserReadConsoleToolUseBlock">BetaBrowserReadConsoleToolUseBlock</a>
- <a href="https://pkg.go.dev/github.com/anthropics/anthropic-sdk-go/v2">anthropic</a>.<a href="https://pkg.go.dev/github.com/anthropics/anthropic-sdk-go/v2#BetaBrowserReadNetworkConfig">BetaBrowserReadNetworkConfig</a>
- <a href="https://pkg.go.dev/github.com/anthropics/anthropic-sdk-go/v2">anthropic</a>.<a href="https://pkg.go.dev/github.com/anthropics/anthropic-sdk-go/v2#BetaBrowserReadNetworkInput">BetaBrowserReadNetworkInput</a>
- <a href="https://pkg.go.dev/github.com/anthropics/anthropic-sdk-go/v2">anthropic</a>.<a href="https://pkg.go.dev/github.com/anthropics/anthropic-sdk-go/v2#BetaBrowserReadNetworkToolUseBlock">BetaBrowserReadNetworkToolUseBlock</a>
- <a href="https://pkg.go.dev/github.com/anthropics/anthropic-sdk-go/v2">anthropic</a>.<a href="https://pkg.go.dev/github.com/anthropics/anthropic-sdk-go/v2#BetaBrowserReadPageConfig">BetaBrowserReadPageConfig</a>
- <a href="https://pkg.go.dev/github.com/anthropics/anthropic-sdk-go/v2">anthropic</a>.<a href="https://pkg.go.dev/github.com/anthropics/anthropic-sdk-go/v2#BetaBrowserReadPageFilter">BetaBrowserReadPageFilter</a>
- <a href="https://pkg.go.dev/github.com/anthropics/anthropic-sdk-go/v2">anthropic</a>.<a href="https://pkg.go.dev/github.com/anthropics/anthropic-sdk-go/v2#BetaBrowserReadPageInput">BetaBrowserReadPageInput</a>
- <a href="https://pkg.go.dev/github.com/anthropics/anthropic-sdk-go/v2">anthropic</a>.<a href="https://pkg.go.dev/github.com/anthropics/anthropic-sdk-go/v2#BetaBrowserReadPageToolUseBlock">BetaBrowserReadPageToolUseBlock</a>
- <a href="https://pkg.go.dev/github.com/anthropics/anthropic-sdk-go/v2">anthropic</a>.<a href="https://pkg.go.dev/github.com/anthropics/anthropic-sdk-go/v2#BetaBrowserRefTarget">BetaBrowserRefTarget</a>
- <a href="https://pkg.go.dev/github.com/anthropics/anthropic-sdk-go/v2">anthropic</a>.<a href="https://pkg.go.dev/github.com/anthropics/anthropic-sdk-go/v2#BetaBrowserRightClickConfig">BetaBrowserRightClickConfig</a>
- <a href="https://pkg.go.dev/github.com/anthropics/anthropic-sdk-go/v2">anthropic</a>.<a href="https://pkg.go.dev/github.com/anthropics/anthropic-sdk-go/v2#BetaBrowserRightClickInput">BetaBrowserRightClickInput</a>
- <a href="https://pkg.go.dev/github.com/anthropics/anthropic-sdk-go/v2">anthropic</a>.<a href="https://pkg.go.dev/github.com/anthropics/anthropic-sdk-go/v2#BetaBrowserRightClickToolUseBlock">BetaBrowserRightClickToolUseBlock</a>
- <a href="https://pkg.go.dev/github.com/anthropics/anthropic-sdk-go/v2">anthropic</a>.<a href="https://pkg.go.dev/github.com/anthropics/anthropic-sdk-go/v2#BetaBrowserScreenshotConfig">BetaBrowserScreenshotConfig</a>
- <a href="https://pkg.go.dev/github.com/anthropics/anthropic-sdk-go/v2">anthropic</a>.<a href="https://pkg.go.dev/github.com/anthropics/anthropic-sdk-go/v2#BetaBrowserScreenshotInput">BetaBrowserScreenshotInput</a>
- <a href="https://pkg.go.dev/github.com/anthropics/anthropic-sdk-go/v2">anthropic</a>.<a href="https://pkg.go.dev/github.com/anthropics/anthropic-sdk-go/v2#BetaBrowserScreenshotToolUseBlock">BetaBrowserScreenshotToolUseBlock</a>
- <a href="https://pkg.go.dev/github.com/anthropics/anthropic-sdk-go/v2">anthropic</a>.<a href="https://pkg.go.dev/github.com/anthropics/anthropic-sdk-go/v2#BetaBrowserScrollConfig">BetaBrowserScrollConfig</a>
- <a href="https://pkg.go.dev/github.com/anthropics/anthropic-sdk-go/v2">anthropic</a>.<a href="https://pkg.go.dev/github.com/anthropics/anthropic-sdk-go/v2#BetaBrowserScrollDirection">BetaBrowserScrollDirection</a>
- <a href="https://pkg.go.dev/github.com/anthropics/anthropic-sdk-go/v2">anthropic</a>.<a href="https://pkg.go.dev/github.com/anthropics/anthropic-sdk-go/v2#BetaBrowserScrollInput">BetaBrowserScrollInput</a>
- <a href="https://pkg.go.dev/github.com/anthropics/anthropic-sdk-go/v2">anthropic</a>.<a href="https://pkg.go.dev/github.com/anthropics/anthropic-sdk-go/v2#BetaBrowserScrollToConfig">BetaBrowserScrollToConfig</a>
- <a href="https://pkg.go.dev/github.com/anthropics/anthropic-sdk-go/v2">anthropic</a>.<a href="https://pkg.go.dev/github.com/anthropics/anthropic-sdk-go/v2#BetaBrowserScrollToInput">BetaBrowserScrollToInput</a>
- <a href="https://pkg.go.dev/github.com/anthropics/anthropic-sdk-go/v2">anthropic</a>.<a href="https://pkg.go.dev/github.com/anthropics/anthropic-sdk-go/v2#BetaBrowserScrollToToolUseBlock">BetaBrowserScrollToToolUseBlock</a>
- <a href="https://pkg.go.dev/github.com/anthropics/anthropic-sdk-go/v2">anthropic</a>.<a href="https://pkg.go.dev/github.com/anthropics/anthropic-sdk-go/v2#BetaBrowserScrollToolUseBlock">BetaBrowserScrollToolUseBlock</a>
- <a href="https://pkg.go.dev/github.com/anthropics/anthropic-sdk-go/v2">anthropic</a>.<a href="https://pkg.go.dev/github.com/anthropics/anthropic-sdk-go/v2#BetaBrowserSwitchTabConfig">BetaBrowserSwitchTabConfig</a>
- <a href="https://pkg.go.dev/github.com/anthropics/anthropic-sdk-go/v2">anthropic</a>.<a href="https://pkg.go.dev/github.com/anthropics/anthropic-sdk-go/v2#BetaBrowserSwitchTabInput">BetaBrowserSwitchTabInput</a>
- <a href="https://pkg.go.dev/github.com/anthropics/anthropic-sdk-go/v2">anthropic</a>.<a href="https://pkg.go.dev/github.com/anthropics/anthropic-sdk-go/v2#BetaBrowserSwitchTabToolUseBlock">BetaBrowserSwitchTabToolUseBlock</a>
- <a href="https://pkg.go.dev/github.com/anthropics/anthropic-sdk-go/v2">anthropic</a>.<a href="https://pkg.go.dev/github.com/anthropics/anthropic-sdk-go/v2#BetaBrowserToolUseBlockUnion">BetaBrowserToolUseBlockUnion</a>
- <a href="https://pkg.go.dev/github.com/anthropics/anthropic-sdk-go/v2">anthropic</a>.<a href="https://pkg.go.dev/github.com/anthropics/anthropic-sdk-go/v2#BetaBrowserToolset20260801">BetaBrowserToolset20260801</a>
- <a href="https://pkg.go.dev/github.com/anthropics/anthropic-sdk-go/v2">anthropic</a>.<a href="https://pkg.go.dev/github.com/anthropics/anthropic-sdk-go/v2#BetaBrowserToolsetConfigs">BetaBrowserToolsetConfigs</a>
- <a href="https://pkg.go.dev/github.com/anthropics/anthropic-sdk-go/v2">anthropic</a>.<a href="https://pkg.go.dev/github.com/anthropics/anthropic-sdk-go/v2#BetaBrowserTripleClickConfig">BetaBrowserTripleClickConfig</a>
- <a href="https://pkg.go.dev/github.com/anthropics/anthropic-sdk-go/v2">anthropic</a>.<a href="https://pkg.go.dev/github.com/anthropics/anthropic-sdk-go/v2#BetaBrowserTripleClickInput">BetaBrowserTripleClickInput</a>
- <a href="https://pkg.go.dev/github.com/anthropics/anthropic-sdk-go/v2">anthropic</a>.<a href="https://pkg.go.dev/github.com/anthropics/anthropic-sdk-go/v2#BetaBrowserTripleClickToolUseBlock">BetaBrowserTripleClickToolUseBlock</a>
- <a href="https://pkg.go.dev/github.com/anthropics/anthropic-sdk-go/v2">anthropic</a>.<a href="https://pkg.go.dev/github.com/anthropics/anthropic-sdk-go/v2#BetaBrowserTypeConfig">BetaBrowserTypeConfig</a>
- <a href="https://pkg.go.dev/github.com/anthropics/anthropic-sdk-go/v2">anthropic</a>.<a href="https://pkg.go.dev/github.com/anthropics/anthropic-sdk-go/v2#BetaBrowserTypeInput">BetaBrowserTypeInput</a>
- <a href="https://pkg.go.dev/github.com/anthropics/anthropic-sdk-go/v2">anthropic</a>.<a href="https://pkg.go.dev/github.com/anthropics/anthropic-sdk-go/v2#BetaBrowserTypeToolUseBlock">BetaBrowserTypeToolUseBlock</a>
- <a href="https://pkg.go.dev/github.com/anthropics/anthropic-sdk-go/v2">anthropic</a>.<a href="https://pkg.go.dev/github.com/anthropics/anthropic-sdk-go/v2#BetaBrowserWaitConfig">BetaBrowserWaitConfig</a>
- <a href="https://pkg.go.dev/github.com/anthropics/anthropic-sdk-go/v2">anthropic</a>.<a href="https://pkg.go.dev/github.com/anthropics/anthropic-sdk-go/v2#BetaBrowserWaitInput">BetaBrowserWaitInput</a>
- <a href="https://pkg.go.dev/github.com/anthropics/anthropic-sdk-go/v2">anthropic</a>.<a href="https://pkg.go.dev/github.com/anthropics/anthropic-sdk-go/v2#BetaBrowserWaitToolUseBlock">BetaBrowserWaitToolUseBlock</a>
- <a href="https://pkg.go.dev/github.com/anthropics/anthropic-sdk-go/v2">anthropic</a>.<a href="https://pkg.go.dev/github.com/anthropics/anthropic-sdk-go/v2#BetaBrowserZoomConfig">BetaBrowserZoomConfig</a>
- <a href="https://pkg.go.dev/github.com/anthropics/anthropic-sdk-go/v2">anthropic</a>.<a href="https://pkg.go.dev/github.com/anthropics/anthropic-sdk-go/v2#BetaBrowserZoomInput">BetaBrowserZoomInput</a>
- <a href="https://pkg.go.dev/github.com/anthropics/anthropic-sdk-go/v2">anthropic</a>.<a href="https://pkg.go.dev/github.com/anthropics/anthropic-sdk-go/v2#BetaBrowserZoomToolUseBlock">BetaBrowserZoomToolUseBlock</a>
- <a href="https://pkg.go.dev/github.com/anthropics/anthropic-sdk-go/v2">anthropic</a>.<a href="https://pkg.go.dev/github.com/anthropics/anthropic-sdk-go/v2#BetaCacheControlEphemeral">BetaCacheControlEphemeral</a>
- <a href="https://pkg.go.dev/github.com/anthropics/anthropic-sdk-go/v2">anthropic</a>.<a href="https://pkg.go.dev/github.com/anthropics/anthropic-sdk-go/v2#BetaCacheCreation">BetaCacheCreation</a>
- <a href="https://pkg.go.dev/github.com/anthropics/anthropic-sdk-go/v2">anthropic</a>.<a href="https://pkg.go.dev/github.com/anthropics/anthropic-sdk-go/v2#BetaCacheMissMessagesChanged">BetaCacheMissMessagesChanged</a>
- <a href="https://pkg.go.dev/github.com/anthropics/anthropic-sdk-go/v2">anthropic</a>.<a href="https://pkg.go.dev/github.com/anthropics/anthropic-sdk-go/v2#BetaCacheMissModelChanged">BetaCacheMissModelChanged</a>
- <a href="https://pkg.go.dev/github.com/anthropics/anthropic-sdk-go/v2">anthropic</a>.<a href="https://pkg.go.dev/github.com/anthropics/anthropic-sdk-go/v2#BetaCacheMissPreviousMessageNotFound">BetaCacheMissPreviousMessageNotFound</a>
- <a href="https://pkg.go.dev/github.com/anthropics/anthropic-sdk-go/v2">anthropic</a>.<a href="https://pkg.go.dev/github.com/anthropics/anthropic-sdk-go/v2#BetaCacheMissReasonUnion">BetaCacheMissReasonUnion</a>
- <a href="https://pkg.go.dev/github.com/anthropics/anthropic-sdk-go/v2">anthropic</a>.<a href="https://pkg.go.dev/github.com/anthropics/anthropic-sdk-go/v2#BetaCacheMissSystemChanged">BetaCacheMissSystemChanged</a>
- <a href="https://pkg.go.dev/github.com/anthropics/anthropic-sdk-go/v2">anthropic</a>.<a href="https://pkg.go.dev/github.com/anthropics/anthropic-sdk-go/v2#BetaCacheMissToolsChanged">BetaCacheMissToolsChanged</a>
- <a href="https://pkg.go.dev/github.com/anthropics/anthropic-sdk-go/v2">anthropic</a>.<a href="https://pkg.go.dev/github.com/anthropics/anthropic-sdk-go/v2#BetaCacheMissUnavailable">BetaCacheMissUnavailable</a>
- <a href="https://pkg.go.dev/github.com/anthropics/anthropic-sdk-go/v2">anthropic</a>.<a href="https://pkg.go.dev/github.com/anthropics/anthropic-sdk-go/v2#BetaCitationCharLocation">BetaCitationCharLocation</a>
- <a href="https://pkg.go.dev/github.com/anthropics/anthropic-sdk-go/v2">anthropic</a>.<a href="https://pkg.go.dev/github.com/anthropics/anthropic-sdk-go/v2#BetaCitationConfig">BetaCitationConfig</a>
- <a href="https://pkg.go.dev/github.com/anthropics/anthropic-sdk-go/v2">anthropic</a>.<a href="https://pkg.go.dev/github.com/anthropics/anthropic-sdk-go/v2#BetaCitationContentBlockLocation">BetaCitationContentBlockLocation</a>
- <a href="https://pkg.go.dev/github.com/anthropics/anthropic-sdk-go/v2">anthropic</a>.<a href="https://pkg.go.dev/github.com/anthropics/anthropic-sdk-go/v2#BetaCitationPageLocation">BetaCitationPageLocation</a>
- <a href="https://pkg.go.dev/github.com/anthropics/anthropic-sdk-go/v2">anthropic</a>.<a href="https://pkg.go.dev/github.com/anthropics/anthropic-sdk-go/v2#BetaCitationSearchResultLocation">BetaCitationSearchResultLocation</a>
- <a href="https://pkg.go.dev/github.com/anthropics/anthropic-sdk-go/v2">anthropic</a>.<a href="https://pkg.go.dev/github.com/anthropics/anthropic-sdk-go/v2#BetaCitationsConfigParamResp">BetaCitationsConfigParamResp</a>
- <a href="https://pkg.go.dev/github.com/anthropics/anthropic-sdk-go/v2">anthropic</a>.<a href="https://pkg.go.dev/github.com/anthropics/anthropic-sdk-go/v2#BetaCitationsDelta">BetaCitationsDelta</a>
- <a href="https://pkg.go.dev/github.com/anthropics/anthropic-sdk-go/v2">anthropic</a>.<a href="https://pkg.go.dev/github.com/anthropics/anthropic-sdk-go/v2#BetaCitationsWebSearchResultLocation">BetaCitationsWebSearchResultLocation</a>
- <a href="https://pkg.go.dev/github.com/anthropics/anthropic-sdk-go/v2">anthropic</a>.<a href="https://pkg.go.dev/github.com/anthropics/anthropic-sdk-go/v2#BetaClearThinking20251015EditResponse">BetaClearThinking20251015EditResponse</a>
- <a href="https://pkg.go.dev/github.com/anthropics/anthropic-sdk-go/v2">anthropic</a>.<a href="https://pkg.go.dev/github.com/anthropics/anthropic-sdk-go/v2#BetaClearToolUses20250919EditResponse">BetaClearToolUses20250919EditResponse</a>
- <a href="https://pkg.go.dev/github.com/anthropics/anthropic-sdk-go/v2">anthropic</a>.<a href="https://pkg.go.dev/github.com/anthropics/anthropic-sdk-go/v2#BetaCodeExecutionOutputBlock">BetaCodeExecutionOutputBlock</a>
- <a href="https://pkg.go.dev/github.com/anthropics/anthropic-sdk-go/v2">anthropic</a>.<a href="https://pkg.go.dev/github.com/anthropics/anthropic-sdk-go/v2#BetaCodeExecutionResultBlock">BetaCodeExecutionResultBlock</a>
- <a href="https://pkg.go.dev/github.com/anthropics/anthropic-sdk-go/v2">anthropic</a>.<a href="https://pkg.go.dev/github.com/anthropics/anthropic-sdk-go/v2#BetaCodeExecutionTool20250522">BetaCodeExecutionTool20250522</a>
- <a href="https://pkg.go.dev/github.com/anthropics/anthropic-sdk-go/v2">anthropic</a>.<a href="https://pkg.go.dev/github.com/anthropics/anthropic-sdk-go/v2#BetaCodeExecutionTool20250825">BetaCodeExecutionTool20250825</a>
- <a href="https://pkg.go.dev/github.com/anthropics/anthropic-sdk-go/v2">anthropic</a>.<a href="https://pkg.go.dev/github.com/anthropics/anthropic-sdk-go/v2#BetaCodeExecutionTool20260120">BetaCodeExecutionTool20260120</a>
- <a href="https://pkg.go.dev/github.com/anthropics/anthropic-sdk-go/v2">anthropic</a>.<a href="https://pkg.go.dev/github.com/anthropics/anthropic-sdk-go/v2#BetaCodeExecutionTool20260521">BetaCodeExecutionTool20260521</a>
- <a href="https://pkg.go.dev/github.com/anthropics/anthropic-sdk-go/v2">anthropic</a>.<a href="https://pkg.go.dev/github.com/anthropics/anthropic-sdk-go/v2#BetaCodeExecutionToolResultBlock">BetaCodeExecutionToolResultBlock</a>
- <a href="https://pkg.go.dev/github.com/anthropics/anthropic-sdk-go/v2">anthropic</a>.<a href="https://pkg.go.dev/github.com/anthropics/anthropic-sdk-go/v2#BetaCodeExecutionToolResultBlockContentUnion">BetaCodeExecutionToolResultBlockContentUnion</a>
- <a href="https://pkg.go.dev/github.com/anthropics/anthropic-sdk-go/v2">anthropic</a>.<a href="https://pkg.go.dev/github.com/anthropics/anthropic-sdk-go/v2#BetaCodeExecutionToolResultErrorCode">BetaCodeExecutionToolResultErrorCode</a>
- <a href="https://pkg.go.dev/github.com/anthropics/anthropic-sdk-go/v2">anthropic</a>.<a href="https://pkg.go.dev/github.com/anthropics/anthropic-sdk-go/v2#BetaCodeExecutionToolResultErrorObject">BetaCodeExecutionToolResultErrorObject</a>
- <a href="https://pkg.go.dev/github.com/anthropics/anthropic-sdk-go/v2">anthropic</a>.<a href="https://pkg.go.dev/github.com/anthropics/anthropic-sdk-go/v2#BetaCompactionBlock">BetaCompactionBlock</a>
- <a href="https://pkg.go.dev/github.com/anthropics/anthropic-sdk-go/v2">anthropic</a>.<a href="https://pkg.go.dev/github.com/anthropics/anthropic-sdk-go/v2#BetaCompactionContentBlockDelta">BetaCompactionContentBlockDelta</a>
- <a href="https://pkg.go.dev/github.com/anthropics/anthropic-sdk-go/v2">anthropic</a>.<a href="https://pkg.go.dev/github.com/anthropics/anthropic-sdk-go/v2#BetaCompactionIterationUsage">BetaCompactionIterationUsage</a>
- <a href="https://pkg.go.dev/github.com/anthropics/anthropic-sdk-go/v2">anthropic</a>.<a href="https://pkg.go.dev/github.com/anthropics/anthropic-sdk-go/v2#BetaCompactionStopDetails">BetaCompactionStopDetails</a>
- <a href="https://pkg.go.dev/github.com/anthropics/anthropic-sdk-go/v2">anthropic</a>.<a href="https://pkg.go.dev/github.com/anthropics/anthropic-sdk-go/v2#BetaComputerCursorPositionConfig">BetaComputerCursorPositionConfig</a>
- <a href="https://pkg.go.dev/github.com/anthropics/anthropic-sdk-go/v2">anthropic</a>.<a href="https://pkg.go.dev/github.com/anthropics/anthropic-sdk-go/v2#BetaComputerCursorPositionInput">BetaComputerCursorPositionInput</a>
- <a href="https://pkg.go.dev/github.com/anthropics/anthropic-sdk-go/v2">anthropic</a>.<a href="https://pkg.go.dev/github.com/anthropics/anthropic-sdk-go/v2#BetaComputerCursorPositionToolUseBlock">BetaComputerCursorPositionToolUseBlock</a>
- <a href="https://pkg.go.dev/github.com/anthropics/anthropic-sdk-go/v2">anthropic</a>.<a href="https://pkg.go.dev/github.com/anthropics/anthropic-sdk-go/v2#BetaComputerDoubleClickConfig">BetaComputerDoubleClickConfig</a>
- <a href="https://pkg.go.dev/github.com/anthropics/anthropic-sdk-go/v2">anthropic</a>.<a href="https://pkg.go.dev/github.com/anthropics/anthropic-sdk-go/v2#BetaComputerDoubleClickInput">BetaComputerDoubleClickInput</a>
- <a href="https://pkg.go.dev/github.com/anthropics/anthropic-sdk-go/v2">anthropic</a>.<a href="https://pkg.go.dev/github.com/anthropics/anthropic-sdk-go/v2#BetaComputerDoubleClickToolUseBlock">BetaComputerDoubleClickToolUseBlock</a>
- <a href="https://pkg.go.dev/github.com/anthropics/anthropic-sdk-go/v2">anthropic</a>.<a href="https://pkg.go.dev/github.com/anthropics/anthropic-sdk-go/v2#BetaComputerHoldKeyConfig">BetaComputerHoldKeyConfig</a>
- <a href="https://pkg.go.dev/github.com/anthropics/anthropic-sdk-go/v2">anthropic</a>.<a href="https://pkg.go.dev/github.com/anthropics/anthropic-sdk-go/v2#BetaComputerHoldKeyInput">BetaComputerHoldKeyInput</a>
- <a href="https://pkg.go.dev/github.com/anthropics/anthropic-sdk-go/v2">anthropic</a>.<a href="https://pkg.go.dev/github.com/anthropics/anthropic-sdk-go/v2#BetaComputerHoldKeyToolUseBlock">BetaComputerHoldKeyToolUseBlock</a>
- <a href="https://pkg.go.dev/github.com/anthropics/anthropic-sdk-go/v2">anthropic</a>.<a href="https://pkg.go.dev/github.com/anthropics/anthropic-sdk-go/v2#BetaComputerKeyConfig">BetaComputerKeyConfig</a>
- <a href="https://pkg.go.dev/github.com/anthropics/anthropic-sdk-go/v2">anthropic</a>.<a href="https://pkg.go.dev/github.com/anthropics/anthropic-sdk-go/v2#BetaComputerKeyInput">BetaComputerKeyInput</a>
- <a href="https://pkg.go.dev/github.com/anthropics/anthropic-sdk-go/v2">anthropic</a>.<a href="https://pkg.go.dev/github.com/anthropics/anthropic-sdk-go/v2#BetaComputerKeyToolUseBlock">BetaComputerKeyToolUseBlock</a>
- <a href="https://pkg.go.dev/github.com/anthropics/anthropic-sdk-go/v2">anthropic</a>.<a href="https://pkg.go.dev/github.com/anthropics/anthropic-sdk-go/v2#BetaComputerLeftClickConfig">BetaComputerLeftClickConfig</a>
- <a href="https://pkg.go.dev/github.com/anthropics/anthropic-sdk-go/v2">anthropic</a>.<a href="https://pkg.go.dev/github.com/anthropics/anthropic-sdk-go/v2#BetaComputerLeftClickDragConfig">BetaComputerLeftClickDragConfig</a>
- <a href="https://pkg.go.dev/github.com/anthropics/anthropic-sdk-go/v2">anthropic</a>.<a href="https://pkg.go.dev/github.com/anthropics/anthropic-sdk-go/v2#BetaComputerLeftClickDragInput">BetaComputerLeftClickDragInput</a>
- <a href="https://pkg.go.dev/github.com/anthropics/anthropic-sdk-go/v2">anthropic</a>.<a href="https://pkg.go.dev/github.com/anthropics/anthropic-sdk-go/v2#BetaComputerLeftClickDragToolUseBlock">BetaComputerLeftClickDragToolUseBlock</a>
- <a href="https://pkg.go.dev/github.com/anthropics/anthropic-sdk-go/v2">anthropic</a>.<a href="https://pkg.go.dev/github.com/anthropics/anthropic-sdk-go/v2#BetaComputerLeftClickInput">BetaComputerLeftClickInput</a>
- <a href="https://pkg.go.dev/github.com/anthropics/anthropic-sdk-go/v2">anthropic</a>.<a href="https://pkg.go.dev/github.com/anthropics/anthropic-sdk-go/v2#BetaComputerLeftClickToolUseBlock">BetaComputerLeftClickToolUseBlock</a>
- <a href="https://pkg.go.dev/github.com/anthropics/anthropic-sdk-go/v2">anthropic</a>.<a href="https://pkg.go.dev/github.com/anthropics/anthropic-sdk-go/v2#BetaComputerLeftMouseDownConfig">BetaComputerLeftMouseDownConfig</a>
- <a href="https://pkg.go.dev/github.com/anthropics/anthropic-sdk-go/v2">anthropic</a>.<a href="https://pkg.go.dev/github.com/anthropics/anthropic-sdk-go/v2#BetaComputerLeftMouseDownInput">BetaComputerLeftMouseDownInput</a>
- <a href="https://pkg.go.dev/github.com/anthropics/anthropic-sdk-go/v2">anthropic</a>.<a href="https://pkg.go.dev/github.com/anthropics/anthropic-sdk-go/v2#BetaComputerLeftMouseDownToolUseBlock">BetaComputerLeftMouseDownToolUseBlock</a>
- <a href="https://pkg.go.dev/github.com/anthropics/anthropic-sdk-go/v2">anthropic</a>.<a href="https://pkg.go.dev/github.com/anthropics/anthropic-sdk-go/v2#BetaComputerLeftMouseUpConfig">BetaComputerLeftMouseUpConfig</a>
- <a href="https://pkg.go.dev/github.com/anthropics/anthropic-sdk-go/v2">anthropic</a>.<a href="https://pkg.go.dev/github.com/anthropics/anthropic-sdk-go/v2#BetaComputerLeftMouseUpInput">BetaComputerLeftMouseUpInput</a>
- <a href="https://pkg.go.dev/github.com/anthropics/anthropic-sdk-go/v2">anthropic</a>.<a href="https://pkg.go.dev/github.com/anthropics/anthropic-sdk-go/v2#BetaComputerLeftMouseUpToolUseBlock">BetaComputerLeftMouseUpToolUseBlock</a>
- <a href="https://pkg.go.dev/github.com/anthropics/anthropic-sdk-go/v2">anthropic</a>.<a href="https://pkg.go.dev/github.com/anthropics/anthropic-sdk-go/v2#BetaComputerMiddleClickConfig">BetaComputerMiddleClickConfig</a>
- <a href="https://pkg.go.dev/github.com/anthropics/anthropic-sdk-go/v2">anthropic</a>.<a href="https://pkg.go.dev/github.com/anthropics/anthropic-sdk-go/v2#BetaComputerMiddleClickInput">BetaComputerMiddleClickInput</a>
- <a href="https://pkg.go.dev/github.com/anthropics/anthropic-sdk-go/v2">anthropic</a>.<a href="https://pkg.go.dev/github.com/anthropics/anthropic-sdk-go/v2#BetaComputerMiddleClickToolUseBlock">BetaComputerMiddleClickToolUseBlock</a>
- <a href="https://pkg.go.dev/github.com/anthropics/anthropic-sdk-go/v2">anthropic</a>.<a href="https://pkg.go.dev/github.com/anthropics/anthropic-sdk-go/v2#BetaComputerMouseMoveConfig">BetaComputerMouseMoveConfig</a>
- <a href="https://pkg.go.dev/github.com/anthropics/anthropic-sdk-go/v2">anthropic</a>.<a href="https://pkg.go.dev/github.com/anthropics/anthropic-sdk-go/v2#BetaComputerMouseMoveInput">BetaComputerMouseMoveInput</a>
- <a href="https://pkg.go.dev/github.com/anthropics/anthropic-sdk-go/v2">anthropic</a>.<a href="https://pkg.go.dev/github.com/anthropics/anthropic-sdk-go/v2#BetaComputerMouseMoveToolUseBlock">BetaComputerMouseMoveToolUseBlock</a>
- <a href="https://pkg.go.dev/github.com/anthropics/anthropic-sdk-go/v2">anthropic</a>.<a href="https://pkg.go.dev/github.com/anthropics/anthropic-sdk-go/v2#BetaComputerRightClickConfig">BetaComputerRightClickConfig</a>
- <a href="https://pkg.go.dev/github.com/anthropics/anthropic-sdk-go/v2">anthropic</a>.<a href="https://pkg.go.dev/github.com/anthropics/anthropic-sdk-go/v2#BetaComputerRightClickInput">BetaComputerRightClickInput</a>
- <a href="https://pkg.go.dev/github.com/anthropics/anthropic-sdk-go/v2">anthropic</a>.<a href="https://pkg.go.dev/github.com/anthropics/anthropic-sdk-go/v2#BetaComputerRightClickToolUseBlock">BetaComputerRightClickToolUseBlock</a>
- <a href="https://pkg.go.dev/github.com/anthropics/anthropic-sdk-go/v2">anthropic</a>.<a href="https://pkg.go.dev/github.com/anthropics/anthropic-sdk-go/v2#BetaComputerScreenshotConfig">BetaComputerScreenshotConfig</a>
- <a href="https://pkg.go.dev/github.com/anthropics/anthropic-sdk-go/v2">anthropic</a>.<a href="https://pkg.go.dev/github.com/anthropics/anthropic-sdk-go/v2#BetaComputerScreenshotInput">BetaComputerScreenshotInput</a>
- <a href="https://pkg.go.dev/github.com/anthropics/anthropic-sdk-go/v2">anthropic</a>.<a href="https://pkg.go.dev/github.com/anthropics/anthropic-sdk-go/v2#BetaComputerScreenshotToolUseBlock">BetaComputerScreenshotToolUseBlock</a>
- <a href="https://pkg.go.dev/github.com/anthropics/anthropic-sdk-go/v2">anthropic</a>.<a href="https://pkg.go.dev/github.com/anthropics/anthropic-sdk-go/v2#BetaComputerScrollConfig">BetaComputerScrollConfig</a>
- <a href="https://pkg.go.dev/github.com/anthropics/anthropic-sdk-go/v2">anthropic</a>.<a href="https://pkg.go.dev/github.com/anthropics/anthropic-sdk-go/v2#BetaComputerScrollDirection">BetaComputerScrollDirection</a>
- <a href="https://pkg.go.dev/github.com/anthropics/anthropic-sdk-go/v2">anthropic</a>.<a href="https://pkg.go.dev/github.com/anthropics/anthropic-sdk-go/v2#BetaComputerScrollInput">BetaComputerScrollInput</a>
- <a href="https://pkg.go.dev/github.com/anthropics/anthropic-sdk-go/v2">anthropic</a>.<a href="https://pkg.go.dev/github.com/anthropics/anthropic-sdk-go/v2#BetaComputerScrollToolUseBlock">BetaComputerScrollToolUseBlock</a>
- <a href="https://pkg.go.dev/github.com/anthropics/anthropic-sdk-go/v2">anthropic</a>.<a href="https://pkg.go.dev/github.com/anthropics/anthropic-sdk-go/v2#BetaComputerToolUseBlockUnion">BetaComputerToolUseBlockUnion</a>
- <a href="https://pkg.go.dev/github.com/anthropics/anthropic-sdk-go/v2">anthropic</a>.<a href="https://pkg.go.dev/github.com/anthropics/anthropic-sdk-go/v2#BetaComputerToolset20260801">BetaComputerToolset20260801</a>
- <a href="https://pkg.go.dev/github.com/anthropics/anthropic-sdk-go/v2">anthropic</a>.<a href="https://pkg.go.dev/github.com/anthropics/anthropic-sdk-go/v2#BetaComputerToolsetConfigs">BetaComputerToolsetConfigs</a>
- <a href="https://pkg.go.dev/github.com/anthropics/anthropic-sdk-go/v2">anthropic</a>.<a href="https://pkg.go.dev/github.com/anthropics/anthropic-sdk-go/v2#BetaComputerTripleClickConfig">BetaComputerTripleClickConfig</a>
- <a href="https://pkg.go.dev/github.com/anthropics/anthropic-sdk-go/v2">anthropic</a>.<a href="https://pkg.go.dev/github.com/anthropics/anthropic-sdk-go/v2#BetaComputerTripleClickInput">BetaComputerTripleClickInput</a>
- <a href="https://pkg.go.dev/github.com/anthropics/anthropic-sdk-go/v2">anthropic</a>.<a href="https://pkg.go.dev/github.com/anthropics/anthropic-sdk-go/v2#BetaComputerTripleClickToolUseBlock">BetaComputerTripleClickToolUseBlock</a>
- <a href="https://pkg.go.dev/github.com/anthropics/anthropic-sdk-go/v2">anthropic</a>.<a href="https://pkg.go.dev/github.com/anthropics/anthropic-sdk-go/v2#BetaComputerTypeConfig">BetaComputerTypeConfig</a>
- <a href="https://pkg.go.dev/github.com/anthropics/anthropic-sdk-go/v2">anthropic</a>.<a href="https://pkg.go.dev/github.com/anthropics/anthropic-sdk-go/v2#BetaComputerTypeInput">BetaComputerTypeInput</a>
- <a href="https://pkg.go.dev/github.com/anthropics/anthropic-sdk-go/v2">anthropic</a>.<a href="https://pkg.go.dev/github.com/anthropics/anthropic-sdk-go/v2#BetaComputerTypeToolUseBlock">BetaComputerTypeToolUseBlock</a>
- <a href="https://pkg.go.dev/github.com/anthropics/anthropic-sdk-go/v2">anthropic</a>.<a href="https://pkg.go.dev/github.com/anthropics/anthropic-sdk-go/v2#BetaComputerWaitConfig">BetaComputerWaitConfig</a>
- <a href="https://pkg.go.dev/github.com/anthropics/anthropic-sdk-go/v2">anthropic</a>.<a href="https://pkg.go.dev/github.com/anthropics/anthropic-sdk-go/v2#BetaComputerWaitInput">BetaComputerWaitInput</a>
- <a href="https://pkg.go.dev/github.com/anthropics/anthropic-sdk-go/v2">anthropic</a>.<a href="https://pkg.go.dev/github.com/anthropics/anthropic-sdk-go/v2#BetaComputerWaitToolUseBlock">BetaComputerWaitToolUseBlock</a>
- <a href="https://pkg.go.dev/github.com/anthropics/anthropic-sdk-go/v2">anthropic</a>.<a href="https://pkg.go.dev/github.com/anthropics/anthropic-sdk-go/v2#BetaComputerZoomConfig">BetaComputerZoomConfig</a>
- <a href="https://pkg.go.dev/github.com/anthropics/anthropic-sdk-go/v2">anthropic</a>.<a href="https://pkg.go.dev/github.com/anthropics/anthropic-sdk-go/v2#BetaComputerZoomInput">BetaComputerZoomInput</a>
- <a href="https://pkg.go.dev/github.com/anthropics/anthropic-sdk-go/v2">anthropic</a>.<a href="https://pkg.go.dev/github.com/anthropics/anthropic-sdk-go/v2#BetaComputerZoomToolUseBlock">BetaComputerZoomToolUseBlock</a>
- <a href="https://pkg.go.dev/github.com/anthropics/anthropic-sdk-go/v2">anthropic</a>.<a href="https://pkg.go.dev/github.com/anthropics/anthropic-sdk-go/v2#BetaContainer">BetaContainer</a>
- <a href="https://pkg.go.dev/github.com/anthropics/anthropic-sdk-go/v2">anthropic</a>.<a href="https://pkg.go.dev/github.com/anthropics/anthropic-sdk-go/v2#BetaContainerSkill">BetaContainerSkill</a>
- <a href="https://pkg.go.dev/github.com/anthropics/anthropic-sdk-go/v2">anthropic</a>.<a href="https://pkg.go.dev/github.com/anthropics/anthropic-sdk-go/v2#BetaContainerUploadBlock">BetaContainerUploadBlock</a>
- <a href="https://pkg.go.dev/github.com/anthropics/anthropic-sdk-go/v2">anthropic</a>.<a href="https://pkg.go.dev/github.com/anthropics/anthropic-sdk-go/v2#BetaContentBlockUnion">BetaContentBlockUnion</a>
- <a href="https://pkg.go.dev/github.com/anthropics/anthropic-sdk-go/v2">anthropic</a>.<a href="https://pkg.go.dev/github.com/anthropics/anthropic-sdk-go/v2#BetaContextManagementResponse">BetaContextManagementResponse</a>
- <a href="https://pkg.go.dev/github.com/anthropics/anthropic-sdk-go/v2">anthropic</a>.<a href="https://pkg.go.dev/github.com/anthropics/anthropic-sdk-go/v2#BetaCountTokensContextManagementResponse">BetaCountTokensContextManagementResponse</a>
- <a href="https://pkg.go.dev/github.com/anthropics/anthropic-sdk-go/v2">anthropic</a>.<a href="https://pkg.go.dev/github.com/anthropics/anthropic-sdk-go/v2#BetaDiagnostics">BetaDiagnostics</a>
- <a href="https://pkg.go.dev/github.com/anthropics/anthropic-sdk-go/v2">anthropic</a>.<a href="https://pkg.go.dev/github.com/anthropics/anthropic-sdk-go/v2#BetaDirectCaller">BetaDirectCaller</a>
- <a href="https://pkg.go.dev/github.com/anthropics/anthropic-sdk-go/v2">anthropic</a>.<a href="https://pkg.go.dev/github.com/anthropics/anthropic-sdk-go/v2#BetaDocumentBlock">BetaDocumentBlock</a>
- <a href="https://pkg.go.dev/github.com/anthropics/anthropic-sdk-go/v2">anthropic</a>.<a href="https://pkg.go.dev/github.com/anthropics/anthropic-sdk-go/v2#BetaEncryptedCodeExecutionResultBlock">BetaEncryptedCodeExecutionResultBlock</a>
- <a href="https://pkg.go.dev/github.com/anthropics/anthropic-sdk-go/v2">anthropic</a>.<a href="https://pkg.go.dev/github.com/anthropics/anthropic-sdk-go/v2#BetaEndTurnStopDetails">BetaEndTurnStopDetails</a>
- <a href="https://pkg.go.dev/github.com/anthropics/anthropic-sdk-go/v2">anthropic</a>.<a href="https://pkg.go.dev/github.com/anthropics/anthropic-sdk-go/v2#BetaFallbackBlock">BetaFallbackBlock</a>
- <a href="https://pkg.go.dev/github.com/anthropics/anthropic-sdk-go/v2">anthropic</a>.<a href="https://pkg.go.dev/github.com/anthropics/anthropic-sdk-go/v2#BetaFallbackCreditNotApplied">BetaFallbackCreditNotApplied</a>
- <a href="https://pkg.go.dev/github.com/anthropics/anthropic-sdk-go/v2">anthropic</a>.<a href="https://pkg.go.dev/github.com/anthropics/anthropic-sdk-go/v2#BetaFallbackCreditRedeemed">BetaFallbackCreditRedeemed</a>
- <a href="https://pkg.go.dev/github.com/anthropics/anthropic-sdk-go/v2">anthropic</a>.<a href="https://pkg.go.dev/github.com/anthropics/anthropic-sdk-go/v2#BetaFallbackCreditUsage">BetaFallbackCreditUsage</a>
- <a href="https://pkg.go.dev/github.com/anthropics/anthropic-sdk-go/v2">anthropic</a>.<a href="https://pkg.go.dev/github.com/anthropics/anthropic-sdk-go/v2#BetaFallbackInfo">BetaFallbackInfo</a>
- <a href="https://pkg.go.dev/github.com/anthropics/anthropic-sdk-go/v2">anthropic</a>.<a href="https://pkg.go.dev/github.com/anthropics/anthropic-sdk-go/v2#BetaFallbackMessageIterationUsage">BetaFallbackMessageIterationUsage</a>
- <a href="https://pkg.go.dev/github.com/anthropics/anthropic-sdk-go/v2">anthropic</a>.<a href="https://pkg.go.dev/github.com/anthropics/anthropic-sdk-go/v2#BetaFallbackRefusalTrigger">BetaFallbackRefusalTrigger</a>
- <a href="https://pkg.go.dev/github.com/anthropics/anthropic-sdk-go/v2">anthropic</a>.<a href="https://pkg.go.dev/github.com/anthropics/anthropic-sdk-go/v2#BetaIncompleteContentBlockUnion">BetaIncompleteContentBlockUnion</a>
- <a href="https://pkg.go.dev/github.com/anthropics/anthropic-sdk-go/v2">anthropic</a>.<a href="https://pkg.go.dev/github.com/anthropics/anthropic-sdk-go/v2#BetaIncompleteMCPToolUseBlock">BetaIncompleteMCPToolUseBlock</a>
- <a href="https://pkg.go.dev/github.com/anthropics/anthropic-sdk-go/v2">anthropic</a>.<a href="https://pkg.go.dev/github.com/anthropics/anthropic-sdk-go/v2#BetaIncompleteServerToolUseBlock">BetaIncompleteServerToolUseBlock</a>
- <a href="https://pkg.go.dev/github.com/anthropics/anthropic-sdk-go/v2">anthropic</a>.<a href="https://pkg.go.dev/github.com/anthropics/anthropic-sdk-go/v2#BetaIncompleteTextBlock">BetaIncompleteTextBlock</a>
- <a href="https://pkg.go.dev/github.com/anthropics/anthropic-sdk-go/v2">anthropic</a>.<a href="https://pkg.go.dev/github.com/anthropics/anthropic-sdk-go/v2#BetaIncompleteThinkingBlock">BetaIncompleteThinkingBlock</a>
- <a href="https://pkg.go.dev/github.com/anthropics/anthropic-sdk-go/v2">anthropic</a>.<a href="https://pkg.go.dev/github.com/anthropics/anthropic-sdk-go/v2#BetaIncompleteToolUseBlock">BetaIncompleteToolUseBlock</a>
- <a href="https://pkg.go.dev/github.com/anthropics/anthropic-sdk-go/v2">anthropic</a>.<a href="https://pkg.go.dev/github.com/anthropics/anthropic-sdk-go/v2#BetaInputJSONDelta">BetaInputJSONDelta</a>
- <a href="https://pkg.go.dev/github.com/anthropics/anthropic-sdk-go/v2">anthropic</a>.<a href="https://pkg.go.dev/github.com/anthropics/anthropic-sdk-go/v2#BetaInputTransformationUnion">BetaInputTransformationUnion</a>
- <a href="https://pkg.go.dev/github.com/anthropics/anthropic-sdk-go/v2">anthropic</a>.<a href="https://pkg.go.dev/github.com/anthropics/anthropic-sdk-go/v2#BetaIterationsUsage">BetaIterationsUsage</a>
- <a href="https://pkg.go.dev/github.com/anthropics/anthropic-sdk-go/v2">anthropic</a>.<a href="https://pkg.go.dev/github.com/anthropics/anthropic-sdk-go/v2#BetaMaxTokensStopDetails">BetaMaxTokensStopDetails</a>
- <a href="https://pkg.go.dev/github.com/anthropics/anthropic-sdk-go/v2">anthropic</a>.<a href="https://pkg.go.dev/github.com/anthropics/anthropic-sdk-go/v2#BetaMCPTool">BetaMCPTool</a>
- <a href="https://pkg.go.dev/github.com/anthropics/anthropic-sdk-go/v2">anthropic</a>.<a href="https://pkg.go.dev/github.com/anthropics/anthropic-sdk-go/v2#BetaMCPToolConfig">BetaMCPToolConfig</a>
- <a href="https://pkg.go.dev/github.com/anthropics/anthropic-sdk-go/v2">anthropic</a>.<a href="https://pkg.go.dev/github.com/anthropics/anthropic-sdk-go/v2#BetaMCPToolDefaultConfig">BetaMCPToolDefaultConfig</a>
- <a href="https://pkg.go.dev/github.com/anthropics/anthropic-sdk-go/v2">anthropic</a>.<a href="https://pkg.go.dev/github.com/anthropics/anthropic-sdk-go/v2#BetaMCPToolListingBlock">BetaMCPToolListingBlock</a>
- <a href="https://pkg.go.dev/github.com/anthropics/anthropic-sdk-go/v2">anthropic</a>.<a href="https://pkg.go.dev/github.com/anthropics/anthropic-sdk-go/v2#BetaMCPToolParamResp">BetaMCPToolParamResp</a>
- <a href="https://pkg.go.dev/github.com/anthropics/anthropic-sdk-go/v2">anthropic</a>.<a href="https://pkg.go.dev/github.com/anthropics/anthropic-sdk-go/v2#BetaMCPToolResultBlock">BetaMCPToolResultBlock</a>
- <a href="https://pkg.go.dev/github.com/anthropics/anthropic-sdk-go/v2">anthropic</a>.<a href="https://pkg.go.dev/github.com/anthropics/anthropic-sdk-go/v2#BetaMCPToolResultContentUnion">BetaMCPToolResultContentUnion</a>
- <a href="https://pkg.go.dev/github.com/anthropics/anthropic-sdk-go/v2">anthropic</a>.<a href="https://pkg.go.dev/github.com/anthropics/anthropic-sdk-go/v2#BetaMCPToolResultImageBlock">BetaMCPToolResultImageBlock</a>
- <a href="https://pkg.go.dev/github.com/anthropics/anthropic-sdk-go/v2">anthropic</a>.<a href="https://pkg.go.dev/github.com/anthropics/anthropic-sdk-go/v2#BetaMCPToolUseBlock">BetaMCPToolUseBlock</a>
- <a href="https://pkg.go.dev/github.com/anthropics/anthropic-sdk-go/v2">anthropic</a>.<a href="https://pkg.go.dev/github.com/anthropics/anthropic-sdk-go/v2#BetaMCPToolset">BetaMCPToolset</a>
- <a href="https://pkg.go.dev/github.com/anthropics/anthropic-sdk-go/v2">anthropic</a>.<a href="https://pkg.go.dev/github.com/anthropics/anthropic-sdk-go/v2#BetaMemoryTool20250818">BetaMemoryTool20250818</a>
- <a href="https://pkg.go.dev/github.com/anthropics/anthropic-sdk-go/v2">anthropic</a>.<a href="https://pkg.go.dev/github.com/anthropics/anthropic-sdk-go/v2#BetaMemoryTool20250818CommandUnion">BetaMemoryTool20250818CommandUnion</a>
- <a href="https://pkg.go.dev/github.com/anthropics/anthropic-sdk-go/v2">anthropic</a>.<a href="https://pkg.go.dev/github.com/anthropics/anthropic-sdk-go/v2#BetaMemoryTool20250818CreateCommand">BetaMemoryTool20250818CreateCommand</a>
- <a href="https://pkg.go.dev/github.com/anthropics/anthropic-sdk-go/v2">anthropic</a>.<a href="https://pkg.go.dev/github.com/anthropics/anthropic-sdk-go/v2#BetaMemoryTool20250818DeleteCommand">BetaMemoryTool20250818DeleteCommand</a>
- <a href="https://pkg.go.dev/github.com/anthropics/anthropic-sdk-go/v2">anthropic</a>.<a href="https://pkg.go.dev/github.com/anthropics/anthropic-sdk-go/v2#BetaMemoryTool20250818InsertCommand">BetaMemoryTool20250818InsertCommand</a>
- <a href="https://pkg.go.dev/github.com/anthropics/anthropic-sdk-go/v2">anthropic</a>.<a href="https://pkg.go.dev/github.com/anthropics/anthropic-sdk-go/v2#BetaMemoryTool20250818RenameCommand">BetaMemoryTool20250818RenameCommand</a>
- <a href="https://pkg.go.dev/github.com/anthropics/anthropic-sdk-go/v2">anthropic</a>.<a href="https://pkg.go.dev/github.com/anthropics/anthropic-sdk-go/v2#BetaMemoryTool20250818StrReplaceCommand">BetaMemoryTool20250818StrReplaceCommand</a>
- <a href="https://pkg.go.dev/github.com/anthropics/anthropic-sdk-go/v2">anthropic</a>.<a href="https://pkg.go.dev/github.com/anthropics/anthropic-sdk-go/v2#BetaMemoryTool20250818ViewCommand">BetaMemoryTool20250818ViewCommand</a>
- <a href="https://pkg.go.dev/github.com/anthropics/anthropic-sdk-go/v2">anthropic</a>.<a href="https://pkg.go.dev/github.com/anthropics/anthropic-sdk-go/v2#BetaMessage">BetaMessage</a>
- <a href="https://pkg.go.dev/github.com/anthropics/anthropic-sdk-go/v2">anthropic</a>.<a href="https://pkg.go.dev/github.com/anthropics/anthropic-sdk-go/v2#BetaMessageDeltaUsage">BetaMessageDeltaUsage</a>
- <a href="https://pkg.go.dev/github.com/anthropics/anthropic-sdk-go/v2">anthropic</a>.<a href="https://pkg.go.dev/github.com/anthropics/anthropic-sdk-go/v2#BetaMessageIterationUsage">BetaMessageIterationUsage</a>
- <a href="https://pkg.go.dev/github.com/anthropics/anthropic-sdk-go/v2">anthropic</a>.<a href="https://pkg.go.dev/github.com/anthropics/anthropic-sdk-go/v2#BetaMessageTokensCount">BetaMessageTokensCount</a>
- <a href="https://pkg.go.dev/github.com/anthropics/anthropic-sdk-go/v2">anthropic</a>.<a href="https://pkg.go.dev/github.com/anthropics/anthropic-sdk-go/v2#BetaModelContextWindowExceededStopDetails">BetaModelContextWindowExceededStopDetails</a>
- <a href="https://pkg.go.dev/github.com/anthropics/anthropic-sdk-go/v2">anthropic</a>.<a href="https://pkg.go.dev/github.com/anthropics/anthropic-sdk-go/v2#BetaOutputTokensDetails">BetaOutputTokensDetails</a>
- <a href="https://pkg.go.dev/github.com/anthropics/anthropic-sdk-go/v2">anthropic</a>.<a href="https://pkg.go.dev/github.com/anthropics/anthropic-sdk-go/v2#BetaPauseStopDetails">BetaPauseStopDetails</a>
- <a href="https://pkg.go.dev/github.com/anthropics/anthropic-sdk-go/v2">anthropic</a>.<a href="https://pkg.go.dev/github.com/anthropics/anthropic-sdk-go/v2#BetaPlainTextSource">BetaPlainTextSource</a>
- <a href="https://pkg.go.dev/github.com/anthropics/anthropic-sdk-go/v2">anthropic</a>.<a href="https://pkg.go.dev/github.com/anthropics/anthropic-sdk-go/v2#BetaRawContentBlockDeltaUnion">BetaRawContentBlockDeltaUnion</a>
- <a href="https://pkg.go.dev/github.com/anthropics/anthropic-sdk-go/v2">anthropic</a>.<a href="https://pkg.go.dev/github.com/anthropics/anthropic-sdk-go/v2#BetaRawContentBlockDeltaEvent">BetaRawContentBlockDeltaEvent</a>
- <a href="https://pkg.go.dev/github.com/anthropics/anthropic-sdk-go/v2">anthropic</a>.<a href="https://pkg.go.dev/github.com/anthropics/anthropic-sdk-go/v2#BetaRawContentBlockStartEvent">BetaRawContentBlockStartEvent</a>
- <a href="https://pkg.go.dev/github.com/anthropics/anthropic-sdk-go/v2">anthropic</a>.<a href="https://pkg.go.dev/github.com/anthropics/anthropic-sdk-go/v2#BetaRawContentBlockStopEvent">BetaRawContentBlockStopEvent</a>
- <a href="https://pkg.go.dev/github.com/anthropics/anthropic-sdk-go/v2">anthropic</a>.<a href="https://pkg.go.dev/github.com/anthropics/anthropic-sdk-go/v2#BetaRawMessageDeltaEvent">BetaRawMessageDeltaEvent</a>
- <a href="https://pkg.go.dev/github.com/anthropics/anthropic-sdk-go/v2">anthropic</a>.<a href="https://pkg.go.dev/github.com/anthropics/anthropic-sdk-go/v2#BetaRawMessageStartEvent">BetaRawMessageStartEvent</a>
- <a href="https://pkg.go.dev/github.com/anthropics/anthropic-sdk-go/v2">anthropic</a>.<a href="https://pkg.go.dev/github.com/anthropics/anthropic-sdk-go/v2#BetaRawMessageStopEvent">BetaRawMessageStopEvent</a>
- <a href="https://pkg.go.dev/github.com/anthropics/anthropic-sdk-go/v2">anthropic</a>.<a href="https://pkg.go.dev/github.com/anthropics/anthropic-sdk-go/v2#BetaRawMessageStreamEventUnion">BetaRawMessageStreamEventUnion</a>
- <a href="https://pkg.go.dev/github.com/anthropics/anthropic-sdk-go/v2">anthropic</a>.<a href="https://pkg.go.dev/github.com/anthropics/anthropic-sdk-go/v2#BetaRedactedThinkingBlock">BetaRedactedThinkingBlock</a>
- <a href="https://pkg.go.dev/github.com/anthropics/anthropic-sdk-go/v2">anthropic</a>.<a href="https://pkg.go.dev/github.com/anthropics/anthropic-sdk-go/v2#BetaRefusalStopDetails">BetaRefusalStopDetails</a>
- <a href="https://pkg.go.dev/github.com/anthropics/anthropic-sdk-go/v2">anthropic</a>.<a href="https://pkg.go.dev/github.com/anthropics/anthropic-sdk-go/v2#BetaRefusalStopDetailsResumptionUnion">BetaRefusalStopDetailsResumptionUnion</a>
- <a href="https://pkg.go.dev/github.com/anthropics/anthropic-sdk-go/v2">anthropic</a>.<a href="https://pkg.go.dev/github.com/anthropics/anthropic-sdk-go/v2#BetaResponseTool">BetaResponseTool</a>
- <a href="https://pkg.go.dev/github.com/anthropics/anthropic-sdk-go/v2">anthropic</a>.<a href="https://pkg.go.dev/github.com/anthropics/anthropic-sdk-go/v2#BetaResponseToolAdditionBlock">BetaResponseToolAdditionBlock</a>
- <a href="https://pkg.go.dev/github.com/anthropics/anthropic-sdk-go/v2">anthropic</a>.<a href="https://pkg.go.dev/github.com/anthropics/anthropic-sdk-go/v2#BetaResponseToolChangeMCPToolReference">BetaResponseToolChangeMCPToolReference</a>
- <a href="https://pkg.go.dev/github.com/anthropics/anthropic-sdk-go/v2">anthropic</a>.<a href="https://pkg.go.dev/github.com/anthropics/anthropic-sdk-go/v2#BetaResponseToolChangeMCPToolsetReference">BetaResponseToolChangeMCPToolsetReference</a>
- <a href="https://pkg.go.dev/github.com/anthropics/anthropic-sdk-go/v2">anthropic</a>.<a href="https://pkg.go.dev/github.com/anthropics/anthropic-sdk-go/v2#BetaResponseToolChangeToolReference">BetaResponseToolChangeToolReference</a>
- <a href="https://pkg.go.dev/github.com/anthropics/anthropic-sdk-go/v2">anthropic</a>.<a href="https://pkg.go.dev/github.com/anthropics/anthropic-sdk-go/v2#BetaResponseToolInputSchema">BetaResponseToolInputSchema</a>
- <a href="https://pkg.go.dev/github.com/anthropics/anthropic-sdk-go/v2">anthropic</a>.<a href="https://pkg.go.dev/github.com/anthropics/anthropic-sdk-go/v2#BetaResponseToolRemovalBlock">BetaResponseToolRemovalBlock</a>
- <a href="https://pkg.go.dev/github.com/anthropics/anthropic-sdk-go/v2">anthropic</a>.<a href="https://pkg.go.dev/github.com/anthropics/anthropic-sdk-go/v2#BetaResponseToolUnion">BetaResponseToolUnion</a>
- <a href="https://pkg.go.dev/github.com/anthropics/anthropic-sdk-go/v2">anthropic</a>.<a href="https://pkg.go.dev/github.com/anthropics/anthropic-sdk-go/v2#BetaResumptionAvailable">BetaResumptionAvailable</a>
- <a href="https://pkg.go.dev/github.com/anthropics/anthropic-sdk-go/v2">anthropic</a>.<a href="https://pkg.go.dev/github.com/anthropics/anthropic-sdk-go/v2#BetaResumptionAvailableOnOtherModel">BetaResumptionAvailableOnOtherModel</a>
- <a href="https://pkg.go.dev/github.com/anthropics/anthropic-sdk-go/v2">anthropic</a>.<a href="https://pkg.go.dev/github.com/anthropics/anthropic-sdk-go/v2#BetaResumptionRequestChangedErrorDetails">BetaResumptionRequestChangedErrorDetails</a>
- <a href="https://pkg.go.dev/github.com/anthropics/anthropic-sdk-go/v2">anthropic</a>.<a href="https://pkg.go.dev/github.com/anthropics/anthropic-sdk-go/v2#BetaResumptionTokenCheckUnavailableErrorDetails">BetaResumptionTokenCheckUnavailableErrorDetails</a>
- <a href="https://pkg.go.dev/github.com/anthropics/anthropic-sdk-go/v2">anthropic</a>.<a href="https://pkg.go.dev/github.com/anthropics/anthropic-sdk-go/v2#BetaResumptionTokenInvalidErrorDetails">BetaResumptionTokenInvalidErrorDetails</a>
- <a href="https://pkg.go.dev/github.com/anthropics/anthropic-sdk-go/v2">anthropic</a>.<a href="https://pkg.go.dev/github.com/anthropics/anthropic-sdk-go/v2#BetaResumptionTokenRequiredErrorDetails">BetaResumptionTokenRequiredErrorDetails</a>
- <a href="https://pkg.go.dev/github.com/anthropics/anthropic-sdk-go/v2">anthropic</a>.<a href="https://pkg.go.dev/github.com/anthropics/anthropic-sdk-go/v2#BetaResumptionTokenUnusableErrorDetails">BetaResumptionTokenUnusableErrorDetails</a>
- <a href="https://pkg.go.dev/github.com/anthropics/anthropic-sdk-go/v2">anthropic</a>.<a href="https://pkg.go.dev/github.com/anthropics/anthropic-sdk-go/v2#BetaResumptionUnavailable">BetaResumptionUnavailable</a>
- <a href="https://pkg.go.dev/github.com/anthropics/anthropic-sdk-go/v2">anthropic</a>.<a href="https://pkg.go.dev/github.com/anthropics/anthropic-sdk-go/v2#BetaSchemaEnforcementFailedStopDetails">BetaSchemaEnforcementFailedStopDetails</a>
- <a href="https://pkg.go.dev/github.com/anthropics/anthropic-sdk-go/v2">anthropic</a>.<a href="https://pkg.go.dev/github.com/anthropics/anthropic-sdk-go/v2#BetaServerTimeoutStopDetails">BetaServerTimeoutStopDetails</a>
- <a href="https://pkg.go.dev/github.com/anthropics/anthropic-sdk-go/v2">anthropic</a>.<a href="https://pkg.go.dev/github.com/anthropics/anthropic-sdk-go/v2#BetaServerToolCaller">BetaServerToolCaller</a>
- <a href="https://pkg.go.dev/github.com/anthropics/anthropic-sdk-go/v2">anthropic</a>.<a href="https://pkg.go.dev/github.com/anthropics/anthropic-sdk-go/v2#BetaServerToolCaller20260120">BetaServerToolCaller20260120</a>
- <a href="https://pkg.go.dev/github.com/anthropics/anthropic-sdk-go/v2">anthropic</a>.<a href="https://pkg.go.dev/github.com/anthropics/anthropic-sdk-go/v2#BetaServerToolUsage">BetaServerToolUsage</a>
- <a href="https://pkg.go.dev/github.com/anthropics/anthropic-sdk-go/v2">anthropic</a>.<a href="https://pkg.go.dev/github.com/anthropics/anthropic-sdk-go/v2#BetaServerToolUseBlock">BetaServerToolUseBlock</a>
- <a href="https://pkg.go.dev/github.com/anthropics/anthropic-sdk-go/v2">anthropic</a>.<a href="https://pkg.go.dev/github.com/anthropics/anthropic-sdk-go/v2#BetaSignatureDelta">BetaSignatureDelta</a>
- <a href="https://pkg.go.dev/github.com/anthropics/anthropic-sdk-go/v2">anthropic</a>.<a href="https://pkg.go.dev/github.com/anthropics/anthropic-sdk-go/v2#BetaStopDetailsUnion">BetaStopDetailsUnion</a>
- <a href="https://pkg.go.dev/github.com/anthropics/anthropic-sdk-go/v2">anthropic</a>.<a href="https://pkg.go.dev/github.com/anthropics/anthropic-sdk-go/v2#BetaStopDetailsResumptionUnion">BetaStopDetailsResumptionUnion</a>
- <a href="https://pkg.go.dev/github.com/anthropics/anthropic-sdk-go/v2">anthropic</a>.<a href="https://pkg.go.dev/github.com/anthropics/anthropic-sdk-go/v2#BetaStopReason">BetaStopReason</a>
- <a href="https://pkg.go.dev/github.com/anthropics/anthropic-sdk-go/v2">anthropic</a>.<a href="https://pkg.go.dev/github.com/anthropics/anthropic-sdk-go/v2#BetaStopSequenceStopDetails">BetaStopSequenceStopDetails</a>
- <a href="https://pkg.go.dev/github.com/anthropics/anthropic-sdk-go/v2">anthropic</a>.<a href="https://pkg.go.dev/github.com/anthropics/anthropic-sdk-go/v2#BetaTextBlock">BetaTextBlock</a>
- <a href="https://pkg.go.dev/github.com/anthropics/anthropic-sdk-go/v2">anthropic</a>.<a href="https://pkg.go.dev/github.com/anthropics/anthropic-sdk-go/v2#BetaTextCitationUnion">BetaTextCitationUnion</a>
- <a href="https://pkg.go.dev/github.com/anthropics/anthropic-sdk-go/v2">anthropic</a>.<a href="https://pkg.go.dev/github.com/anthropics/anthropic-sdk-go/v2#BetaTextDelta">BetaTextDelta</a>
- <a href="https://pkg.go.dev/github.com/anthropics/anthropic-sdk-go/v2">anthropic</a>.<a href="https://pkg.go.dev/github.com/anthropics/anthropic-sdk-go/v2#BetaTextEditorCodeExecutionCreateResultBlock">BetaTextEditorCodeExecutionCreateResultBlock</a>
- <a href="https://pkg.go.dev/github.com/anthropics/anthropic-sdk-go/v2">anthropic</a>.<a href="https://pkg.go.dev/github.com/anthropics/anthropic-sdk-go/v2#BetaTextEditorCodeExecutionStrReplaceResultBlock">BetaTextEditorCodeExecutionStrReplaceResultBlock</a>
- <a href="https://pkg.go.dev/github.com/anthropics/anthropic-sdk-go/v2">anthropic</a>.<a href="https://pkg.go.dev/github.com/anthropics/anthropic-sdk-go/v2#BetaTextEditorCodeExecutionToolResultBlock">BetaTextEditorCodeExecutionToolResultBlock</a>
- <a href="https://pkg.go.dev/github.com/anthropics/anthropic-sdk-go/v2">anthropic</a>.<a href="https://pkg.go.dev/github.com/anthropics/anthropic-sdk-go/v2#BetaTextEditorCodeExecutionToolResultErrorObject">BetaTextEditorCodeExecutionToolResultErrorObject</a>
- <a href="https://pkg.go.dev/github.com/anthropics/anthropic-sdk-go/v2">anthropic</a>.<a href="https://pkg.go.dev/github.com/anthropics/anthropic-sdk-go/v2#BetaTextEditorCodeExecutionViewResultBlock">BetaTextEditorCodeExecutionViewResultBlock</a>
- <a href="https://pkg.go.dev/github.com/anthropics/anthropic-sdk-go/v2">anthropic</a>.<a href="https://pkg.go.dev/github.com/anthropics/anthropic-sdk-go/v2#BetaThinkingBlock">BetaThinkingBlock</a>
- <a href="https://pkg.go.dev/github.com/anthropics/anthropic-sdk-go/v2">anthropic</a>.<a href="https://pkg.go.dev/github.com/anthropics/anthropic-sdk-go/v2#BetaThinkingDelta">BetaThinkingDelta</a>
- <a href="https://pkg.go.dev/github.com/anthropics/anthropic-sdk-go/v2">anthropic</a>.<a href="https://pkg.go.dev/github.com/anthropics/anthropic-sdk-go/v2#BetaThinkingDroppedInputTransformation">BetaThinkingDroppedInputTransformation</a>
- <a href="https://pkg.go.dev/github.com/anthropics/anthropic-sdk-go/v2">anthropic</a>.<a href="https://pkg.go.dev/github.com/anthropics/anthropic-sdk-go/v2#BetaThinkingMismatchAllowedInputTransformation">BetaThinkingMismatchAllowedInputTransformation</a>
- <a href="https://pkg.go.dev/github.com/anthropics/anthropic-sdk-go/v2">anthropic</a>.<a href="https://pkg.go.dev/github.com/anthropics/anthropic-sdk-go/v2#BetaToolBash20241022">BetaToolBash20241022</a>
- <a href="https://pkg.go.dev/github.com/anthropics/anthropic-sdk-go/v2">anthropic</a>.<a href="https://pkg.go.dev/github.com/anthropics/anthropic-sdk-go/v2#BetaToolBash20250124">BetaToolBash20250124</a>
- <a href="https://pkg.go.dev/github.com/anthropics/anthropic-sdk-go/v2">anthropic</a>.<a href="https://pkg.go.dev/github.com/anthropics/anthropic-sdk-go/v2#BetaToolChangeToolDefinition">BetaToolChangeToolDefinition</a>
- <a href="https://pkg.go.dev/github.com/anthropics/anthropic-sdk-go/v2">anthropic</a>.<a href="https://pkg.go.dev/github.com/anthropics/anthropic-sdk-go/v2#BetaToolComputerUse20241022">BetaToolComputerUse20241022</a>
- <a href="https://pkg.go.dev/github.com/anthropics/anthropic-sdk-go/v2">anthropic</a>.<a href="https://pkg.go.dev/github.com/anthropics/anthropic-sdk-go/v2#BetaToolComputerUse20250124">BetaToolComputerUse20250124</a>
- <a href="https://pkg.go.dev/github.com/anthropics/anthropic-sdk-go/v2">anthropic</a>.<a href="https://pkg.go.dev/github.com/anthropics/anthropic-sdk-go/v2#BetaToolComputerUse20251124">BetaToolComputerUse20251124</a>
- <a href="https://pkg.go.dev/github.com/anthropics/anthropic-sdk-go/v2">anthropic</a>.<a href="https://pkg.go.dev/github.com/anthropics/anthropic-sdk-go/v2#BetaToolReferenceBlock">BetaToolReferenceBlock</a>
- <a href="https://pkg.go.dev/github.com/anthropics/anthropic-sdk-go/v2">anthropic</a>.<a href="https://pkg.go.dev/github.com/anthropics/anthropic-sdk-go/v2#BetaToolSearchToolBm25_20251119">BetaToolSearchToolBm25_20251119</a>
- <a href="https://pkg.go.dev/github.com/anthropics/anthropic-sdk-go/v2">anthropic</a>.<a href="https://pkg.go.dev/github.com/anthropics/anthropic-sdk-go/v2#BetaToolSearchToolRegex20251119">BetaToolSearchToolRegex20251119</a>
- <a href="https://pkg.go.dev/github.com/anthropics/anthropic-sdk-go/v2">anthropic</a>.<a href="https://pkg.go.dev/github.com/anthropics/anthropic-sdk-go/v2#BetaToolSearchToolResultBlock">BetaToolSearchToolResultBlock</a>
- <a href="https://pkg.go.dev/github.com/anthropics/anthropic-sdk-go/v2">anthropic</a>.<a href="https://pkg.go.dev/github.com/anthropics/anthropic-sdk-go/v2#BetaToolSearchToolResultErrorObject">BetaToolSearchToolResultErrorObject</a>
- <a href="https://pkg.go.dev/github.com/anthropics/anthropic-sdk-go/v2">anthropic</a>.<a href="https://pkg.go.dev/github.com/anthropics/anthropic-sdk-go/v2#BetaToolSearchToolSearchResultBlock">BetaToolSearchToolSearchResultBlock</a>
- <a href="https://pkg.go.dev/github.com/anthropics/anthropic-sdk-go/v2">anthropic</a>.<a href="https://pkg.go.dev/github.com/anthropics/anthropic-sdk-go/v2#BetaToolTextEditor20241022">BetaToolTextEditor20241022</a>
- <a href="https://pkg.go.dev/github.com/anthropics/anthropic-sdk-go/v2">anthropic</a>.<a href="https://pkg.go.dev/github.com/anthropics/anthropic-sdk-go/v2#BetaToolTextEditor20250124">BetaToolTextEditor20250124</a>
- <a href="https://pkg.go.dev/github.com/anthropics/anthropic-sdk-go/v2">anthropic</a>.<a href="https://pkg.go.dev/github.com/anthropics/anthropic-sdk-go/v2#BetaToolTextEditor20250429">BetaToolTextEditor20250429</a>
- <a href="https://pkg.go.dev/github.com/anthropics/anthropic-sdk-go/v2">anthropic</a>.<a href="https://pkg.go.dev/github.com/anthropics/anthropic-sdk-go/v2#BetaToolTextEditor20250728">BetaToolTextEditor20250728</a>
- <a href="https://pkg.go.dev/github.com/anthropics/anthropic-sdk-go/v2">anthropic</a>.<a href="https://pkg.go.dev/github.com/anthropics/anthropic-sdk-go/v2#BetaToolUseBlock">BetaToolUseBlock</a>
- <a href="https://pkg.go.dev/github.com/anthropics/anthropic-sdk-go/v2">anthropic</a>.<a href="https://pkg.go.dev/github.com/anthropics/anthropic-sdk-go/v2#BetaToolUseCallerUnion">BetaToolUseCallerUnion</a>
- <a href="https://pkg.go.dev/github.com/anthropics/anthropic-sdk-go/v2">anthropic</a>.<a href="https://pkg.go.dev/github.com/anthropics/anthropic-sdk-go/v2#BetaToolUseStopDetails">BetaToolUseStopDetails</a>
- <a href="https://pkg.go.dev/github.com/anthropics/anthropic-sdk-go/v2">anthropic</a>.<a href="https://pkg.go.dev/github.com/anthropics/anthropic-sdk-go/v2#BetaToolsetToolUseBlockUnion">BetaToolsetToolUseBlockUnion</a>
- <a href="https://pkg.go.dev/github.com/anthropics/anthropic-sdk-go/v2">anthropic</a>.<a href="https://pkg.go.dev/github.com/anthropics/anthropic-sdk-go/v2#BetaUsage">BetaUsage</a>
- <a href="https://pkg.go.dev/github.com/anthropics/anthropic-sdk-go/v2">anthropic</a>.<a href="https://pkg.go.dev/github.com/anthropics/anthropic-sdk-go/v2#BetaUserLocation">BetaUserLocation</a>
- <a href="https://pkg.go.dev/github.com/anthropics/anthropic-sdk-go/v2">anthropic</a>.<a href="https://pkg.go.dev/github.com/anthropics/anthropic-sdk-go/v2#BetaWaitTool20261101">BetaWaitTool20261101</a>
- <a href="https://pkg.go.dev/github.com/anthropics/anthropic-sdk-go/v2">anthropic</a>.<a href="https://pkg.go.dev/github.com/anthropics/anthropic-sdk-go/v2#BetaWebFetchBlock">BetaWebFetchBlock</a>
- <a href="https://pkg.go.dev/github.com/anthropics/anthropic-sdk-go/v2">anthropic</a>.<a href="https://pkg.go.dev/github.com/anthropics/anthropic-sdk-go/v2#BetaWebFetchTool20250910">BetaWebFetchTool20250910</a>
- <a href="https://pkg.go.dev/github.com/anthropics/anthropic-sdk-go/v2">anthropic</a>.<a href="https://pkg.go.dev/github.com/anthropics/anthropic-sdk-go/v2#BetaWebFetchTool20260209">BetaWebFetchTool20260209</a>
- <a href="https://pkg.go.dev/github.com/anthropics/anthropic-sdk-go/v2">anthropic</a>.<a href="https://pkg.go.dev/github.com/anthropics/anthropic-sdk-go/v2#BetaWebFetchTool20260309">BetaWebFetchTool20260309</a>
- <a href="https://pkg.go.dev/github.com/anthropics/anthropic-sdk-go/v2">anthropic</a>.<a href="https://pkg.go.dev/github.com/anthropics/anthropic-sdk-go/v2#BetaWebFetchTool20260318">BetaWebFetchTool20260318</a>
- <a href="https://pkg.go.dev/github.com/anthropics/anthropic-sdk-go/v2">anthropic</a>.<a href="https://pkg.go.dev/github.com/anthropics/anthropic-sdk-go/v2#BetaWebFetchToolResultBlock">BetaWebFetchToolResultBlock</a>
- <a href="https://pkg.go.dev/github.com/anthropics/anthropic-sdk-go/v2">anthropic</a>.<a href="https://pkg.go.dev/github.com/anthropics/anthropic-sdk-go/v2#BetaWebFetchToolResultErrorBlock">BetaWebFetchToolResultErrorBlock</a>
- <a href="https://pkg.go.dev/github.com/anthropics/anthropic-sdk-go/v2">anthropic</a>.<a href="https://pkg.go.dev/github.com/anthropics/anthropic-sdk-go/v2#BetaWebFetchToolResultErrorCode">BetaWebFetchToolResultErrorCode</a>
- <a href="https://pkg.go.dev/github.com/anthropics/anthropic-sdk-go/v2">anthropic</a>.<a href="https://pkg.go.dev/github.com/anthropics/anthropic-sdk-go/v2#BetaWebFetchURLSourceAll">BetaWebFetchURLSourceAll</a>
- <a href="https://pkg.go.dev/github.com/anthropics/anthropic-sdk-go/v2">anthropic</a>.<a href="https://pkg.go.dev/github.com/anthropics/anthropic-sdk-go/v2#BetaWebFetchURLSourceExcept">BetaWebFetchURLSourceExcept</a>
- <a href="https://pkg.go.dev/github.com/anthropics/anthropic-sdk-go/v2">anthropic</a>.<a href="https://pkg.go.dev/github.com/anthropics/anthropic-sdk-go/v2#BetaWebFetchURLSourceNone">BetaWebFetchURLSourceNone</a>
- <a href="https://pkg.go.dev/github.com/anthropics/anthropic-sdk-go/v2">anthropic</a>.<a href="https://pkg.go.dev/github.com/anthropics/anthropic-sdk-go/v2#BetaWebFetchURLSourceOnly">BetaWebFetchURLSourceOnly</a>
- <a href="https://pkg.go.dev/github.com/anthropics/anthropic-sdk-go/v2">anthropic</a>.<a href="https://pkg.go.dev/github.com/anthropics/anthropic-sdk-go/v2#BetaWebFetchURLSourceToolReference">BetaWebFetchURLSourceToolReference</a>
- <a href="https://pkg.go.dev/github.com/anthropics/anthropic-sdk-go/v2">anthropic</a>.<a href="https://pkg.go.dev/github.com/anthropics/anthropic-sdk-go/v2#BetaWebFetchURLSources">BetaWebFetchURLSources</a>
- <a href="https://pkg.go.dev/github.com/anthropics/anthropic-sdk-go/v2">anthropic</a>.<a href="https://pkg.go.dev/github.com/anthropics/anthropic-sdk-go/v2#BetaWebSearchResultBlock">BetaWebSearchResultBlock</a>
- <a href="https://pkg.go.dev/github.com/anthropics/anthropic-sdk-go/v2">anthropic</a>.<a href="https://pkg.go.dev/github.com/anthropics/anthropic-sdk-go/v2#BetaWebSearchTool20250305">BetaWebSearchTool20250305</a>
- <a href="https://pkg.go.dev/github.com/anthropics/anthropic-sdk-go/v2">anthropic</a>.<a href="https://pkg.go.dev/github.com/anthropics/anthropic-sdk-go/v2#BetaWebSearchTool20260209">BetaWebSearchTool20260209</a>
- <a href="https://pkg.go.dev/github.com/anthropics/anthropic-sdk-go/v2">anthropic</a>.<a href="https://pkg.go.dev/github.com/anthropics/anthropic-sdk-go/v2#BetaWebSearchTool20260318">BetaWebSearchTool20260318</a>
- <a href="https://pkg.go.dev/github.com/anthropics/anthropic-sdk-go/v2">anthropic</a>.<a href="https://pkg.go.dev/github.com/anthropics/anthropic-sdk-go/v2#BetaWebSearchToolResultBlock">BetaWebSearchToolResultBlock</a>
- <a href="https://pkg.go.dev/github.com/anthropics/anthropic-sdk-go/v2">anthropic</a>.<a href="https://pkg.go.dev/github.com/anthropics/anthropic-sdk-go/v2#BetaWebSearchToolResultBlockContentUnion">BetaWebSearchToolResultBlockContentUnion</a>
- <a href="https://pkg.go.dev/github.com/anthropics/anthropic-sdk-go/v2">anthropic</a>.<a href="https://pkg.go.dev/github.com/anthropics/anthropic-sdk-go/v2#BetaWebSearchToolResultErrorCode">BetaWebSearchToolResultErrorCode</a>
- <a href="https://pkg.go.dev/github.com/anthropics/anthropic-sdk-go/v2">anthropic</a>.<a href="https://pkg.go.dev/github.com/anthropics/anthropic-sdk-go/v2#BetaWebSearchToolResultErrorObject">BetaWebSearchToolResultErrorObject</a>

Methods:

- <code title="post /v1/messages">client.Beta.Messages.<a href="https://pkg.go.dev/github.com/anthropics/anthropic-sdk-go/v2#BetaMessageService.New">New</a>(ctx <a href="https://pkg.go.dev/context">context</a>.<a href="https://pkg.go.dev/context#Context">Context</a>, params <a href="https://pkg.go.dev/github.com/anthropics/anthropic-sdk-go/v2">anthropic</a>.<a href="https://pkg.go.dev/github.com/anthropics/anthropic-sdk-go/v2#BetaMessageNewParams">BetaMessageNewParams</a>) (\*<a href="https://pkg.go.dev/github.com/anthropics/anthropic-sdk-go/v2">anthropic</a>.<a href="https://pkg.go.dev/github.com/anthropics/anthropic-sdk-go/v2#BetaMessage">BetaMessage</a>, <a href="https://pkg.go.dev/builtin#error">error</a>)</code>
- <code title="post /v1/messages/count_tokens">client.Beta.Messages.<a href="https://pkg.go.dev/github.com/anthropics/anthropic-sdk-go/v2#BetaMessageService.CountTokens">CountTokens</a>(ctx <a href="https://pkg.go.dev/context">context</a>.<a href="https://pkg.go.dev/context#Context">Context</a>, params <a href="https://pkg.go.dev/github.com/anthropics/anthropic-sdk-go/v2">anthropic</a>.<a href="https://pkg.go.dev/github.com/anthropics/anthropic-sdk-go/v2#BetaMessageCountTokensParams">BetaMessageCountTokensParams</a>) (\*<a href="https://pkg.go.dev/github.com/anthropics/anthropic-sdk-go/v2">anthropic</a>.<a href="https://pkg.go.dev/github.com/anthropics/anthropic-sdk-go/v2#BetaMessageTokensCount">BetaMessageTokensCount</a>, <a href="https://pkg.go.dev/builtin#error">error</a>)</code>
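
The two methods above can be combined to check a prompt's size with `CountTokens` before sending it with `New`. The following is a minimal sketch of that pattern, not the SDK's implementation. It mirrors only the method shapes listed here. The local types, their fields, the `sendWithinBudget` helper, and the word-counting fake are hypothetical stand-ins for the real `Beta*` types and service.

```go
package main

import (
	"context"
	"fmt"
	"strings"
)

// Hypothetical stand-ins for the SDK's params and response types.
// The field names are assumptions chosen for illustration.
type countParams struct{ Prompt string }
type newParams struct{ Prompt string }
type tokensCount struct{ InputTokens int64 }
type message struct{ Text string }

// messageService mirrors the shape of CountTokens and New.
type messageService interface {
	CountTokens(ctx context.Context, params countParams) (*tokensCount, error)
	New(ctx context.Context, params newParams) (*message, error)
}

// sendWithinBudget (hypothetical helper) calls New only when the
// counted input tokens do not exceed budget.
func sendWithinBudget(ctx context.Context, svc messageService, prompt string, budget int64) (*message, error) {
	count, err := svc.CountTokens(ctx, countParams{Prompt: prompt})
	if err != nil {
		return nil, fmt.Errorf("count tokens: %w", err)
	}
	if count.InputTokens > budget {
		return nil, fmt.Errorf("prompt needs %d tokens, budget is %d", count.InputTokens, budget)
	}
	return svc.New(ctx, newParams{Prompt: prompt})
}

// fakeService is an offline stand-in that treats each word as one token.
type fakeService struct{}

func (fakeService) CountTokens(_ context.Context, p countParams) (*tokensCount, error) {
	return &tokensCount{InputTokens: int64(len(strings.Fields(p.Prompt)))}, nil
}

func (fakeService) New(_ context.Context, p newParams) (*message, error) {
	return &message{Text: "echo: " + p.Prompt}, nil
}

func main() {
	msg, err := sendWithinBudget(context.Background(), fakeService{}, "hello there", 5)
	if err != nil {
		fmt.Println("error:", err)
		return
	}
	fmt.Println(msg.Text) // prints "echo: hello there"
}
```

Depending on a small interface rather than the concrete client keeps the budget check testable without network access.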

### Batches

Response Types:

- <a href="https://pkg.go.dev/github.com/anthropics/anthropic-sdk-go/v2">anthropic</a>.<a href="https://pkg.go.dev/github.com/anthropics/anthropic-sdk-go/v2#BetaDeletedMessageBatch">BetaDeletedMessageBatch</a>
- <a href="https://pkg.go.dev/github.com/anthropics/anthropic-sdk-go/v2">anthropic</a>.<a href="https://pkg.go.dev/github.com/anthropics/anthropic-sdk-go/v2#BetaMessageBatch">BetaMessageBatch</a>
- <a href="https://pkg.go.dev/github.com/anthropics/anthropic-sdk-go/v2">anthropic</a>.<a href="https://pkg.go.dev/github.com/anthropics/anthropic-sdk-go/v2#BetaMessageBatchCanceledResult">BetaMessageBatchCanceledResult</a>
- <a href="https://pkg.go.dev/github.com/anthropics/anthropic-sdk-go/v2">anthropic</a>.<a href="https://pkg.go.dev/github.com/anthropics/anthropic-sdk-go/v2#BetaMessageBatchErroredResult">BetaMessageBatchErroredResult</a>
- <a href="https://pkg.go.dev/github.com/anthropics/anthropic-sdk-go/v2">anthropic</a>.<a href="https://pkg.go.dev/github.com/anthropics/anthropic-sdk-go/v2#BetaMessageBatchExpiredResult">BetaMessageBatchExpiredResult</a>
- <a href="https://pkg.go.dev/github.com/anthropics/anthropic-sdk-go/v2">anthropic</a>.<a href="https://pkg.go.dev/github.com/anthropics/anthropic-sdk-go/v2#BetaMessageBatchIndividualResponse">BetaMessageBatchIndividualResponse</a>
- <a href="https://pkg.go.dev/github.com/anthropics/anthropic-sdk-go/v2">anthropic</a>.<a href="https://pkg.go.dev/github.com/anthropics/anthropic-sdk-go/v2#BetaMessageBatchRequestCounts">BetaMessageBatchRequestCounts</a>
- <a href="https://pkg.go.dev/github.com/anthropics/anthropic-sdk-go/v2">anthropic</a>.<a href="https://pkg.go.dev/github.com/anthropics/anthropic-sdk-go/v2#BetaMessageBatchResultUnion">BetaMessageBatchResultUnion</a>
- <a href="https://pkg.go.dev/github.com/anthropics/anthropic-sdk-go/v2">anthropic</a>.<a href="https://pkg.go.dev/github.com/anthropics/anthropic-sdk-go/v2#BetaMessageBatchSucceededResult">BetaMessageBatchSucceededResult</a>

Methods:

- <code title="post /v1/messages/batches">client.Beta.Messages.Batches.<a href="https://pkg.go.dev/github.com/anthropics/anthropic-sdk-go/v2#BetaMessageBatchService.New">New</a>(ctx <a href="https://pkg.go.dev/context">context</a>.<a href="https://pkg.go.dev/context#Context">Context</a>, params <a href="https://pkg.go.dev/github.com/anthropics/anthropic-sdk-go/v2">anthropic</a>.<a href="https://pkg.go.dev/github.com/anthropics/anthropic-sdk-go/v2#BetaMessageBatchNewParams">BetaMessageBatchNewParams</a>) (\*<a href="https://pkg.go.dev/github.com/anthropics/anthropic-sdk-go/v2">anthropic</a>.<a href="https://pkg.go.dev/github.com/anthropics/anthropic-sdk-go/v2#BetaMessageBatch">BetaMessageBatch</a>, <a href="https://pkg.go.dev/builtin#error">error</a>)</code>
- <code title="get /v1/messages/batches/{message_batch_id}">client.Beta.Messages.Batches.<a href="https://pkg.go.dev/github.com/anthropics/anthropic-sdk-go/v2#BetaMessageBatchService.Get">Get</a>(ctx <a href="https://pkg.go.dev/context">context</a>.<a href="https://pkg.go.dev/context#Context">Context</a>, messageBatchID <a href="https://pkg.go.dev/builtin#string">string</a>, query <a href="https://pkg.go.dev/github.com/anthropics/anthropic-sdk-go/v2">anthropic</a>.<a href="https://pkg.go.dev/github.com/anthropics/anthropic-sdk-go/v2#BetaMessageBatchGetParams">BetaMessageBatchGetParams</a>) (\*<a href="https://pkg.go.dev/github.com/anthropics/anthropic-sdk-go/v2">anthropic</a>.<a href="https://pkg.go.dev/github.com/anthropics/anthropic-sdk-go/v2#BetaMessageBatch">BetaMessageBatch</a>, <a href="https://pkg.go.dev/builtin#error">error</a>)</code>
- <code title="get /v1/messages/batches">client.Beta.Messages.Batches.<a href="https://pkg.go.dev/github.com/anthropics/anthropic-sdk-go/v2#BetaMessageBatchService.List">List</a>(ctx <a href="https://pkg.go.dev/context">context</a>.<a href="https://pkg.go.dev/context#Context">Context</a>, params <a href="https://pkg.go.dev/github.com/anthropics/anthropic-sdk-go/v2">anthropic</a>.<a href="https://pkg.go.dev/github.com/anthropics/anthropic-sdk-go/v2#BetaMessageBatchListParams">BetaMessageBatchListParams</a>) (\*<a href="https://pkg.go.dev/github.com/anthropics/anthropic-sdk-go/v2/packages/pagination">pagination</a>.<a href="https://pkg.go.dev/github.com/anthropics/anthropic-sdk-go/v2/packages/pagination#Page">Page</a>[<a href="https://pkg.go.dev/github.com/anthropics/anthropic-sdk-go/v2">anthropic</a>.<a href="https://pkg.go.dev/github.com/anthropics/anthropic-sdk-go/v2#BetaMessageBatch">BetaMessageBatch</a>], <a href="https://pkg.go.dev/builtin#error">error</a>)</code>
- <code title="delete /v1/messages/batches/{message_batch_id}">client.Beta.Messages.Batches.<a href="https://pkg.go.dev/github.com/anthropics/anthropic-sdk-go/v2#BetaMessageBatchService.Delete">Delete</a>(ctx <a href="https://pkg.go.dev/context">context</a>.<a href="https://pkg.go.dev/context#Context">Context</a>, messageBatchID <a href="https://pkg.go.dev/builtin#string">string</a>, body <a href="https://pkg.go.dev/github.com/anthropics/anthropic-sdk-go/v2">anthropic</a>.<a href="https://pkg.go.dev/github.com/anthropics/anthropic-sdk-go/v2#BetaMessageBatchDeleteParams">BetaMessageBatchDeleteParams</a>) (\*<a href="https://pkg.go.dev/github.com/anthropics/anthropic-sdk-go/v2">anthropic</a>.<a href="https://pkg.go.dev/github.com/anthropics/anthropic-sdk-go/v2#BetaDeletedMessageBatch">BetaDeletedMessageBatch</a>, <a href="https://pkg.go.dev/builtin#error">error</a>)</code>
- <code title="post /v1/messages/batches/{message_batch_id}/cancel">client.Beta.Messages.Batches.<a href="https://pkg.go.dev/github.com/anthropics/anthropic-sdk-go/v2#BetaMessageBatchService.Cancel">Cancel</a>(ctx <a href="https://pkg.go.dev/context">context</a>.<a href="https://pkg.go.dev/context#Context">Context</a>, messageBatchID <a href="https://pkg.go.dev/builtin#string">string</a>, body <a href="https://pkg.go.dev/github.com/anthropics/anthropic-sdk-go/v2">anthropic</a>.<a href="https://pkg.go.dev/github.com/anthropics/anthropic-sdk-go/v2#BetaMessageBatchCancelParams">BetaMessageBatchCancelParams</a>) (\*<a href="https://pkg.go.dev/github.com/anthropics/anthropic-sdk-go/v2">anthropic</a>.<a href="https://pkg.go.dev/github.com/anthropics/anthropic-sdk-go/v2#BetaMessageBatch">BetaMessageBatch</a>, <a href="https://pkg.go.dev/builtin#error">error</a>)</code>
- <code title="get /v1/messages/batches/{message_batch_id}/results">client.Beta.Messages.Batches.<a href="https://pkg.go.dev/github.com/anthropics/anthropic-sdk-go/v2#BetaMessageBatchService.ResultsStreaming">ResultsStreaming</a>(ctx <a href="https://pkg.go.dev/context">context</a>.<a href="https://pkg.go.dev/context#Context">Context</a>, messageBatchID <a href="https://pkg.go.dev/builtin#string">string</a>, query <a href="https://pkg.go.dev/github.com/anthropics/anthropic-sdk-go/v2">anthropic</a>.<a href="https://pkg.go.dev/github.com/anthropics/anthropic-sdk-go/v2#BetaMessageBatchResultsParams">BetaMessageBatchResultsParams</a>) \*<a href="https://pkg.go.dev/github.com/anthropics/anthropic-sdk-go/v2/packages/jsonl">jsonl</a>.<a href="https://pkg.go.dev/github.com/anthropics/anthropic-sdk-go/v2/packages/jsonl#Stream">Stream</a>[<a href="https://pkg.go.dev/github.com/anthropics/anthropic-sdk-go/v2">anthropic</a>.<a href="https://pkg.go.dev/github.com/anthropics/anthropic-sdk-go/v2#BetaMessageBatchIndividualResponse">BetaMessageBatchIndividualResponse</a>]</code>

## Agents

Params Types:

- <a href="https://pkg.go.dev/github.com/anthropics/anthropic-sdk-go/v2">anthropic</a>.<a href="https://pkg.go.dev/github.com/anthropics/anthropic-sdk-go/v2#BetaManagedAgentsAgentToolConfigParamsUnion">BetaManagedAgentsAgentToolConfigParamsUnion</a>
- <a href="https://pkg.go.dev/github.com/anthropics/anthropic-sdk-go/v2">anthropic</a>.<a href="https://pkg.go.dev/github.com/anthropics/anthropic-sdk-go/v2#BetaManagedAgentsAgentToolsetDefaultConfigParams">BetaManagedAgentsAgentToolsetDefaultConfigParams</a>
- <a href="https://pkg.go.dev/github.com/anthropics/anthropic-sdk-go/v2">anthropic</a>.<a href="https://pkg.go.dev/github.com/anthropics/anthropic-sdk-go/v2#BetaManagedAgentsAgentToolset20260401Params">BetaManagedAgentsAgentToolset20260401Params</a>
- <a href="https://pkg.go.dev/github.com/anthropics/anthropic-sdk-go/v2">anthropic</a>.<a href="https://pkg.go.dev/github.com/anthropics/anthropic-sdk-go/v2#BetaManagedAgentsAlwaysAllowPolicyParam">BetaManagedAgentsAlwaysAllowPolicyParam</a>
- <a href="https://pkg.go.dev/github.com/anthropics/anthropic-sdk-go/v2">anthropic</a>.<a href="https://pkg.go.dev/github.com/anthropics/anthropic-sdk-go/v2#BetaManagedAgentsAlwaysAskPolicyParam">BetaManagedAgentsAlwaysAskPolicyParam</a>
- <a href="https://pkg.go.dev/github.com/anthropics/anthropic-sdk-go/v2">anthropic</a>.<a href="https://pkg.go.dev/github.com/anthropics/anthropic-sdk-go/v2#BetaManagedAgentsAnthropicSkillParams">BetaManagedAgentsAnthropicSkillParams</a>
- <a href="https://pkg.go.dev/github.com/anthropics/anthropic-sdk-go/v2">anthropic</a>.<a href="https://pkg.go.dev/github.com/anthropics/anthropic-sdk-go/v2#BetaManagedAgentsAutoPolicyParam">BetaManagedAgentsAutoPolicyParam</a>
- <a href="https://pkg.go.dev/github.com/anthropics/anthropic-sdk-go/v2">anthropic</a>.<a href="https://pkg.go.dev/github.com/anthropics/anthropic-sdk-go/v2#BetaManagedAgentsAWSRoleExecutionIdentityParams">BetaManagedAgentsAWSRoleExecutionIdentityParams</a>
- <a href="https://pkg.go.dev/github.com/anthropics/anthropic-sdk-go/v2">anthropic</a>.<a href="https://pkg.go.dev/github.com/anthropics/anthropic-sdk-go/v2#BetaManagedAgentsBashToolConfigParams">BetaManagedAgentsBashToolConfigParams</a>
- <a href="https://pkg.go.dev/github.com/anthropics/anthropic-sdk-go/v2">anthropic</a>.<a href="https://pkg.go.dev/github.com/anthropics/anthropic-sdk-go/v2#BetaManagedAgentsCustomSkillParams">BetaManagedAgentsCustomSkillParams</a>
- <a href="https://pkg.go.dev/github.com/anthropics/anthropic-sdk-go/v2">anthropic</a>.<a href="https://pkg.go.dev/github.com/anthropics/anthropic-sdk-go/v2#BetaManagedAgentsCustomToolInputSchemaParam">BetaManagedAgentsCustomToolInputSchemaParam</a>
- <a href="https://pkg.go.dev/github.com/anthropics/anthropic-sdk-go/v2">anthropic</a>.<a href="https://pkg.go.dev/github.com/anthropics/anthropic-sdk-go/v2#BetaManagedAgentsCustomToolParams">BetaManagedAgentsCustomToolParams</a>
- <a href="https://pkg.go.dev/github.com/anthropics/anthropic-sdk-go/v2">anthropic</a>.<a href="https://pkg.go.dev/github.com/anthropics/anthropic-sdk-go/v2#BetaManagedAgentsEditToolConfigParams">BetaManagedAgentsEditToolConfigParams</a>
- <a href="https://pkg.go.dev/github.com/anthropics/anthropic-sdk-go/v2">anthropic</a>.<a href="https://pkg.go.dev/github.com/anthropics/anthropic-sdk-go/v2#BetaManagedAgentsEffortHighParam">BetaManagedAgentsEffortHighParam</a>
- <a href="https://pkg.go.dev/github.com/anthropics/anthropic-sdk-go/v2">anthropic</a>.<a href="https://pkg.go.dev/github.com/anthropics/anthropic-sdk-go/v2#BetaManagedAgentsEffortLowParam">BetaManagedAgentsEffortLowParam</a>
- <a href="https://pkg.go.dev/github.com/anthropics/anthropic-sdk-go/v2">anthropic</a>.<a href="https://pkg.go.dev/github.com/anthropics/anthropic-sdk-go/v2#BetaManagedAgentsEffortMaxParam">BetaManagedAgentsEffortMaxParam</a>
- <a href="https://pkg.go.dev/github.com/anthropics/anthropic-sdk-go/v2">anthropic</a>.<a href="https://pkg.go.dev/github.com/anthropics/anthropic-sdk-go/v2#BetaManagedAgentsEffortMediumParam">BetaManagedAgentsEffortMediumParam</a>
- <a href="https://pkg.go.dev/github.com/anthropics/anthropic-sdk-go/v2">anthropic</a>.<a href="https://pkg.go.dev/github.com/anthropics/anthropic-sdk-go/v2#BetaManagedAgentsEffortXhighParam">BetaManagedAgentsEffortXhighParam</a>
- <a href="https://pkg.go.dev/github.com/anthropics/anthropic-sdk-go/v2">anthropic</a>.<a href="https://pkg.go.dev/github.com/anthropics/anthropic-sdk-go/v2#BetaManagedAgentsExecutionIdentityParamsUnion">BetaManagedAgentsExecutionIdentityParamsUnion</a>
- <a href="https://pkg.go.dev/github.com/anthropics/anthropic-sdk-go/v2">anthropic</a>.<a href="https://pkg.go.dev/github.com/anthropics/anthropic-sdk-go/v2#BetaManagedAgentsGlobToolConfigParams">BetaManagedAgentsGlobToolConfigParams</a>
- <a href="https://pkg.go.dev/github.com/anthropics/anthropic-sdk-go/v2">anthropic</a>.<a href="https://pkg.go.dev/github.com/anthropics/anthropic-sdk-go/v2#BetaManagedAgentsGrepToolConfigParams">BetaManagedAgentsGrepToolConfigParams</a>
- <a href="https://pkg.go.dev/github.com/anthropics/anthropic-sdk-go/v2">anthropic</a>.<a href="https://pkg.go.dev/github.com/anthropics/anthropic-sdk-go/v2#BetaManagedAgentsMCPToolConfigParams">BetaManagedAgentsMCPToolConfigParams</a>
- <a href="https://pkg.go.dev/github.com/anthropics/anthropic-sdk-go/v2">anthropic</a>.<a href="https://pkg.go.dev/github.com/anthropics/anthropic-sdk-go/v2#BetaManagedAgentsMCPToolsetDefaultConfigParams">BetaManagedAgentsMCPToolsetDefaultConfigParams</a>
- <a href="https://pkg.go.dev/github.com/anthropics/anthropic-sdk-go/v2">anthropic</a>.<a href="https://pkg.go.dev/github.com/anthropics/anthropic-sdk-go/v2#BetaManagedAgentsMCPToolsetParams">BetaManagedAgentsMCPToolsetParams</a>
- <a href="https://pkg.go.dev/github.com/anthropics/anthropic-sdk-go/v2">anthropic</a>.<a href="https://pkg.go.dev/github.com/anthropics/anthropic-sdk-go/v2#BetaManagedAgentsModel">BetaManagedAgentsModel</a>
- <a href="https://pkg.go.dev/github.com/anthropics/anthropic-sdk-go/v2">anthropic</a>.<a href="https://pkg.go.dev/github.com/anthropics/anthropic-sdk-go/v2#BetaManagedAgentsModelConfigParams">BetaManagedAgentsModelConfigParams</a>
- <a href="https://pkg.go.dev/github.com/anthropics/anthropic-sdk-go/v2">anthropic</a>.<a href="https://pkg.go.dev/github.com/anthropics/anthropic-sdk-go/v2#BetaManagedAgentsMultiagentAdvisorDisabledParams">BetaManagedAgentsMultiagentAdvisorDisabledParams</a>
- <a href="https://pkg.go.dev/github.com/anthropics/anthropic-sdk-go/v2">anthropic</a>.<a href="https://pkg.go.dev/github.com/anthropics/anthropic-sdk-go/v2#BetaManagedAgentsMultiagentAdvisorEnabledParams">BetaManagedAgentsMultiagentAdvisorEnabledParams</a>
- <a href="https://pkg.go.dev/github.com/anthropics/anthropic-sdk-go/v2">anthropic</a>.<a href="https://pkg.go.dev/github.com/anthropics/anthropic-sdk-go/v2#BetaManagedAgentsMultiagentAdvisorParamsUnion">BetaManagedAgentsMultiagentAdvisorParamsUnion</a>
- <a href="https://pkg.go.dev/github.com/anthropics/anthropic-sdk-go/v2">anthropic</a>.<a href="https://pkg.go.dev/github.com/anthropics/anthropic-sdk-go/v2#BetaManagedAgentsMultiagentCoordinatorParams">BetaManagedAgentsMultiagentCoordinatorParams</a>
- <a href="https://pkg.go.dev/github.com/anthropics/anthropic-sdk-go/v2">anthropic</a>.<a href="https://pkg.go.dev/github.com/anthropics/anthropic-sdk-go/v2#BetaManagedAgentsMultiagentInlineAgentsDisabledParams">BetaManagedAgentsMultiagentInlineAgentsDisabledParams</a>
- <a href="https://pkg.go.dev/github.com/anthropics/anthropic-sdk-go/v2">anthropic</a>.<a href="https://pkg.go.dev/github.com/anthropics/anthropic-sdk-go/v2#BetaManagedAgentsMultiagentInlineAgentsEnabledParams">BetaManagedAgentsMultiagentInlineAgentsEnabledParams</a>
- <a href="https://pkg.go.dev/github.com/anthropics/anthropic-sdk-go/v2">anthropic</a>.<a href="https://pkg.go.dev/github.com/anthropics/anthropic-sdk-go/v2#BetaManagedAgentsMultiagentInlineAgentsParamsUnion">BetaManagedAgentsMultiagentInlineAgentsParamsUnion</a>
- <a href="https://pkg.go.dev/github.com/anthropics/anthropic-sdk-go/v2">anthropic</a>.<a href="https://pkg.go.dev/github.com/anthropics/anthropic-sdk-go/v2#BetaManagedAgentsMultiagentPredefinedAgentParamsUnion">BetaManagedAgentsMultiagentPredefinedAgentParamsUnion</a>
- <a href="https://pkg.go.dev/github.com/anthropics/anthropic-sdk-go/v2">anthropic</a>.<a href="https://pkg.go.dev/github.com/anthropics/anthropic-sdk-go/v2#BetaManagedAgentsMultiagentSelfParams">BetaManagedAgentsMultiagentSelfParams</a>
- <a href="https://pkg.go.dev/github.com/anthropics/anthropic-sdk-go/v2">anthropic</a>.<a href="https://pkg.go.dev/github.com/anthropics/anthropic-sdk-go/v2#BetaManagedAgentsMultiagentSubagentsDisabledParams">BetaManagedAgentsMultiagentSubagentsDisabledParams</a>
- <a href="https://pkg.go.dev/github.com/anthropics/anthropic-sdk-go/v2">anthropic</a>.<a href="https://pkg.go.dev/github.com/anthropics/anthropic-sdk-go/v2#BetaManagedAgentsMultiagentSubagentsEnabledParams">BetaManagedAgentsMultiagentSubagentsEnabledParams</a>
- <a href="https://pkg.go.dev/github.com/anthropics/anthropic-sdk-go/v2">anthropic</a>.<a href="https://pkg.go.dev/github.com/anthropics/anthropic-sdk-go/v2#BetaManagedAgentsMultiagentSubagentsParamsUnion">BetaManagedAgentsMultiagentSubagentsParamsUnion</a>
- <a href="https://pkg.go.dev/github.com/anthropics/anthropic-sdk-go/v2">anthropic</a>.<a href="https://pkg.go.dev/github.com/anthropics/anthropic-sdk-go/v2#BetaManagedAgentsMultiagentWorkflowsDisabledParams">BetaManagedAgentsMultiagentWorkflowsDisabledParams</a>
- <a href="https://pkg.go.dev/github.com/anthropics/anthropic-sdk-go/v2">anthropic</a>.<a href="https://pkg.go.dev/github.com/anthropics/anthropic-sdk-go/v2#BetaManagedAgentsMultiagentWorkflowsEnabledParams">BetaManagedAgentsMultiagentWorkflowsEnabledParams</a>
- <a href="https://pkg.go.dev/github.com/anthropics/anthropic-sdk-go/v2">anthropic</a>.<a href="https://pkg.go.dev/github.com/anthropics/anthropic-sdk-go/v2#BetaManagedAgentsMultiagentWorkflowsParamsUnion">BetaManagedAgentsMultiagentWorkflowsParamsUnion</a>
- <a href="https://pkg.go.dev/github.com/anthropics/anthropic-sdk-go/v2">anthropic</a>.<a href="https://pkg.go.dev/github.com/anthropics/anthropic-sdk-go/v2#BetaManagedAgentsMultiagent20261001Params">BetaManagedAgentsMultiagent20261001Params</a>
- <a href="https://pkg.go.dev/github.com/anthropics/anthropic-sdk-go/v2">anthropic</a>.<a href="https://pkg.go.dev/github.com/anthropics/anthropic-sdk-go/v2#BetaManagedAgentsReadToolConfigParams">BetaManagedAgentsReadToolConfigParams</a>
- <a href="https://pkg.go.dev/github.com/anthropics/anthropic-sdk-go/v2">anthropic</a>.<a href="https://pkg.go.dev/github.com/anthropics/anthropic-sdk-go/v2#BetaManagedAgentsServiceAccountExecutionIdentityParams">BetaManagedAgentsServiceAccountExecutionIdentityParams</a>
- <a href="https://pkg.go.dev/github.com/anthropics/anthropic-sdk-go/v2">anthropic</a>.<a href="https://pkg.go.dev/github.com/anthropics/anthropic-sdk-go/v2#BetaManagedAgentsSkillParamsUnion">BetaManagedAgentsSkillParamsUnion</a>
- <a href="https://pkg.go.dev/github.com/anthropics/anthropic-sdk-go/v2">anthropic</a>.<a href="https://pkg.go.dev/github.com/anthropics/anthropic-sdk-go/v2#BetaManagedAgentsURLMCPServerParams">BetaManagedAgentsURLMCPServerParams</a>
- <a href="https://pkg.go.dev/github.com/anthropics/anthropic-sdk-go/v2">anthropic</a>.<a href="https://pkg.go.dev/github.com/anthropics/anthropic-sdk-go/v2#BetaManagedAgentsUserLocationParam">BetaManagedAgentsUserLocationParam</a>
- <a href="https://pkg.go.dev/github.com/anthropics/anthropic-sdk-go/v2">anthropic</a>.<a href="https://pkg.go.dev/github.com/anthropics/anthropic-sdk-go/v2#BetaManagedAgentsWebFetchToolConfigParams">BetaManagedAgentsWebFetchToolConfigParams</a>
- <a href="https://pkg.go.dev/github.com/anthropics/anthropic-sdk-go/v2">anthropic</a>.<a href="https://pkg.go.dev/github.com/anthropics/anthropic-sdk-go/v2#BetaManagedAgentsWebFetchURLSourceAllParam">BetaManagedAgentsWebFetchURLSourceAllParam</a>
- <a href="https://pkg.go.dev/github.com/anthropics/anthropic-sdk-go/v2">anthropic</a>.<a href="https://pkg.go.dev/github.com/anthropics/anthropic-sdk-go/v2#BetaManagedAgentsWebFetchURLSourceExceptParam">BetaManagedAgentsWebFetchURLSourceExceptParam</a>
- <a href="https://pkg.go.dev/github.com/anthropics/anthropic-sdk-go/v2">anthropic</a>.<a href="https://pkg.go.dev/github.com/anthropics/anthropic-sdk-go/v2#BetaManagedAgentsWebFetchURLSourceNoneParam">BetaManagedAgentsWebFetchURLSourceNoneParam</a>
- <a href="https://pkg.go.dev/github.com/anthropics/anthropic-sdk-go/v2">anthropic</a>.<a href="https://pkg.go.dev/github.com/anthropics/anthropic-sdk-go/v2#BetaManagedAgentsWebFetchURLSourceOnlyParam">BetaManagedAgentsWebFetchURLSourceOnlyParam</a>
- <a href="https://pkg.go.dev/github.com/anthropics/anthropic-sdk-go/v2">anthropic</a>.<a href="https://pkg.go.dev/github.com/anthropics/anthropic-sdk-go/v2#BetaManagedAgentsWebFetchURLSourceShorthand">BetaManagedAgentsWebFetchURLSourceShorthand</a>
- <a href="https://pkg.go.dev/github.com/anthropics/anthropic-sdk-go/v2">anthropic</a>.<a href="https://pkg.go.dev/github.com/anthropics/anthropic-sdk-go/v2#BetaManagedAgentsWebFetchURLSourceToolFilterUnionParam">BetaManagedAgentsWebFetchURLSourceToolFilterUnionParam</a>
- <a href="https://pkg.go.dev/github.com/anthropics/anthropic-sdk-go/v2">anthropic</a>.<a href="https://pkg.go.dev/github.com/anthropics/anthropic-sdk-go/v2#BetaManagedAgentsWebFetchURLSourceToolFilterParamsUnion">BetaManagedAgentsWebFetchURLSourceToolFilterParamsUnion</a>
- <a href="https://pkg.go.dev/github.com/anthropics/anthropic-sdk-go/v2">anthropic</a>.<a href="https://pkg.go.dev/github.com/anthropics/anthropic-sdk-go/v2#BetaManagedAgentsWebFetchURLSourceToolReferenceParam">BetaManagedAgentsWebFetchURLSourceToolReferenceParam</a>
- <a href="https://pkg.go.dev/github.com/anthropics/anthropic-sdk-go/v2">anthropic</a>.<a href="https://pkg.go.dev/github.com/anthropics/anthropic-sdk-go/v2#BetaManagedAgentsWebFetchURLSourceUserInputUnionParam">BetaManagedAgentsWebFetchURLSourceUserInputUnionParam</a>
- <a href="https://pkg.go.dev/github.com/anthropics/anthropic-sdk-go/v2">anthropic</a>.<a href="https://pkg.go.dev/github.com/anthropics/anthropic-sdk-go/v2#BetaManagedAgentsWebFetchURLSourceUserInputParamsUnion">BetaManagedAgentsWebFetchURLSourceUserInputParamsUnion</a>
- <a href="https://pkg.go.dev/github.com/anthropics/anthropic-sdk-go/v2">anthropic</a>.<a href="https://pkg.go.dev/github.com/anthropics/anthropic-sdk-go/v2#BetaManagedAgentsWebFetchURLSourcesParams">BetaManagedAgentsWebFetchURLSourcesParams</a>
- <a href="https://pkg.go.dev/github.com/anthropics/anthropic-sdk-go/v2">anthropic</a>.<a href="https://pkg.go.dev/github.com/anthropics/anthropic-sdk-go/v2#BetaManagedAgentsWebSearchToolConfigParams">BetaManagedAgentsWebSearchToolConfigParams</a>
- <a href="https://pkg.go.dev/github.com/anthropics/anthropic-sdk-go/v2">anthropic</a>.<a href="https://pkg.go.dev/github.com/anthropics/anthropic-sdk-go/v2#BetaManagedAgentsWriteToolConfigParams">BetaManagedAgentsWriteToolConfigParams</a>

Response Types:

- <a href="https://pkg.go.dev/github.com/anthropics/anthropic-sdk-go/v2">anthropic</a>.<a href="https://pkg.go.dev/github.com/anthropics/anthropic-sdk-go/v2#BetaManagedAgentsAdvisor">BetaManagedAgentsAdvisor</a>
- <a href="https://pkg.go.dev/github.com/anthropics/anthropic-sdk-go/v2">anthropic</a>.<a href="https://pkg.go.dev/github.com/anthropics/anthropic-sdk-go/v2#BetaManagedAgentsAgent">BetaManagedAgentsAgent</a>
- <a href="https://pkg.go.dev/github.com/anthropics/anthropic-sdk-go/v2">anthropic</a>.<a href="https://pkg.go.dev/github.com/anthropics/anthropic-sdk-go/v2#BetaManagedAgentsAgentReference">BetaManagedAgentsAgentReference</a>
- <a href="https://pkg.go.dev/github.com/anthropics/anthropic-sdk-go/v2">anthropic</a>.<a href="https://pkg.go.dev/github.com/anthropics/anthropic-sdk-go/v2#BetaManagedAgentsAgentToolConfigUnion">BetaManagedAgentsAgentToolConfigUnion</a>
- <a href="https://pkg.go.dev/github.com/anthropics/anthropic-sdk-go/v2">anthropic</a>.<a href="https://pkg.go.dev/github.com/anthropics/anthropic-sdk-go/v2#BetaManagedAgentsAgentToolsetDefaultConfig">BetaManagedAgentsAgentToolsetDefaultConfig</a>
- <a href="https://pkg.go.dev/github.com/anthropics/anthropic-sdk-go/v2">anthropic</a>.<a href="https://pkg.go.dev/github.com/anthropics/anthropic-sdk-go/v2#BetaManagedAgentsAgentToolset20260401">BetaManagedAgentsAgentToolset20260401</a>
- <a href="https://pkg.go.dev/github.com/anthropics/anthropic-sdk-go/v2">anthropic</a>.<a href="https://pkg.go.dev/github.com/anthropics/anthropic-sdk-go/v2#BetaManagedAgentsAgentToolset20260401BashInput">BetaManagedAgentsAgentToolset20260401BashInput</a>
- <a href="https://pkg.go.dev/github.com/anthropics/anthropic-sdk-go/v2">anthropic</a>.<a href="https://pkg.go.dev/github.com/anthropics/anthropic-sdk-go/v2#BetaManagedAgentsAgentToolset20260401EditInput">BetaManagedAgentsAgentToolset20260401EditInput</a>
- <a href="https://pkg.go.dev/github.com/anthropics/anthropic-sdk-go/v2">anthropic</a>.<a href="https://pkg.go.dev/github.com/anthropics/anthropic-sdk-go/v2#BetaManagedAgentsAgentToolset20260401GlobInput">BetaManagedAgentsAgentToolset20260401GlobInput</a>
- <a href="https://pkg.go.dev/github.com/anthropics/anthropic-sdk-go/v2">anthropic</a>.<a href="https://pkg.go.dev/github.com/anthropics/anthropic-sdk-go/v2#BetaManagedAgentsAgentToolset20260401GrepInput">BetaManagedAgentsAgentToolset20260401GrepInput</a>
- <a href="https://pkg.go.dev/github.com/anthropics/anthropic-sdk-go/v2">anthropic</a>.<a href="https://pkg.go.dev/github.com/anthropics/anthropic-sdk-go/v2#BetaManagedAgentsAgentToolset20260401ReadInput">BetaManagedAgentsAgentToolset20260401ReadInput</a>
- <a href="https://pkg.go.dev/github.com/anthropics/anthropic-sdk-go/v2">anthropic</a>.<a href="https://pkg.go.dev/github.com/anthropics/anthropic-sdk-go/v2#BetaManagedAgentsAgentToolset20260401WriteInput">BetaManagedAgentsAgentToolset20260401WriteInput</a>
- <a href="https://pkg.go.dev/github.com/anthropics/anthropic-sdk-go/v2">anthropic</a>.<a href="https://pkg.go.dev/github.com/anthropics/anthropic-sdk-go/v2#BetaManagedAgentsAlwaysAllowPolicy">BetaManagedAgentsAlwaysAllowPolicy</a>
- <a href="https://pkg.go.dev/github.com/anthropics/anthropic-sdk-go/v2">anthropic</a>.<a href="https://pkg.go.dev/github.com/anthropics/anthropic-sdk-go/v2#BetaManagedAgentsAlwaysAskPolicy">BetaManagedAgentsAlwaysAskPolicy</a>
- <a href="https://pkg.go.dev/github.com/anthropics/anthropic-sdk-go/v2">anthropic</a>.<a href="https://pkg.go.dev/github.com/anthropics/anthropic-sdk-go/v2#BetaManagedAgentsAnthropicSkill">BetaManagedAgentsAnthropicSkill</a>
- <a href="https://pkg.go.dev/github.com/anthropics/anthropic-sdk-go/v2">anthropic</a>.<a href="https://pkg.go.dev/github.com/anthropics/anthropic-sdk-go/v2#BetaManagedAgentsAutoPolicy">BetaManagedAgentsAutoPolicy</a>
- <a href="https://pkg.go.dev/github.com/anthropics/anthropic-sdk-go/v2">anthropic</a>.<a href="https://pkg.go.dev/github.com/anthropics/anthropic-sdk-go/v2#BetaManagedAgentsAWSRoleExecutionIdentity">BetaManagedAgentsAWSRoleExecutionIdentity</a>
- <a href="https://pkg.go.dev/github.com/anthropics/anthropic-sdk-go/v2">anthropic</a>.<a href="https://pkg.go.dev/github.com/anthropics/anthropic-sdk-go/v2#BetaManagedAgentsBashToolConfig">BetaManagedAgentsBashToolConfig</a>
- <a href="https://pkg.go.dev/github.com/anthropics/anthropic-sdk-go/v2">anthropic</a>.<a href="https://pkg.go.dev/github.com/anthropics/anthropic-sdk-go/v2#BetaManagedAgentsCustomSkill">BetaManagedAgentsCustomSkill</a>
- <a href="https://pkg.go.dev/github.com/anthropics/anthropic-sdk-go/v2">anthropic</a>.<a href="https://pkg.go.dev/github.com/anthropics/anthropic-sdk-go/v2#BetaManagedAgentsCustomTool">BetaManagedAgentsCustomTool</a>
- <a href="https://pkg.go.dev/github.com/anthropics/anthropic-sdk-go/v2">anthropic</a>.<a href="https://pkg.go.dev/github.com/anthropics/anthropic-sdk-go/v2#BetaManagedAgentsCustomToolInputSchema">BetaManagedAgentsCustomToolInputSchema</a>
- <a href="https://pkg.go.dev/github.com/anthropics/anthropic-sdk-go/v2">anthropic</a>.<a href="https://pkg.go.dev/github.com/anthropics/anthropic-sdk-go/v2#BetaManagedAgentsEditToolConfig">BetaManagedAgentsEditToolConfig</a>
- <a href="https://pkg.go.dev/github.com/anthropics/anthropic-sdk-go/v2">anthropic</a>.<a href="https://pkg.go.dev/github.com/anthropics/anthropic-sdk-go/v2#BetaManagedAgentsEffortHigh">BetaManagedAgentsEffortHigh</a>
- <a href="https://pkg.go.dev/github.com/anthropics/anthropic-sdk-go/v2">anthropic</a>.<a href="https://pkg.go.dev/github.com/anthropics/anthropic-sdk-go/v2#BetaManagedAgentsEffortLow">BetaManagedAgentsEffortLow</a>
- <a href="https://pkg.go.dev/github.com/anthropics/anthropic-sdk-go/v2">anthropic</a>.<a href="https://pkg.go.dev/github.com/anthropics/anthropic-sdk-go/v2#BetaManagedAgentsEffortMax">BetaManagedAgentsEffortMax</a>
- <a href="https://pkg.go.dev/github.com/anthropics/anthropic-sdk-go/v2">anthropic</a>.<a href="https://pkg.go.dev/github.com/anthropics/anthropic-sdk-go/v2#BetaManagedAgentsEffortMedium">BetaManagedAgentsEffortMedium</a>
- <a href="https://pkg.go.dev/github.com/anthropics/anthropic-sdk-go/v2">anthropic</a>.<a href="https://pkg.go.dev/github.com/anthropics/anthropic-sdk-go/v2#BetaManagedAgentsEffortXhigh">BetaManagedAgentsEffortXhigh</a>
- <a href="https://pkg.go.dev/github.com/anthropics/anthropic-sdk-go/v2">anthropic</a>.<a href="https://pkg.go.dev/github.com/anthropics/anthropic-sdk-go/v2#BetaManagedAgentsExecutionIdentityUnion">BetaManagedAgentsExecutionIdentityUnion</a>
- <a href="https://pkg.go.dev/github.com/anthropics/anthropic-sdk-go/v2">anthropic</a>.<a href="https://pkg.go.dev/github.com/anthropics/anthropic-sdk-go/v2#BetaManagedAgentsGlobToolConfig">BetaManagedAgentsGlobToolConfig</a>
- <a href="https://pkg.go.dev/github.com/anthropics/anthropic-sdk-go/v2">anthropic</a>.<a href="https://pkg.go.dev/github.com/anthropics/anthropic-sdk-go/v2#BetaManagedAgentsGrepToolConfig">BetaManagedAgentsGrepToolConfig</a>
- <a href="https://pkg.go.dev/github.com/anthropics/anthropic-sdk-go/v2">anthropic</a>.<a href="https://pkg.go.dev/github.com/anthropics/anthropic-sdk-go/v2#BetaManagedAgentsMCPServerURLDefinition">BetaManagedAgentsMCPServerURLDefinition</a>
- <a href="https://pkg.go.dev/github.com/anthropics/anthropic-sdk-go/v2">anthropic</a>.<a href="https://pkg.go.dev/github.com/anthropics/anthropic-sdk-go/v2#BetaManagedAgentsMCPToolConfig">BetaManagedAgentsMCPToolConfig</a>
- <a href="https://pkg.go.dev/github.com/anthropics/anthropic-sdk-go/v2">anthropic</a>.<a href="https://pkg.go.dev/github.com/anthropics/anthropic-sdk-go/v2#BetaManagedAgentsMCPToolset">BetaManagedAgentsMCPToolset</a>
- <a href="https://pkg.go.dev/github.com/anthropics/anthropic-sdk-go/v2">anthropic</a>.<a href="https://pkg.go.dev/github.com/anthropics/anthropic-sdk-go/v2#BetaManagedAgentsMCPToolsetDefaultConfig">BetaManagedAgentsMCPToolsetDefaultConfig</a>
- <a href="https://pkg.go.dev/github.com/anthropics/anthropic-sdk-go/v2">anthropic</a>.<a href="https://pkg.go.dev/github.com/anthropics/anthropic-sdk-go/v2#BetaManagedAgentsModel">BetaManagedAgentsModel</a>
- <a href="https://pkg.go.dev/github.com/anthropics/anthropic-sdk-go/v2">anthropic</a>.<a href="https://pkg.go.dev/github.com/anthropics/anthropic-sdk-go/v2#BetaManagedAgentsModelConfig">BetaManagedAgentsModelConfig</a>
- <a href="https://pkg.go.dev/github.com/anthropics/anthropic-sdk-go/v2">anthropic</a>.<a href="https://pkg.go.dev/github.com/anthropics/anthropic-sdk-go/v2#BetaManagedAgentsMultiagentAdvisorUnion">BetaManagedAgentsMultiagentAdvisorUnion</a>
- <a href="https://pkg.go.dev/github.com/anthropics/anthropic-sdk-go/v2">anthropic</a>.<a href="https://pkg.go.dev/github.com/anthropics/anthropic-sdk-go/v2#BetaManagedAgentsMultiagentAdvisorDisabled">BetaManagedAgentsMultiagentAdvisorDisabled</a>
- <a href="https://pkg.go.dev/github.com/anthropics/anthropic-sdk-go/v2">anthropic</a>.<a href="https://pkg.go.dev/github.com/anthropics/anthropic-sdk-go/v2#BetaManagedAgentsMultiagentAdvisorEnabled">BetaManagedAgentsMultiagentAdvisorEnabled</a>
- <a href="https://pkg.go.dev/github.com/anthropics/anthropic-sdk-go/v2">anthropic</a>.<a href="https://pkg.go.dev/github.com/anthropics/anthropic-sdk-go/v2#BetaManagedAgentsMultiagentCoordinator">BetaManagedAgentsMultiagentCoordinator</a>
- <a href="https://pkg.go.dev/github.com/anthropics/anthropic-sdk-go/v2">anthropic</a>.<a href="https://pkg.go.dev/github.com/anthropics/anthropic-sdk-go/v2#BetaManagedAgentsMultiagentInlineAgentsUnion">BetaManagedAgentsMultiagentInlineAgentsUnion</a>
- <a href="https://pkg.go.dev/github.com/anthropics/anthropic-sdk-go/v2">anthropic</a>.<a href="https://pkg.go.dev/github.com/anthropics/anthropic-sdk-go/v2#BetaManagedAgentsMultiagentInlineAgentsDisabled">BetaManagedAgentsMultiagentInlineAgentsDisabled</a>
- <a href="https://pkg.go.dev/github.com/anthropics/anthropic-sdk-go/v2">anthropic</a>.<a href="https://pkg.go.dev/github.com/anthropics/anthropic-sdk-go/v2#BetaManagedAgentsMultiagentInlineAgentsEnabled">BetaManagedAgentsMultiagentInlineAgentsEnabled</a>
- <a href="https://pkg.go.dev/github.com/anthropics/anthropic-sdk-go/v2">anthropic</a>.<a href="https://pkg.go.dev/github.com/anthropics/anthropic-sdk-go/v2#BetaManagedAgentsMultiagentSubagentsUnion">BetaManagedAgentsMultiagentSubagentsUnion</a>
- <a href="https://pkg.go.dev/github.com/anthropics/anthropic-sdk-go/v2">anthropic</a>.<a href="https://pkg.go.dev/github.com/anthropics/anthropic-sdk-go/v2#BetaManagedAgentsMultiagentSubagentsDisabled">BetaManagedAgentsMultiagentSubagentsDisabled</a>
- <a href="https://pkg.go.dev/github.com/anthropics/anthropic-sdk-go/v2">anthropic</a>.<a href="https://pkg.go.dev/github.com/anthropics/anthropic-sdk-go/v2#BetaManagedAgentsMultiagentSubagentsEnabled">BetaManagedAgentsMultiagentSubagentsEnabled</a>
- <a href="https://pkg.go.dev/github.com/anthropics/anthropic-sdk-go/v2">anthropic</a>.<a href="https://pkg.go.dev/github.com/anthropics/anthropic-sdk-go/v2#BetaManagedAgentsMultiagentWorkflowsUnion">BetaManagedAgentsMultiagentWorkflowsUnion</a>
- <a href="https://pkg.go.dev/github.com/anthropics/anthropic-sdk-go/v2">anthropic</a>.<a href="https://pkg.go.dev/github.com/anthropics/anthropic-sdk-go/v2#BetaManagedAgentsMultiagentWorkflowsDisabled">BetaManagedAgentsMultiagentWorkflowsDisabled</a>
- <a href="https://pkg.go.dev/github.com/anthropics/anthropic-sdk-go/v2">anthropic</a>.<a href="https://pkg.go.dev/github.com/anthropics/anthropic-sdk-go/v2#BetaManagedAgentsMultiagentWorkflowsEnabled">BetaManagedAgentsMultiagentWorkflowsEnabled</a>
- <a href="https://pkg.go.dev/github.com/anthropics/anthropic-sdk-go/v2">anthropic</a>.<a href="https://pkg.go.dev/github.com/anthropics/anthropic-sdk-go/v2#BetaManagedAgentsMultiagent20261001">BetaManagedAgentsMultiagent20261001</a>
- <a href="https://pkg.go.dev/github.com/anthropics/anthropic-sdk-go/v2">anthropic</a>.<a href="https://pkg.go.dev/github.com/anthropics/anthropic-sdk-go/v2#BetaManagedAgentsReadToolConfig">BetaManagedAgentsReadToolConfig</a>
- <a href="https://pkg.go.dev/github.com/anthropics/anthropic-sdk-go/v2">anthropic</a>.<a href="https://pkg.go.dev/github.com/anthropics/anthropic-sdk-go/v2#BetaManagedAgentsServiceAccountExecutionIdentity">BetaManagedAgentsServiceAccountExecutionIdentity</a>
- <a href="https://pkg.go.dev/github.com/anthropics/anthropic-sdk-go/v2">anthropic</a>.<a href="https://pkg.go.dev/github.com/anthropics/anthropic-sdk-go/v2#BetaManagedAgentsSessionThreadAgent">BetaManagedAgentsSessionThreadAgent</a>
- <a href="https://pkg.go.dev/github.com/anthropics/anthropic-sdk-go/v2">anthropic</a>.<a href="https://pkg.go.dev/github.com/anthropics/anthropic-sdk-go/v2#BetaManagedAgentsUserLocation">BetaManagedAgentsUserLocation</a>
- <a href="https://pkg.go.dev/github.com/anthropics/anthropic-sdk-go/v2">anthropic</a>.<a href="https://pkg.go.dev/github.com/anthropics/anthropic-sdk-go/v2#BetaManagedAgentsWebFetchToolConfig">BetaManagedAgentsWebFetchToolConfig</a>
- <a href="https://pkg.go.dev/github.com/anthropics/anthropic-sdk-go/v2">anthropic</a>.<a href="https://pkg.go.dev/github.com/anthropics/anthropic-sdk-go/v2#BetaManagedAgentsWebFetchURLSourceAll">BetaManagedAgentsWebFetchURLSourceAll</a>
- <a href="https://pkg.go.dev/github.com/anthropics/anthropic-sdk-go/v2">anthropic</a>.<a href="https://pkg.go.dev/github.com/anthropics/anthropic-sdk-go/v2#BetaManagedAgentsWebFetchURLSourceExcept">BetaManagedAgentsWebFetchURLSourceExcept</a>
- <a href="https://pkg.go.dev/github.com/anthropics/anthropic-sdk-go/v2">anthropic</a>.<a href="https://pkg.go.dev/github.com/anthropics/anthropic-sdk-go/v2#BetaManagedAgentsWebFetchURLSourceNone">BetaManagedAgentsWebFetchURLSourceNone</a>
- <a href="https://pkg.go.dev/github.com/anthropics/anthropic-sdk-go/v2">anthropic</a>.<a href="https://pkg.go.dev/github.com/anthropics/anthropic-sdk-go/v2#BetaManagedAgentsWebFetchURLSourceOnly">BetaManagedAgentsWebFetchURLSourceOnly</a>
- <a href="https://pkg.go.dev/github.com/anthropics/anthropic-sdk-go/v2">anthropic</a>.<a href="https://pkg.go.dev/github.com/anthropics/anthropic-sdk-go/v2#BetaManagedAgentsWebFetchURLSourceToolFilterUnion">BetaManagedAgentsWebFetchURLSourceToolFilterUnion</a>
- <a href="https://pkg.go.dev/github.com/anthropics/anthropic-sdk-go/v2">anthropic</a>.<a href="https://pkg.go.dev/github.com/anthropics/anthropic-sdk-go/v2#BetaManagedAgentsWebFetchURLSourceToolReference">BetaManagedAgentsWebFetchURLSourceToolReference</a>
- <a href="https://pkg.go.dev/github.com/anthropics/anthropic-sdk-go/v2">anthropic</a>.<a href="https://pkg.go.dev/github.com/anthropics/anthropic-sdk-go/v2#BetaManagedAgentsWebFetchURLSourceUserInputUnion">BetaManagedAgentsWebFetchURLSourceUserInputUnion</a>
- <a href="https://pkg.go.dev/github.com/anthropics/anthropic-sdk-go/v2">anthropic</a>.<a href="https://pkg.go.dev/github.com/anthropics/anthropic-sdk-go/v2#BetaManagedAgentsWebFetchURLSources">BetaManagedAgentsWebFetchURLSources</a>
- <a href="https://pkg.go.dev/github.com/anthropics/anthropic-sdk-go/v2">anthropic</a>.<a href="https://pkg.go.dev/github.com/anthropics/anthropic-sdk-go/v2#BetaManagedAgentsWebSearchToolConfig">BetaManagedAgentsWebSearchToolConfig</a>
- <a href="https://pkg.go.dev/github.com/anthropics/anthropic-sdk-go/v2">anthropic</a>.<a href="https://pkg.go.dev/github.com/anthropics/anthropic-sdk-go/v2#BetaManagedAgentsWriteToolConfig">BetaManagedAgentsWriteToolConfig</a>

Methods:

- <code title="post /v1/agents">client.Beta.Agents.<a href="https://pkg.go.dev/github.com/anthropics/anthropic-sdk-go/v2#BetaAgentService.New">New</a>(ctx <a href="https://pkg.go.dev/context">context</a>.<a href="https://pkg.go.dev/context#Context">Context</a>, params <a href="https://pkg.go.dev/github.com/anthropics/anthropic-sdk-go/v2">anthropic</a>.<a href="https://pkg.go.dev/github.com/anthropics/anthropic-sdk-go/v2#BetaAgentNewParams">BetaAgentNewParams</a>) (\*<a href="https://pkg.go.dev/github.com/anthropics/anthropic-sdk-go/v2">anthropic</a>.<a href="https://pkg.go.dev/github.com/anthropics/anthropic-sdk-go/v2#BetaManagedAgentsAgent">BetaManagedAgentsAgent</a>, <a href="https://pkg.go.dev/builtin#error">error</a>)</code>
- <code title="get /v1/agents/{agent_id}">client.Beta.Agents.<a href="https://pkg.go.dev/github.com/anthropics/anthropic-sdk-go/v2#BetaAgentService.Get">Get</a>(ctx <a href="https://pkg.go.dev/context">context</a>.<a href="https://pkg.go.dev/context#Context">Context</a>, agentID <a href="https://pkg.go.dev/builtin#string">string</a>, params <a href="https://pkg.go.dev/github.com/anthropics/anthropic-sdk-go/v2">anthropic</a>.<a href="https://pkg.go.dev/github.com/anthropics/anthropic-sdk-go/v2#BetaAgentGetParams">BetaAgentGetParams</a>) (\*<a href="https://pkg.go.dev/github.com/anthropics/anthropic-sdk-go/v2">anthropic</a>.<a href="https://pkg.go.dev/github.com/anthropics/anthropic-sdk-go/v2#BetaManagedAgentsAgent">BetaManagedAgentsAgent</a>, <a href="https://pkg.go.dev/builtin#error">error</a>)</code>
- <code title="post /v1/agents/{agent_id}">client.Beta.Agents.<a href="https://pkg.go.dev/github.com/anthropics/anthropic-sdk-go/v2#BetaAgentService.Update">Update</a>(ctx <a href="https://pkg.go.dev/context">context</a>.<a href="https://pkg.go.dev/context#Context">Context</a>, agentID <a href="https://pkg.go.dev/builtin#string">string</a>, params <a href="https://pkg.go.dev/github.com/anthropics/anthropic-sdk-go/v2">anthropic</a>.<a href="https://pkg.go.dev/github.com/anthropics/anthropic-sdk-go/v2#BetaAgentUpdateParams">BetaAgentUpdateParams</a>) (\*<a href="https://pkg.go.dev/github.com/anthropics/anthropic-sdk-go/v2">anthropic</a>.<a href="https://pkg.go.dev/github.com/anthropics/anthropic-sdk-go/v2#BetaManagedAgentsAgent">BetaManagedAgentsAgent</a>, <a href="https://pkg.go.dev/builtin#error">error</a>)</code>
- <code title="get /v1/agents">client.Beta.Agents.<a href="https://pkg.go.dev/github.com/anthropics/anthropic-sdk-go/v2#BetaAgentService.List">List</a>(ctx <a href="https://pkg.go.dev/context">context</a>.<a href="https://pkg.go.dev/context#Context">Context</a>, params <a href="https://pkg.go.dev/github.com/anthropics/anthropic-sdk-go/v2">anthropic</a>.<a href="https://pkg.go.dev/github.com/anthropics/anthropic-sdk-go/v2#BetaAgentListParams">BetaAgentListParams</a>) (\*<a href="https://pkg.go.dev/github.com/anthropics/anthropic-sdk-go/v2/packages/pagination">pagination</a>.<a href="https://pkg.go.dev/github.com/anthropics/anthropic-sdk-go/v2/packages/pagination#PageCursor">PageCursor</a>[<a href="https://pkg.go.dev/github.com/anthropics/anthropic-sdk-go/v2">anthropic</a>.<a href="https://pkg.go.dev/github.com/anthropics/anthropic-sdk-go/v2#BetaManagedAgentsAgent">BetaManagedAgentsAgent</a>], <a href="https://pkg.go.dev/builtin#error">error</a>)</code>
- <code title="post /v1/agents/{agent_id}/archive">client.Beta.Agents.<a href="https://pkg.go.dev/github.com/anthropics/anthropic-sdk-go/v2#BetaAgentService.Archive">Archive</a>(ctx <a href="https://pkg.go.dev/context">context</a>.<a href="https://pkg.go.dev/context#Context">Context</a>, agentID <a href="https://pkg.go.dev/builtin#string">string</a>, body <a href="https://pkg.go.dev/github.com/anthropics/anthropic-sdk-go/v2">anthropic</a>.<a href="https://pkg.go.dev/github.com/anthropics/anthropic-sdk-go/v2#BetaAgentArchiveParams">BetaAgentArchiveParams</a>) (\*<a href="https://pkg.go.dev/github.com/anthropics/anthropic-sdk-go/v2">anthropic</a>.<a href="https://pkg.go.dev/github.com/anthropics/anthropic-sdk-go/v2#BetaManagedAgentsAgent">BetaManagedAgentsAgent</a>, <a href="https://pkg.go.dev/builtin#error">error</a>)</code>

### Versions

Methods:

- <code title="get /v1/agents/{agent_id}/versions">client.Beta.Agents.Versions.<a href="https://pkg.go.dev/github.com/anthropics/anthropic-sdk-go/v2#BetaAgentVersionService.List">List</a>(ctx <a href="https://pkg.go.dev/context">context</a>.<a href="https://pkg.go.dev/context#Context">Context</a>, agentID <a href="https://pkg.go.dev/builtin#string">string</a>, params <a href="https://pkg.go.dev/github.com/anthropics/anthropic-sdk-go/v2">anthropic</a>.<a href="https://pkg.go.dev/github.com/anthropics/anthropic-sdk-go/v2#BetaAgentVersionListParams">BetaAgentVersionListParams</a>) (\*<a href="https://pkg.go.dev/github.com/anthropics/anthropic-sdk-go/v2/packages/pagination">pagination</a>.<a href="https://pkg.go.dev/github.com/anthropics/anthropic-sdk-go/v2/packages/pagination#PageCursor">PageCursor</a>[<a href="https://pkg.go.dev/github.com/anthropics/anthropic-sdk-go/v2">anthropic</a>.<a href="https://pkg.go.dev/github.com/anthropics/anthropic-sdk-go/v2#BetaManagedAgentsAgent">BetaManagedAgentsAgent</a>], <a href="https://pkg.go.dev/builtin#error">error</a>)</code>

## Environments

Params Types:

- <a href="https://pkg.go.dev/github.com/anthropics/anthropic-sdk-go/v2">anthropic</a>.<a href="https://pkg.go.dev/github.com/anthropics/anthropic-sdk-go/v2#BetaCloudConfigParams">BetaCloudConfigParams</a>
- <a href="https://pkg.go.dev/github.com/anthropics/anthropic-sdk-go/v2">anthropic</a>.<a href="https://pkg.go.dev/github.com/anthropics/anthropic-sdk-go/v2#BetaLimitedNetworkParams">BetaLimitedNetworkParams</a>
- <a href="https://pkg.go.dev/github.com/anthropics/anthropic-sdk-go/v2">anthropic</a>.<a href="https://pkg.go.dev/github.com/anthropics/anthropic-sdk-go/v2#BetaPackagesParams">BetaPackagesParams</a>
- <a href="https://pkg.go.dev/github.com/anthropics/anthropic-sdk-go/v2">anthropic</a>.<a href="https://pkg.go.dev/github.com/anthropics/anthropic-sdk-go/v2#BetaSelfHostedConfigParams">BetaSelfHostedConfigParams</a>
- <a href="https://pkg.go.dev/github.com/anthropics/anthropic-sdk-go/v2">anthropic</a>.<a href="https://pkg.go.dev/github.com/anthropics/anthropic-sdk-go/v2#BetaUnrestrictedNetworkParam">BetaUnrestrictedNetworkParam</a>

Response Types:

- <a href="https://pkg.go.dev/github.com/anthropics/anthropic-sdk-go/v2">anthropic</a>.<a href="https://pkg.go.dev/github.com/anthropics/anthropic-sdk-go/v2#BetaCloudConfig">BetaCloudConfig</a>
- <a href="https://pkg.go.dev/github.com/anthropics/anthropic-sdk-go/v2">anthropic</a>.<a href="https://pkg.go.dev/github.com/anthropics/anthropic-sdk-go/v2#BetaEnvironment">BetaEnvironment</a>
- <a href="https://pkg.go.dev/github.com/anthropics/anthropic-sdk-go/v2">anthropic</a>.<a href="https://pkg.go.dev/github.com/anthropics/anthropic-sdk-go/v2#BetaEnvironmentArchivedErrorDetails">BetaEnvironmentArchivedErrorDetails</a>
- <a href="https://pkg.go.dev/github.com/anthropics/anthropic-sdk-go/v2">anthropic</a>.<a href="https://pkg.go.dev/github.com/anthropics/anthropic-sdk-go/v2#BetaEnvironmentCreateDisabledErrorDetails">BetaEnvironmentCreateDisabledErrorDetails</a>
- <a href="https://pkg.go.dev/github.com/anthropics/anthropic-sdk-go/v2">anthropic</a>.<a href="https://pkg.go.dev/github.com/anthropics/anthropic-sdk-go/v2#BetaEnvironmentDeleteResponse">BetaEnvironmentDeleteResponse</a>
- <a href="https://pkg.go.dev/github.com/anthropics/anthropic-sdk-go/v2">anthropic</a>.<a href="https://pkg.go.dev/github.com/anthropics/anthropic-sdk-go/v2#BetaEnvironmentNotFoundErrorDetails">BetaEnvironmentNotFoundErrorDetails</a>
- <a href="https://pkg.go.dev/github.com/anthropics/anthropic-sdk-go/v2">anthropic</a>.<a href="https://pkg.go.dev/github.com/anthropics/anthropic-sdk-go/v2#BetaEnvironmentUpdateDisabledErrorDetails">BetaEnvironmentUpdateDisabledErrorDetails</a>
- <a href="https://pkg.go.dev/github.com/anthropics/anthropic-sdk-go/v2">anthropic</a>.<a href="https://pkg.go.dev/github.com/anthropics/anthropic-sdk-go/v2#BetaInvalidConfigTypeChangeErrorDetails">BetaInvalidConfigTypeChangeErrorDetails</a>
- <a href="https://pkg.go.dev/github.com/anthropics/anthropic-sdk-go/v2">anthropic</a>.<a href="https://pkg.go.dev/github.com/anthropics/anthropic-sdk-go/v2#BetaInvalidMetadataErrorDetails">BetaInvalidMetadataErrorDetails</a>
- <a href="https://pkg.go.dev/github.com/anthropics/anthropic-sdk-go/v2">anthropic</a>.<a href="https://pkg.go.dev/github.com/anthropics/anthropic-sdk-go/v2#BetaLimitedNetwork">BetaLimitedNetwork</a>
- <a href="https://pkg.go.dev/github.com/anthropics/anthropic-sdk-go/v2">anthropic</a>.<a href="https://pkg.go.dev/github.com/anthropics/anthropic-sdk-go/v2#BetaPackages">BetaPackages</a>
- <a href="https://pkg.go.dev/github.com/anthropics/anthropic-sdk-go/v2">anthropic</a>.<a href="https://pkg.go.dev/github.com/anthropics/anthropic-sdk-go/v2#BetaSelfHostedConfig">BetaSelfHostedConfig</a>
- <a href="https://pkg.go.dev/github.com/anthropics/anthropic-sdk-go/v2">anthropic</a>.<a href="https://pkg.go.dev/github.com/anthropics/anthropic-sdk-go/v2#BetaUnrestrictedNetwork">BetaUnrestrictedNetwork</a>

Methods:

- <code title="post /v1/environments">client.Beta.Environments.<a href="https://pkg.go.dev/github.com/anthropics/anthropic-sdk-go/v2#BetaEnvironmentService.New">New</a>(ctx <a href="https://pkg.go.dev/context">context</a>.<a href="https://pkg.go.dev/context#Context">Context</a>, params <a href="https://pkg.go.dev/github.com/anthropics/anthropic-sdk-go/v2">anthropic</a>.<a href="https://pkg.go.dev/github.com/anthropics/anthropic-sdk-go/v2#BetaEnvironmentNewParams">BetaEnvironmentNewParams</a>) (\*<a href="https://pkg.go.dev/github.com/anthropics/anthropic-sdk-go/v2">anthropic</a>.<a href="https://pkg.go.dev/github.com/anthropics/anthropic-sdk-go/v2#BetaEnvironment">BetaEnvironment</a>, <a href="https://pkg.go.dev/builtin#error">error</a>)</code>
- <code title="get /v1/environments/{environment_id}">client.Beta.Environments.<a href="https://pkg.go.dev/github.com/anthropics/anthropic-sdk-go/v2#BetaEnvironmentService.Get">Get</a>(ctx <a href="https://pkg.go.dev/context">context</a>.<a href="https://pkg.go.dev/context#Context">Context</a>, environmentID <a href="https://pkg.go.dev/builtin#string">string</a>, query <a href="https://pkg.go.dev/github.com/anthropics/anthropic-sdk-go/v2">anthropic</a>.<a href="https://pkg.go.dev/github.com/anthropics/anthropic-sdk-go/v2#BetaEnvironmentGetParams">BetaEnvironmentGetParams</a>) (\*<a href="https://pkg.go.dev/github.com/anthropics/anthropic-sdk-go/v2">anthropic</a>.<a href="https://pkg.go.dev/github.com/anthropics/anthropic-sdk-go/v2#BetaEnvironment">BetaEnvironment</a>, <a href="https://pkg.go.dev/builtin#error">error</a>)</code>
- <code title="post /v1/environments/{environment_id}">client.Beta.Environments.<a href="https://pkg.go.dev/github.com/anthropics/anthropic-sdk-go/v2#BetaEnvironmentService.Update">Update</a>(ctx <a href="https://pkg.go.dev/context">context</a>.<a href="https://pkg.go.dev/context#Context">Context</a>, environmentID <a href="https://pkg.go.dev/builtin#string">string</a>, params <a href="https://pkg.go.dev/github.com/anthropics/anthropic-sdk-go/v2">anthropic</a>.<a href="https://pkg.go.dev/github.com/anthropics/anthropic-sdk-go/v2#BetaEnvironmentUpdateParams">BetaEnvironmentUpdateParams</a>) (\*<a href="https://pkg.go.dev/github.com/anthropics/anthropic-sdk-go/v2">anthropic</a>.<a href="https://pkg.go.dev/github.com/anthropics/anthropic-sdk-go/v2#BetaEnvironment">BetaEnvironment</a>, <a href="https://pkg.go.dev/builtin#error">error</a>)</code>
- <code title="get /v1/environments">client.Beta.Environments.<a href="https://pkg.go.dev/github.com/anthropics/anthropic-sdk-go/v2#BetaEnvironmentService.List">List</a>(ctx <a href="https://pkg.go.dev/context">context</a>.<a href="https://pkg.go.dev/context#Context">Context</a>, params <a href="https://pkg.go.dev/github.com/anthropics/anthropic-sdk-go/v2">anthropic</a>.<a href="https://pkg.go.dev/github.com/anthropics/anthropic-sdk-go/v2#BetaEnvironmentListParams">BetaEnvironmentListParams</a>) (\*<a href="https://pkg.go.dev/github.com/anthropics/anthropic-sdk-go/v2/packages/pagination">pagination</a>.<a href="https://pkg.go.dev/github.com/anthropics/anthropic-sdk-go/v2/packages/pagination#PageCursor">PageCursor</a>[<a href="https://pkg.go.dev/github.com/anthropics/anthropic-sdk-go/v2">anthropic</a>.<a href="https://pkg.go.dev/github.com/anthropics/anthropic-sdk-go/v2#BetaEnvironment">BetaEnvironment</a>], <a href="https://pkg.go.dev/builtin#error">error</a>)</code>
- <code title="delete /v1/environments/{environment_id}">client.Beta.Environments.<a href="https://pkg.go.dev/github.com/anthropics/anthropic-sdk-go/v2#BetaEnvironmentService.Delete">Delete</a>(ctx <a href="https://pkg.go.dev/context">context</a>.<a href="https://pkg.go.dev/context#Context">Context</a>, environmentID <a href="https://pkg.go.dev/builtin#string">string</a>, body <a href="https://pkg.go.dev/github.com/anthropics/anthropic-sdk-go/v2">anthropic</a>.<a href="https://pkg.go.dev/github.com/anthropics/anthropic-sdk-go/v2#BetaEnvironmentDeleteParams">BetaEnvironmentDeleteParams</a>) (\*<a href="https://pkg.go.dev/github.com/anthropics/anthropic-sdk-go/v2">anthropic</a>.<a href="https://pkg.go.dev/github.com/anthropics/anthropic-sdk-go/v2#BetaEnvironmentDeleteResponse">BetaEnvironmentDeleteResponse</a>, <a href="https://pkg.go.dev/builtin#error">error</a>)</code>
- <code title="post /v1/environments/{environment_id}/archive">client.Beta.Environments.<a href="https://pkg.go.dev/github.com/anthropics/anthropic-sdk-go/v2#BetaEnvironmentService.Archive">Archive</a>(ctx <a href="https://pkg.go.dev/context">context</a>.<a href="https://pkg.go.dev/context#Context">Context</a>, environmentID <a href="https://pkg.go.dev/builtin#string">string</a>, body <a href="https://pkg.go.dev/github.com/anthropics/anthropic-sdk-go/v2">anthropic</a>.<a href="https://pkg.go.dev/github.com/anthropics/anthropic-sdk-go/v2#BetaEnvironmentArchiveParams">BetaEnvironmentArchiveParams</a>) (\*<a href="https://pkg.go.dev/github.com/anthropics/anthropic-sdk-go/v2">anthropic</a>.<a href="https://pkg.go.dev/github.com/anthropics/anthropic-sdk-go/v2#BetaEnvironment">BetaEnvironment</a>, <a href="https://pkg.go.dev/builtin#error">error</a>)</code>

### Work

Params Types:

- <a href="https://pkg.go.dev/github.com/anthropics/anthropic-sdk-go/v2">anthropic</a>.<a href="https://pkg.go.dev/github.com/anthropics/anthropic-sdk-go/v2#BetaSelfHostedWorkStopRequestParam">BetaSelfHostedWorkStopRequestParam</a>
- <a href="https://pkg.go.dev/github.com/anthropics/anthropic-sdk-go/v2">anthropic</a>.<a href="https://pkg.go.dev/github.com/anthropics/anthropic-sdk-go/v2#BetaSelfHostedWorkUpdateRequestParam">BetaSelfHostedWorkUpdateRequestParam</a>

Response Types:

- <a href="https://pkg.go.dev/github.com/anthropics/anthropic-sdk-go/v2">anthropic</a>.<a href="https://pkg.go.dev/github.com/anthropics/anthropic-sdk-go/v2#BetaHeartbeatPreconditionFailedErrorDetails">BetaHeartbeatPreconditionFailedErrorDetails</a>
- <a href="https://pkg.go.dev/github.com/anthropics/anthropic-sdk-go/v2">anthropic</a>.<a href="https://pkg.go.dev/github.com/anthropics/anthropic-sdk-go/v2#BetaSelfHostedWork">BetaSelfHostedWork</a>
- <a href="https://pkg.go.dev/github.com/anthropics/anthropic-sdk-go/v2">anthropic</a>.<a href="https://pkg.go.dev/github.com/anthropics/anthropic-sdk-go/v2#BetaSelfHostedWorkHeartbeatResponse">BetaSelfHostedWorkHeartbeatResponse</a>
- <a href="https://pkg.go.dev/github.com/anthropics/anthropic-sdk-go/v2">anthropic</a>.<a href="https://pkg.go.dev/github.com/anthropics/anthropic-sdk-go/v2#BetaSelfHostedWorkListResponse">BetaSelfHostedWorkListResponse</a>
- <a href="https://pkg.go.dev/github.com/anthropics/anthropic-sdk-go/v2">anthropic</a>.<a href="https://pkg.go.dev/github.com/anthropics/anthropic-sdk-go/v2#BetaSelfHostedWorkQueueStats">BetaSelfHostedWorkQueueStats</a>
- <a href="https://pkg.go.dev/github.com/anthropics/anthropic-sdk-go/v2">anthropic</a>.<a href="https://pkg.go.dev/github.com/anthropics/anthropic-sdk-go/v2#BetaSessionWorkData">BetaSessionWorkData</a>
- <a href="https://pkg.go.dev/github.com/anthropics/anthropic-sdk-go/v2">anthropic</a>.<a href="https://pkg.go.dev/github.com/anthropics/anthropic-sdk-go/v2#BetaWorkLeaseState">BetaWorkLeaseState</a>

Methods:

- <code title="get /v1/environments/{environment_id}/work/{work_id}">client.Beta.Environments.Work.<a href="https://pkg.go.dev/github.com/anthropics/anthropic-sdk-go/v2#BetaEnvironmentWorkService.Get">Get</a>(ctx <a href="https://pkg.go.dev/context">context</a>.<a href="https://pkg.go.dev/context#Context">Context</a>, workID <a href="https://pkg.go.dev/builtin#string">string</a>, params <a href="https://pkg.go.dev/github.com/anthropics/anthropic-sdk-go/v2">anthropic</a>.<a href="https://pkg.go.dev/github.com/anthropics/anthropic-sdk-go/v2#BetaEnvironmentWorkGetParams">BetaEnvironmentWorkGetParams</a>) (\*<a href="https://pkg.go.dev/github.com/anthropics/anthropic-sdk-go/v2">anthropic</a>.<a href="https://pkg.go.dev/github.com/anthropics/anthropic-sdk-go/v2#BetaSelfHostedWork">BetaSelfHostedWork</a>, <a href="https://pkg.go.dev/builtin#error">error</a>)</code>
- <code title="post /v1/environments/{environment_id}/work/{work_id}">client.Beta.Environments.Work.<a href="https://pkg.go.dev/github.com/anthropics/anthropic-sdk-go/v2#BetaEnvironmentWorkService.Update">Update</a>(ctx <a href="https://pkg.go.dev/context">context</a>.<a href="https://pkg.go.dev/context#Context">Context</a>, workID <a href="https://pkg.go.dev/builtin#string">string</a>, params <a href="https://pkg.go.dev/github.com/anthropics/anthropic-sdk-go/v2">anthropic</a>.<a href="https://pkg.go.dev/github.com/anthropics/anthropic-sdk-go/v2#BetaEnvironmentWorkUpdateParams">BetaEnvironmentWorkUpdateParams</a>) (\*<a href="https://pkg.go.dev/github.com/anthropics/anthropic-sdk-go/v2">anthropic</a>.<a href="https://pkg.go.dev/github.com/anthropics/anthropic-sdk-go/v2#BetaSelfHostedWork">BetaSelfHostedWork</a>, <a href="https://pkg.go.dev/builtin#error">error</a>)</code>
- <code title="get /v1/environments/{environment_id}/work">client.Beta.Environments.Work.<a href="https://pkg.go.dev/github.com/anthropics/anthropic-sdk-go/v2#BetaEnvironmentWorkService.List">List</a>(ctx <a href="https://pkg.go.dev/context">context</a>.<a href="https://pkg.go.dev/context#Context">Context</a>, environmentID <a href="https://pkg.go.dev/builtin#string">string</a>, params <a href="https://pkg.go.dev/github.com/anthropics/anthropic-sdk-go/v2">anthropic</a>.<a href="https://pkg.go.dev/github.com/anthropics/anthropic-sdk-go/v2#BetaEnvironmentWorkListParams">BetaEnvironmentWorkListParams</a>) (\*<a href="https://pkg.go.dev/github.com/anthropics/anthropic-sdk-go/v2/packages/pagination">pagination</a>.<a href="https://pkg.go.dev/github.com/anthropics/anthropic-sdk-go/v2/packages/pagination#PageCursor">PageCursor</a>[<a href="https://pkg.go.dev/github.com/anthropics/anthropic-sdk-go/v2">anthropic</a>.<a href="https://pkg.go.dev/github.com/anthropics/anthropic-sdk-go/v2#BetaSelfHostedWork">BetaSelfHostedWork</a>], <a href="https://pkg.go.dev/builtin#error">error</a>)</code>
- <code title="post /v1/environments/{environment_id}/work/{work_id}/ack">client.Beta.Environments.Work.<a href="https://pkg.go.dev/github.com/anthropics/anthropic-sdk-go/v2#BetaEnvironmentWorkService.Ack">Ack</a>(ctx <a href="https://pkg.go.dev/context">context</a>.<a href="https://pkg.go.dev/context#Context">Context</a>, workID <a href="https://pkg.go.dev/builtin#string">string</a>, params <a href="https://pkg.go.dev/github.com/anthropics/anthropic-sdk-go/v2">anthropic</a>.<a href="https://pkg.go.dev/github.com/anthropics/anthropic-sdk-go/v2#BetaEnvironmentWorkAckParams">BetaEnvironmentWorkAckParams</a>) (\*<a href="https://pkg.go.dev/github.com/anthropics/anthropic-sdk-go/v2">anthropic</a>.<a href="https://pkg.go.dev/github.com/anthropics/anthropic-sdk-go/v2#BetaSelfHostedWork">BetaSelfHostedWork</a>, <a href="https://pkg.go.dev/builtin#error">error</a>)</code>
- <code title="post /v1/environments/{environment_id}/work/{work_id}/heartbeat">client.Beta.Environments.Work.<a href="https://pkg.go.dev/github.com/anthropics/anthropic-sdk-go/v2#BetaEnvironmentWorkService.Heartbeat">Heartbeat</a>(ctx <a href="https://pkg.go.dev/context">context</a>.<a href="https://pkg.go.dev/context#Context">Context</a>, workID <a href="https://pkg.go.dev/builtin#string">string</a>, params <a href="https://pkg.go.dev/github.com/anthropics/anthropic-sdk-go/v2">anthropic</a>.<a href="https://pkg.go.dev/github.com/anthropics/anthropic-sdk-go/v2#BetaEnvironmentWorkHeartbeatParams">BetaEnvironmentWorkHeartbeatParams</a>) (\*<a href="https://pkg.go.dev/github.com/anthropics/anthropic-sdk-go/v2">anthropic</a>.<a href="https://pkg.go.dev/github.com/anthropics/anthropic-sdk-go/v2#BetaSelfHostedWorkHeartbeatResponse">BetaSelfHostedWorkHeartbeatResponse</a>, <a href="https://pkg.go.dev/builtin#error">error</a>)</code>
- <code title="get /v1/environments/{environment_id}/work/poll">client.Beta.Environments.Work.<a href="https://pkg.go.dev/github.com/anthropics/anthropic-sdk-go/v2#BetaEnvironmentWorkService.Poll">Poll</a>(ctx <a href="https://pkg.go.dev/context">context</a>.<a href="https://pkg.go.dev/context#Context">Context</a>, environmentID <a href="https://pkg.go.dev/builtin#string">string</a>, params <a href="https://pkg.go.dev/github.com/anthropics/anthropic-sdk-go/v2">anthropic</a>.<a href="https://pkg.go.dev/github.com/anthropics/anthropic-sdk-go/v2#BetaEnvironmentWorkPollParams">BetaEnvironmentWorkPollParams</a>) (\*<a href="https://pkg.go.dev/github.com/anthropics/anthropic-sdk-go/v2">anthropic</a>.<a href="https://pkg.go.dev/github.com/anthropics/anthropic-sdk-go/v2#BetaSelfHostedWork">BetaSelfHostedWork</a>, <a href="https://pkg.go.dev/builtin#error">error</a>)</code>
- <code title="get /v1/environments/{environment_id}/work/stats">client.Beta.Environments.Work.<a href="https://pkg.go.dev/github.com/anthropics/anthropic-sdk-go/v2#BetaEnvironmentWorkService.Stats">Stats</a>(ctx <a href="https://pkg.go.dev/context">context</a>.<a href="https://pkg.go.dev/context#Context">Context</a>, environmentID <a href="https://pkg.go.dev/builtin#string">string</a>, query <a href="https://pkg.go.dev/github.com/anthropics/anthropic-sdk-go/v2">anthropic</a>.<a href="https://pkg.go.dev/github.com/anthropics/anthropic-sdk-go/v2#BetaEnvironmentWorkStatsParams">BetaEnvironmentWorkStatsParams</a>) (\*<a href="https://pkg.go.dev/github.com/anthropics/anthropic-sdk-go/v2">anthropic</a>.<a href="https://pkg.go.dev/github.com/anthropics/anthropic-sdk-go/v2#BetaSelfHostedWorkQueueStats">BetaSelfHostedWorkQueueStats</a>, <a href="https://pkg.go.dev/builtin#error">error</a>)</code>
- <code title="post /v1/environments/{environment_id}/work/{work_id}/stop">client.Beta.Environments.Work.<a href="https://pkg.go.dev/github.com/anthropics/anthropic-sdk-go/v2#BetaEnvironmentWorkService.Stop">Stop</a>(ctx <a href="https://pkg.go.dev/context">context</a>.<a href="https://pkg.go.dev/context#Context">Context</a>, workID <a href="https://pkg.go.dev/builtin#string">string</a>, params <a href="https://pkg.go.dev/github.com/anthropics/anthropic-sdk-go/v2">anthropic</a>.<a href="https://pkg.go.dev/github.com/anthropics/anthropic-sdk-go/v2#BetaEnvironmentWorkStopParams">BetaEnvironmentWorkStopParams</a>) (\*<a href="https://pkg.go.dev/github.com/anthropics/anthropic-sdk-go/v2">anthropic</a>.<a href="https://pkg.go.dev/github.com/anthropics/anthropic-sdk-go/v2#BetaSelfHostedWork">BetaSelfHostedWork</a>, <a href="https://pkg.go.dev/builtin#error">error</a>)</code>

## Sessions

Params Types:

- <a href="https://pkg.go.dev/github.com/anthropics/anthropic-sdk-go/v2">anthropic</a>.<a href="https://pkg.go.dev/github.com/anthropics/anthropic-sdk-go/v2#BetaManagedAgentsAdvisorParams">BetaManagedAgentsAdvisorParams</a>
- <a href="https://pkg.go.dev/github.com/anthropics/anthropic-sdk-go/v2">anthropic</a>.<a href="https://pkg.go.dev/github.com/anthropics/anthropic-sdk-go/v2#BetaManagedAgentsAgentParams">BetaManagedAgentsAgentParams</a>
- <a href="https://pkg.go.dev/github.com/anthropics/anthropic-sdk-go/v2">anthropic</a>.<a href="https://pkg.go.dev/github.com/anthropics/anthropic-sdk-go/v2#BetaManagedAgentsAgentWithOverridesParams">BetaManagedAgentsAgentWithOverridesParams</a>
- <a href="https://pkg.go.dev/github.com/anthropics/anthropic-sdk-go/v2">anthropic</a>.<a href="https://pkg.go.dev/github.com/anthropics/anthropic-sdk-go/v2#BetaManagedAgentsBranchCheckoutParam">BetaManagedAgentsBranchCheckoutParam</a>
- <a href="https://pkg.go.dev/github.com/anthropics/anthropic-sdk-go/v2">anthropic</a>.<a href="https://pkg.go.dev/github.com/anthropics/anthropic-sdk-go/v2#BetaManagedAgentsBudgetLimitParam">BetaManagedAgentsBudgetLimitParam</a>
- <a href="https://pkg.go.dev/github.com/anthropics/anthropic-sdk-go/v2">anthropic</a>.<a href="https://pkg.go.dev/github.com/anthropics/anthropic-sdk-go/v2#BetaManagedAgentsCommitCheckoutParam">BetaManagedAgentsCommitCheckoutParam</a>
- <a href="https://pkg.go.dev/github.com/anthropics/anthropic-sdk-go/v2">anthropic</a>.<a href="https://pkg.go.dev/github.com/anthropics/anthropic-sdk-go/v2#BetaManagedAgentsDeltaType">BetaManagedAgentsDeltaType</a>
- <a href="https://pkg.go.dev/github.com/anthropics/anthropic-sdk-go/v2">anthropic</a>.<a href="https://pkg.go.dev/github.com/anthropics/anthropic-sdk-go/v2#BetaManagedAgentsFileResourceParams">BetaManagedAgentsFileResourceParams</a>
- <a href="https://pkg.go.dev/github.com/anthropics/anthropic-sdk-go/v2">anthropic</a>.<a href="https://pkg.go.dev/github.com/anthropics/anthropic-sdk-go/v2#BetaManagedAgentsGitHubRepositoryResourceParams">BetaManagedAgentsGitHubRepositoryResourceParams</a>
- <a href="https://pkg.go.dev/github.com/anthropics/anthropic-sdk-go/v2">anthropic</a>.<a href="https://pkg.go.dev/github.com/anthropics/anthropic-sdk-go/v2#BetaManagedAgentsMemoryStoreResourceParam">BetaManagedAgentsMemoryStoreResourceParam</a>
- <a href="https://pkg.go.dev/github.com/anthropics/anthropic-sdk-go/v2">anthropic</a>.<a href="https://pkg.go.dev/github.com/anthropics/anthropic-sdk-go/v2#BetaManagedAgentsMultiagentParamsUnion">BetaManagedAgentsMultiagentParamsUnion</a>
- <a href="https://pkg.go.dev/github.com/anthropics/anthropic-sdk-go/v2">anthropic</a>.<a href="https://pkg.go.dev/github.com/anthropics/anthropic-sdk-go/v2#BetaManagedAgentsMultiagentRosterEntryParamsUnion">BetaManagedAgentsMultiagentRosterEntryParamsUnion</a>
- <a href="https://pkg.go.dev/github.com/anthropics/anthropic-sdk-go/v2">anthropic</a>.<a href="https://pkg.go.dev/github.com/anthropics/anthropic-sdk-go/v2#BetaManagedAgentsSessionAgentUpdateParam">BetaManagedAgentsSessionAgentUpdateParam</a>
- <a href="https://pkg.go.dev/github.com/anthropics/anthropic-sdk-go/v2">anthropic</a>.<a href="https://pkg.go.dev/github.com/anthropics/anthropic-sdk-go/v2#BetaManagedAgentsSessionAsyncToolsDisabledParams">BetaManagedAgentsSessionAsyncToolsDisabledParams</a>
- <a href="https://pkg.go.dev/github.com/anthropics/anthropic-sdk-go/v2">anthropic</a>.<a href="https://pkg.go.dev/github.com/anthropics/anthropic-sdk-go/v2#BetaManagedAgentsSessionAsyncToolsEnabledParams">BetaManagedAgentsSessionAsyncToolsEnabledParams</a>
- <a href="https://pkg.go.dev/github.com/anthropics/anthropic-sdk-go/v2">anthropic</a>.<a href="https://pkg.go.dev/github.com/anthropics/anthropic-sdk-go/v2#BetaManagedAgentsSessionAsyncToolsParamsUnion">BetaManagedAgentsSessionAsyncToolsParamsUnion</a>
- <a href="https://pkg.go.dev/github.com/anthropics/anthropic-sdk-go/v2">anthropic</a>.<a href="https://pkg.go.dev/github.com/anthropics/anthropic-sdk-go/v2#BetaManagedAgentsSystemContentBlockParam">BetaManagedAgentsSystemContentBlockParam</a>

Response Types:

- <a href="https://pkg.go.dev/github.com/anthropics/anthropic-sdk-go/v2">anthropic</a>.<a href="https://pkg.go.dev/github.com/anthropics/anthropic-sdk-go/v2#BetaManagedAgentsAgentMessagePreview">BetaManagedAgentsAgentMessagePreview</a>
- <a href="https://pkg.go.dev/github.com/anthropics/anthropic-sdk-go/v2">anthropic</a>.<a href="https://pkg.go.dev/github.com/anthropics/anthropic-sdk-go/v2#BetaManagedAgentsAgentThinkingPreview">BetaManagedAgentsAgentThinkingPreview</a>
- <a href="https://pkg.go.dev/github.com/anthropics/anthropic-sdk-go/v2">anthropic</a>.<a href="https://pkg.go.dev/github.com/anthropics/anthropic-sdk-go/v2#BetaManagedAgentsBranchCheckout">BetaManagedAgentsBranchCheckout</a>
- <a href="https://pkg.go.dev/github.com/anthropics/anthropic-sdk-go/v2">anthropic</a>.<a href="https://pkg.go.dev/github.com/anthropics/anthropic-sdk-go/v2#BetaManagedAgentsBudgetLimit">BetaManagedAgentsBudgetLimit</a>
- <a href="https://pkg.go.dev/github.com/anthropics/anthropic-sdk-go/v2">anthropic</a>.<a href="https://pkg.go.dev/github.com/anthropics/anthropic-sdk-go/v2#BetaManagedAgentsCacheCreationUsage">BetaManagedAgentsCacheCreationUsage</a>
- <a href="https://pkg.go.dev/github.com/anthropics/anthropic-sdk-go/v2">anthropic</a>.<a href="https://pkg.go.dev/github.com/anthropics/anthropic-sdk-go/v2#BetaManagedAgentsCommitCheckout">BetaManagedAgentsCommitCheckout</a>
- <a href="https://pkg.go.dev/github.com/anthropics/anthropic-sdk-go/v2">anthropic</a>.<a href="https://pkg.go.dev/github.com/anthropics/anthropic-sdk-go/v2#BetaManagedAgentsDeletedSession">BetaManagedAgentsDeletedSession</a>
- <a href="https://pkg.go.dev/github.com/anthropics/anthropic-sdk-go/v2">anthropic</a>.<a href="https://pkg.go.dev/github.com/anthropics/anthropic-sdk-go/v2#BetaManagedAgentsDeltaContent">BetaManagedAgentsDeltaContent</a>
- <a href="https://pkg.go.dev/github.com/anthropics/anthropic-sdk-go/v2">anthropic</a>.<a href="https://pkg.go.dev/github.com/anthropics/anthropic-sdk-go/v2#BetaManagedAgentsDeltaEvent">BetaManagedAgentsDeltaEvent</a>
- <a href="https://pkg.go.dev/github.com/anthropics/anthropic-sdk-go/v2">anthropic</a>.<a href="https://pkg.go.dev/github.com/anthropics/anthropic-sdk-go/v2#BetaManagedAgentsMultiagentUnion">BetaManagedAgentsMultiagentUnion</a>
- <a href="https://pkg.go.dev/github.com/anthropics/anthropic-sdk-go/v2">anthropic</a>.<a href="https://pkg.go.dev/github.com/anthropics/anthropic-sdk-go/v2#BetaManagedAgentsOutcomeEvaluationResource">BetaManagedAgentsOutcomeEvaluationResource</a>
- <a href="https://pkg.go.dev/github.com/anthropics/anthropic-sdk-go/v2">anthropic</a>.<a href="https://pkg.go.dev/github.com/anthropics/anthropic-sdk-go/v2#BetaManagedAgentsServerToolUsage">BetaManagedAgentsServerToolUsage</a>
- <a href="https://pkg.go.dev/github.com/anthropics/anthropic-sdk-go/v2">anthropic</a>.<a href="https://pkg.go.dev/github.com/anthropics/anthropic-sdk-go/v2#BetaManagedAgentsSession">BetaManagedAgentsSession</a>
- <a href="https://pkg.go.dev/github.com/anthropics/anthropic-sdk-go/v2">anthropic</a>.<a href="https://pkg.go.dev/github.com/anthropics/anthropic-sdk-go/v2#BetaManagedAgentsSessionAgent">BetaManagedAgentsSessionAgent</a>
- <a href="https://pkg.go.dev/github.com/anthropics/anthropic-sdk-go/v2">anthropic</a>.<a href="https://pkg.go.dev/github.com/anthropics/anthropic-sdk-go/v2#BetaManagedAgentsSessionAsyncToolsUnion">BetaManagedAgentsSessionAsyncToolsUnion</a>
- <a href="https://pkg.go.dev/github.com/anthropics/anthropic-sdk-go/v2">anthropic</a>.<a href="https://pkg.go.dev/github.com/anthropics/anthropic-sdk-go/v2#BetaManagedAgentsSessionAsyncToolsDisabled">BetaManagedAgentsSessionAsyncToolsDisabled</a>
- <a href="https://pkg.go.dev/github.com/anthropics/anthropic-sdk-go/v2">anthropic</a>.<a href="https://pkg.go.dev/github.com/anthropics/anthropic-sdk-go/v2#BetaManagedAgentsSessionAsyncToolsEnabled">BetaManagedAgentsSessionAsyncToolsEnabled</a>
- <a href="https://pkg.go.dev/github.com/anthropics/anthropic-sdk-go/v2">anthropic</a>.<a href="https://pkg.go.dev/github.com/anthropics/anthropic-sdk-go/v2#BetaManagedAgentsSessionMultiagentUnion">BetaManagedAgentsSessionMultiagentUnion</a>
- <a href="https://pkg.go.dev/github.com/anthropics/anthropic-sdk-go/v2">anthropic</a>.<a href="https://pkg.go.dev/github.com/anthropics/anthropic-sdk-go/v2#BetaManagedAgentsSessionMultiagentCoordinator">BetaManagedAgentsSessionMultiagentCoordinator</a>
- <a href="https://pkg.go.dev/github.com/anthropics/anthropic-sdk-go/v2">anthropic</a>.<a href="https://pkg.go.dev/github.com/anthropics/anthropic-sdk-go/v2#BetaManagedAgentsSessionMultiagentSubagentsUnion">BetaManagedAgentsSessionMultiagentSubagentsUnion</a>
- <a href="https://pkg.go.dev/github.com/anthropics/anthropic-sdk-go/v2">anthropic</a>.<a href="https://pkg.go.dev/github.com/anthropics/anthropic-sdk-go/v2#BetaManagedAgentsSessionMultiagentSubagentsEnabled">BetaManagedAgentsSessionMultiagentSubagentsEnabled</a>
- <a href="https://pkg.go.dev/github.com/anthropics/anthropic-sdk-go/v2">anthropic</a>.<a href="https://pkg.go.dev/github.com/anthropics/anthropic-sdk-go/v2#BetaManagedAgentsSessionMultiagentWorkflowsUnion">BetaManagedAgentsSessionMultiagentWorkflowsUnion</a>
- <a href="https://pkg.go.dev/github.com/anthropics/anthropic-sdk-go/v2">anthropic</a>.<a href="https://pkg.go.dev/github.com/anthropics/anthropic-sdk-go/v2#BetaManagedAgentsSessionMultiagentWorkflowsEnabled">BetaManagedAgentsSessionMultiagentWorkflowsEnabled</a>
- <a href="https://pkg.go.dev/github.com/anthropics/anthropic-sdk-go/v2">anthropic</a>.<a href="https://pkg.go.dev/github.com/anthropics/anthropic-sdk-go/v2#BetaManagedAgentsSessionMultiagent20261001">BetaManagedAgentsSessionMultiagent20261001</a>
- <a href="https://pkg.go.dev/github.com/anthropics/anthropic-sdk-go/v2">anthropic</a>.<a href="https://pkg.go.dev/github.com/anthropics/anthropic-sdk-go/v2#BetaManagedAgentsSessionStats">BetaManagedAgentsSessionStats</a>
- <a href="https://pkg.go.dev/github.com/anthropics/anthropic-sdk-go/v2">anthropic</a>.<a href="https://pkg.go.dev/github.com/anthropics/anthropic-sdk-go/v2#BetaManagedAgentsSessionUpdatedEvent">BetaManagedAgentsSessionUpdatedEvent</a>
- <a href="https://pkg.go.dev/github.com/anthropics/anthropic-sdk-go/v2">anthropic</a>.<a href="https://pkg.go.dev/github.com/anthropics/anthropic-sdk-go/v2#BetaManagedAgentsSessionUsage">BetaManagedAgentsSessionUsage</a>
- <a href="https://pkg.go.dev/github.com/anthropics/anthropic-sdk-go/v2">anthropic</a>.<a href="https://pkg.go.dev/github.com/anthropics/anthropic-sdk-go/v2#BetaManagedAgentsSessionUsageEvent">BetaManagedAgentsSessionUsageEvent</a>
- <a href="https://pkg.go.dev/github.com/anthropics/anthropic-sdk-go/v2">anthropic</a>.<a href="https://pkg.go.dev/github.com/anthropics/anthropic-sdk-go/v2#BetaManagedAgentsStartEvent">BetaManagedAgentsStartEvent</a>
- <a href="https://pkg.go.dev/github.com/anthropics/anthropic-sdk-go/v2">anthropic</a>.<a href="https://pkg.go.dev/github.com/anthropics/anthropic-sdk-go/v2#BetaManagedAgentsStartEventPreviewUnion">BetaManagedAgentsStartEventPreviewUnion</a>
- <a href="https://pkg.go.dev/github.com/anthropics/anthropic-sdk-go/v2">anthropic</a>.<a href="https://pkg.go.dev/github.com/anthropics/anthropic-sdk-go/v2#BetaManagedAgentsSystemContentBlock">BetaManagedAgentsSystemContentBlock</a>
- <a href="https://pkg.go.dev/github.com/anthropics/anthropic-sdk-go/v2">anthropic</a>.<a href="https://pkg.go.dev/github.com/anthropics/anthropic-sdk-go/v2#BetaManagedAgentsSystemMessageEvent">BetaManagedAgentsSystemMessageEvent</a>
- <a href="https://pkg.go.dev/github.com/anthropics/anthropic-sdk-go/v2">anthropic</a>.<a href="https://pkg.go.dev/github.com/anthropics/anthropic-sdk-go/v2#BetaManagedAgentsUserToolResultEvent">BetaManagedAgentsUserToolResultEvent</a>

Methods:

- <code title="post /v1/sessions">client.Beta.Sessions.<a href="https://pkg.go.dev/github.com/anthropics/anthropic-sdk-go/v2#BetaSessionService.New">New</a>(ctx <a href="https://pkg.go.dev/context">context</a>.<a href="https://pkg.go.dev/context#Context">Context</a>, params <a href="https://pkg.go.dev/github.com/anthropics/anthropic-sdk-go/v2">anthropic</a>.<a href="https://pkg.go.dev/github.com/anthropics/anthropic-sdk-go/v2#BetaSessionNewParams">BetaSessionNewParams</a>) (\*<a href="https://pkg.go.dev/github.com/anthropics/anthropic-sdk-go/v2">anthropic</a>.<a href="https://pkg.go.dev/github.com/anthropics/anthropic-sdk-go/v2#BetaManagedAgentsSession">BetaManagedAgentsSession</a>, <a href="https://pkg.go.dev/builtin#error">error</a>)</code>
- <code title="get /v1/sessions/{session_id}">client.Beta.Sessions.<a href="https://pkg.go.dev/github.com/anthropics/anthropic-sdk-go/v2#BetaSessionService.Get">Get</a>(ctx <a href="https://pkg.go.dev/context">context</a>.<a href="https://pkg.go.dev/context#Context">Context</a>, sessionID <a href="https://pkg.go.dev/builtin#string">string</a>, query <a href="https://pkg.go.dev/github.com/anthropics/anthropic-sdk-go/v2">anthropic</a>.<a href="https://pkg.go.dev/github.com/anthropics/anthropic-sdk-go/v2#BetaSessionGetParams">BetaSessionGetParams</a>) (\*<a href="https://pkg.go.dev/github.com/anthropics/anthropic-sdk-go/v2">anthropic</a>.<a href="https://pkg.go.dev/github.com/anthropics/anthropic-sdk-go/v2#BetaManagedAgentsSession">BetaManagedAgentsSession</a>, <a href="https://pkg.go.dev/builtin#error">error</a>)</code>
- <code title="post /v1/sessions/{session_id}">client.Beta.Sessions.<a href="https://pkg.go.dev/github.com/anthropics/anthropic-sdk-go/v2#BetaSessionService.Update">Update</a>(ctx <a href="https://pkg.go.dev/context">context</a>.<a href="https://pkg.go.dev/context#Context">Context</a>, sessionID <a href="https://pkg.go.dev/builtin#string">string</a>, params <a href="https://pkg.go.dev/github.com/anthropics/anthropic-sdk-go/v2">anthropic</a>.<a href="https://pkg.go.dev/github.com/anthropics/anthropic-sdk-go/v2#BetaSessionUpdateParams">BetaSessionUpdateParams</a>) (\*<a href="https://pkg.go.dev/github.com/anthropics/anthropic-sdk-go/v2">anthropic</a>.<a href="https://pkg.go.dev/github.com/anthropics/anthropic-sdk-go/v2#BetaManagedAgentsSession">BetaManagedAgentsSession</a>, <a href="https://pkg.go.dev/builtin#error">error</a>)</code>
- <code title="get /v1/sessions">client.Beta.Sessions.<a href="https://pkg.go.dev/github.com/anthropics/anthropic-sdk-go/v2#BetaSessionService.List">List</a>(ctx <a href="https://pkg.go.dev/context">context</a>.<a href="https://pkg.go.dev/context#Context">Context</a>, params <a href="https://pkg.go.dev/github.com/anthropics/anthropic-sdk-go/v2">anthropic</a>.<a href="https://pkg.go.dev/github.com/anthropics/anthropic-sdk-go/v2#BetaSessionListParams">BetaSessionListParams</a>) (\*<a href="https://pkg.go.dev/github.com/anthropics/anthropic-sdk-go/v2/packages/pagination">pagination</a>.<a href="https://pkg.go.dev/github.com/anthropics/anthropic-sdk-go/v2/packages/pagination#BidirectionalPageCursor">BidirectionalPageCursor</a>[<a href="https://pkg.go.dev/github.com/anthropics/anthropic-sdk-go/v2">anthropic</a>.<a href="https://pkg.go.dev/github.com/anthropics/anthropic-sdk-go/v2#BetaManagedAgentsSession">BetaManagedAgentsSession</a>], <a href="https://pkg.go.dev/builtin#error">error</a>)</code>
- <code title="delete /v1/sessions/{session_id}">client.Beta.Sessions.<a href="https://pkg.go.dev/github.com/anthropics/anthropic-sdk-go/v2#BetaSessionService.Delete">Delete</a>(ctx <a href="https://pkg.go.dev/context">context</a>.<a href="https://pkg.go.dev/context#Context">Context</a>, sessionID <a href="https://pkg.go.dev/builtin#string">string</a>, body <a href="https://pkg.go.dev/github.com/anthropics/anthropic-sdk-go/v2">anthropic</a>.<a href="https://pkg.go.dev/github.com/anthropics/anthropic-sdk-go/v2#BetaSessionDeleteParams">BetaSessionDeleteParams</a>) (\*<a href="https://pkg.go.dev/github.com/anthropics/anthropic-sdk-go/v2">anthropic</a>.<a href="https://pkg.go.dev/github.com/anthropics/anthropic-sdk-go/v2#BetaManagedAgentsDeletedSession">BetaManagedAgentsDeletedSession</a>, <a href="https://pkg.go.dev/builtin#error">error</a>)</code>
- <code title="post /v1/sessions/{session_id}/archive">client.Beta.Sessions.<a href="https://pkg.go.dev/github.com/anthropics/anthropic-sdk-go/v2#BetaSessionService.Archive">Archive</a>(ctx <a href="https://pkg.go.dev/context">context</a>.<a href="https://pkg.go.dev/context#Context">Context</a>, sessionID <a href="https://pkg.go.dev/builtin#string">string</a>, body <a href="https://pkg.go.dev/github.com/anthropics/anthropic-sdk-go/v2">anthropic</a>.<a href="https://pkg.go.dev/github.com/anthropics/anthropic-sdk-go/v2#BetaSessionArchiveParams">BetaSessionArchiveParams</a>) (\*<a href="https://pkg.go.dev/github.com/anthropics/anthropic-sdk-go/v2">anthropic</a>.<a href="https://pkg.go.dev/github.com/anthropics/anthropic-sdk-go/v2#BetaManagedAgentsSession">BetaManagedAgentsSession</a>, <a href="https://pkg.go.dev/builtin#error">error</a>)</code>

### Events

Params Types:

- <a href="https://pkg.go.dev/github.com/anthropics/anthropic-sdk-go/v2">anthropic</a>.<a href="https://pkg.go.dev/github.com/anthropics/anthropic-sdk-go/v2#BetaManagedAgentsBase64DocumentSourceParam">BetaManagedAgentsBase64DocumentSourceParam</a>
- <a href="https://pkg.go.dev/github.com/anthropics/anthropic-sdk-go/v2">anthropic</a>.<a href="https://pkg.go.dev/github.com/anthropics/anthropic-sdk-go/v2#BetaManagedAgentsBase64ImageSourceParam">BetaManagedAgentsBase64ImageSourceParam</a>
- <a href="https://pkg.go.dev/github.com/anthropics/anthropic-sdk-go/v2">anthropic</a>.<a href="https://pkg.go.dev/github.com/anthropics/anthropic-sdk-go/v2#BetaManagedAgentsDocumentBlockParam">BetaManagedAgentsDocumentBlockParam</a>
- <a href="https://pkg.go.dev/github.com/anthropics/anthropic-sdk-go/v2">anthropic</a>.<a href="https://pkg.go.dev/github.com/anthropics/anthropic-sdk-go/v2#BetaManagedAgentsEventParamsUnion">BetaManagedAgentsEventParamsUnion</a>
- <a href="https://pkg.go.dev/github.com/anthropics/anthropic-sdk-go/v2">anthropic</a>.<a href="https://pkg.go.dev/github.com/anthropics/anthropic-sdk-go/v2#BetaManagedAgentsFileDocumentSourceParam">BetaManagedAgentsFileDocumentSourceParam</a>
- <a href="https://pkg.go.dev/github.com/anthropics/anthropic-sdk-go/v2">anthropic</a>.<a href="https://pkg.go.dev/github.com/anthropics/anthropic-sdk-go/v2#BetaManagedAgentsFileImageSourceParam">BetaManagedAgentsFileImageSourceParam</a>
- <a href="https://pkg.go.dev/github.com/anthropics/anthropic-sdk-go/v2">anthropic</a>.<a href="https://pkg.go.dev/github.com/anthropics/anthropic-sdk-go/v2#BetaManagedAgentsFileRubricParams">BetaManagedAgentsFileRubricParams</a>
- <a href="https://pkg.go.dev/github.com/anthropics/anthropic-sdk-go/v2">anthropic</a>.<a href="https://pkg.go.dev/github.com/anthropics/anthropic-sdk-go/v2#BetaManagedAgentsImageBlockParam">BetaManagedAgentsImageBlockParam</a>
- <a href="https://pkg.go.dev/github.com/anthropics/anthropic-sdk-go/v2">anthropic</a>.<a href="https://pkg.go.dev/github.com/anthropics/anthropic-sdk-go/v2#BetaManagedAgentsPlainTextDocumentSourceParam">BetaManagedAgentsPlainTextDocumentSourceParam</a>
- <a href="https://pkg.go.dev/github.com/anthropics/anthropic-sdk-go/v2">anthropic</a>.<a href="https://pkg.go.dev/github.com/anthropics/anthropic-sdk-go/v2#BetaManagedAgentsRedactedBlockParam">BetaManagedAgentsRedactedBlockParam</a>
- <a href="https://pkg.go.dev/github.com/anthropics/anthropic-sdk-go/v2">anthropic</a>.<a href="https://pkg.go.dev/github.com/anthropics/anthropic-sdk-go/v2#BetaManagedAgentsSearchResultBlockParam">BetaManagedAgentsSearchResultBlockParam</a>
- <a href="https://pkg.go.dev/github.com/anthropics/anthropic-sdk-go/v2">anthropic</a>.<a href="https://pkg.go.dev/github.com/anthropics/anthropic-sdk-go/v2#BetaManagedAgentsSearchResultCitationsParam">BetaManagedAgentsSearchResultCitationsParam</a>
- <a href="https://pkg.go.dev/github.com/anthropics/anthropic-sdk-go/v2">anthropic</a>.<a href="https://pkg.go.dev/github.com/anthropics/anthropic-sdk-go/v2#BetaManagedAgentsSearchResultContentParam">BetaManagedAgentsSearchResultContentParam</a>
- <a href="https://pkg.go.dev/github.com/anthropics/anthropic-sdk-go/v2">anthropic</a>.<a href="https://pkg.go.dev/github.com/anthropics/anthropic-sdk-go/v2#BetaManagedAgentsSessionEventType">BetaManagedAgentsSessionEventType</a>
- <a href="https://pkg.go.dev/github.com/anthropics/anthropic-sdk-go/v2">anthropic</a>.<a href="https://pkg.go.dev/github.com/anthropics/anthropic-sdk-go/v2#BetaManagedAgentsSystemMessageEventParams">BetaManagedAgentsSystemMessageEventParams</a>
- <a href="https://pkg.go.dev/github.com/anthropics/anthropic-sdk-go/v2">anthropic</a>.<a href="https://pkg.go.dev/github.com/anthropics/anthropic-sdk-go/v2#BetaManagedAgentsTextBlockParam">BetaManagedAgentsTextBlockParam</a>
- <a href="https://pkg.go.dev/github.com/anthropics/anthropic-sdk-go/v2">anthropic</a>.<a href="https://pkg.go.dev/github.com/anthropics/anthropic-sdk-go/v2#BetaManagedAgentsTextRubricParams">BetaManagedAgentsTextRubricParams</a>
- <a href="https://pkg.go.dev/github.com/anthropics/anthropic-sdk-go/v2">anthropic</a>.<a href="https://pkg.go.dev/github.com/anthropics/anthropic-sdk-go/v2#BetaManagedAgentsURLDocumentSourceParam">BetaManagedAgentsURLDocumentSourceParam</a>
- <a href="https://pkg.go.dev/github.com/anthropics/anthropic-sdk-go/v2">anthropic</a>.<a href="https://pkg.go.dev/github.com/anthropics/anthropic-sdk-go/v2#BetaManagedAgentsURLImageSourceParam">BetaManagedAgentsURLImageSourceParam</a>
- <a href="https://pkg.go.dev/github.com/anthropics/anthropic-sdk-go/v2">anthropic</a>.<a href="https://pkg.go.dev/github.com/anthropics/anthropic-sdk-go/v2#BetaManagedAgentsUserCustomToolResultEventParams">BetaManagedAgentsUserCustomToolResultEventParams</a>
- <a href="https://pkg.go.dev/github.com/anthropics/anthropic-sdk-go/v2">anthropic</a>.<a href="https://pkg.go.dev/github.com/anthropics/anthropic-sdk-go/v2#BetaManagedAgentsUserDefineOutcomeEventParams">BetaManagedAgentsUserDefineOutcomeEventParams</a>
- <a href="https://pkg.go.dev/github.com/anthropics/anthropic-sdk-go/v2">anthropic</a>.<a href="https://pkg.go.dev/github.com/anthropics/anthropic-sdk-go/v2#BetaManagedAgentsUserInterruptEventParams">BetaManagedAgentsUserInterruptEventParams</a>
- <a href="https://pkg.go.dev/github.com/anthropics/anthropic-sdk-go/v2">anthropic</a>.<a href="https://pkg.go.dev/github.com/anthropics/anthropic-sdk-go/v2#BetaManagedAgentsUserMessageEventParams">BetaManagedAgentsUserMessageEventParams</a>
- <a href="https://pkg.go.dev/github.com/anthropics/anthropic-sdk-go/v2">anthropic</a>.<a href="https://pkg.go.dev/github.com/anthropics/anthropic-sdk-go/v2#BetaManagedAgentsUserToolConfirmationEventParams">BetaManagedAgentsUserToolConfirmationEventParams</a>
- <a href="https://pkg.go.dev/github.com/anthropics/anthropic-sdk-go/v2">anthropic</a>.<a href="https://pkg.go.dev/github.com/anthropics/anthropic-sdk-go/v2#BetaManagedAgentsUserToolResultEventParams">BetaManagedAgentsUserToolResultEventParams</a>

Response Types:

- <a href="https://pkg.go.dev/github.com/anthropics/anthropic-sdk-go/v2">anthropic</a>.<a href="https://pkg.go.dev/github.com/anthropics/anthropic-sdk-go/v2#BetaManagedAgentsAgentAutoEvaluatedPermissionUnion">BetaManagedAgentsAgentAutoEvaluatedPermissionUnion</a>
- <a href="https://pkg.go.dev/github.com/anthropics/anthropic-sdk-go/v2">anthropic</a>.<a href="https://pkg.go.dev/github.com/anthropics/anthropic-sdk-go/v2#BetaManagedAgentsAgentAutoEvaluatedPermissionAllow">BetaManagedAgentsAgentAutoEvaluatedPermissionAllow</a>
- <a href="https://pkg.go.dev/github.com/anthropics/anthropic-sdk-go/v2">anthropic</a>.<a href="https://pkg.go.dev/github.com/anthropics/anthropic-sdk-go/v2#BetaManagedAgentsAgentAutoEvaluatedPermissionAsk">BetaManagedAgentsAgentAutoEvaluatedPermissionAsk</a>
- <a href="https://pkg.go.dev/github.com/anthropics/anthropic-sdk-go/v2">anthropic</a>.<a href="https://pkg.go.dev/github.com/anthropics/anthropic-sdk-go/v2#BetaManagedAgentsAgentAutoEvaluatedPermissionDeny">BetaManagedAgentsAgentAutoEvaluatedPermissionDeny</a>
- <a href="https://pkg.go.dev/github.com/anthropics/anthropic-sdk-go/v2">anthropic</a>.<a href="https://pkg.go.dev/github.com/anthropics/anthropic-sdk-go/v2#BetaManagedAgentsAgentCustomToolUseEvent">BetaManagedAgentsAgentCustomToolUseEvent</a>
- <a href="https://pkg.go.dev/github.com/anthropics/anthropic-sdk-go/v2">anthropic</a>.<a href="https://pkg.go.dev/github.com/anthropics/anthropic-sdk-go/v2#BetaManagedAgentsAgentEvaluatedPermission">BetaManagedAgentsAgentEvaluatedPermission</a>
- <a href="https://pkg.go.dev/github.com/anthropics/anthropic-sdk-go/v2">anthropic</a>.<a href="https://pkg.go.dev/github.com/anthropics/anthropic-sdk-go/v2#BetaManagedAgentsAgentMCPToolResultEvent">BetaManagedAgentsAgentMCPToolResultEvent</a>
- <a href="https://pkg.go.dev/github.com/anthropics/anthropic-sdk-go/v2">anthropic</a>.<a href="https://pkg.go.dev/github.com/anthropics/anthropic-sdk-go/v2#BetaManagedAgentsAgentMCPToolUseEvent">BetaManagedAgentsAgentMCPToolUseEvent</a>
- <a href="https://pkg.go.dev/github.com/anthropics/anthropic-sdk-go/v2">anthropic</a>.<a href="https://pkg.go.dev/github.com/anthropics/anthropic-sdk-go/v2#BetaManagedAgentsAgentMessageEvent">BetaManagedAgentsAgentMessageEvent</a>
- <a href="https://pkg.go.dev/github.com/anthropics/anthropic-sdk-go/v2">anthropic</a>.<a href="https://pkg.go.dev/github.com/anthropics/anthropic-sdk-go/v2#BetaManagedAgentsAgentThinkingEvent">BetaManagedAgentsAgentThinkingEvent</a>
- <a href="https://pkg.go.dev/github.com/anthropics/anthropic-sdk-go/v2">anthropic</a>.<a href="https://pkg.go.dev/github.com/anthropics/anthropic-sdk-go/v2#BetaManagedAgentsAgentThreadContextCompactedEvent">BetaManagedAgentsAgentThreadContextCompactedEvent</a>
- <a href="https://pkg.go.dev/github.com/anthropics/anthropic-sdk-go/v2">anthropic</a>.<a href="https://pkg.go.dev/github.com/anthropics/anthropic-sdk-go/v2#BetaManagedAgentsAgentThreadMessageReceivedEvent">BetaManagedAgentsAgentThreadMessageReceivedEvent</a>
- <a href="https://pkg.go.dev/github.com/anthropics/anthropic-sdk-go/v2">anthropic</a>.<a href="https://pkg.go.dev/github.com/anthropics/anthropic-sdk-go/v2#BetaManagedAgentsAgentThreadMessageSentEvent">BetaManagedAgentsAgentThreadMessageSentEvent</a>
- <a href="https://pkg.go.dev/github.com/anthropics/anthropic-sdk-go/v2">anthropic</a>.<a href="https://pkg.go.dev/github.com/anthropics/anthropic-sdk-go/v2#BetaManagedAgentsAgentToolEvaluationUnion">BetaManagedAgentsAgentToolEvaluationUnion</a>
- <a href="https://pkg.go.dev/github.com/anthropics/anthropic-sdk-go/v2">anthropic</a>.<a href="https://pkg.go.dev/github.com/anthropics/anthropic-sdk-go/v2#BetaManagedAgentsAgentToolEvaluationAlwaysAllow">BetaManagedAgentsAgentToolEvaluationAlwaysAllow</a>
- <a href="https://pkg.go.dev/github.com/anthropics/anthropic-sdk-go/v2">anthropic</a>.<a href="https://pkg.go.dev/github.com/anthropics/anthropic-sdk-go/v2#BetaManagedAgentsAgentToolEvaluationAlwaysAsk">BetaManagedAgentsAgentToolEvaluationAlwaysAsk</a>
- <a href="https://pkg.go.dev/github.com/anthropics/anthropic-sdk-go/v2">anthropic</a>.<a href="https://pkg.go.dev/github.com/anthropics/anthropic-sdk-go/v2#BetaManagedAgentsAgentToolEvaluationAuto">BetaManagedAgentsAgentToolEvaluationAuto</a>
- <a href="https://pkg.go.dev/github.com/anthropics/anthropic-sdk-go/v2">anthropic</a>.<a href="https://pkg.go.dev/github.com/anthropics/anthropic-sdk-go/v2#BetaManagedAgentsAgentToolResultEvent">BetaManagedAgentsAgentToolResultEvent</a>
- <a href="https://pkg.go.dev/github.com/anthropics/anthropic-sdk-go/v2">anthropic</a>.<a href="https://pkg.go.dev/github.com/anthropics/anthropic-sdk-go/v2#BetaManagedAgentsAgentToolUseEvent">BetaManagedAgentsAgentToolUseEvent</a>
- <a href="https://pkg.go.dev/github.com/anthropics/anthropic-sdk-go/v2">anthropic</a>.<a href="https://pkg.go.dev/github.com/anthropics/anthropic-sdk-go/v2#BetaManagedAgentsBase64DocumentSource">BetaManagedAgentsBase64DocumentSource</a>
- <a href="https://pkg.go.dev/github.com/anthropics/anthropic-sdk-go/v2">anthropic</a>.<a href="https://pkg.go.dev/github.com/anthropics/anthropic-sdk-go/v2#BetaManagedAgentsBase64ImageSource">BetaManagedAgentsBase64ImageSource</a>
- <a href="https://pkg.go.dev/github.com/anthropics/anthropic-sdk-go/v2">anthropic</a>.<a href="https://pkg.go.dev/github.com/anthropics/anthropic-sdk-go/v2#BetaManagedAgentsBillingErrorObject">BetaManagedAgentsBillingErrorObject</a>
- <a href="https://pkg.go.dev/github.com/anthropics/anthropic-sdk-go/v2">anthropic</a>.<a href="https://pkg.go.dev/github.com/anthropics/anthropic-sdk-go/v2#BetaManagedAgentsCompactionLimitReachedErrorObject">BetaManagedAgentsCompactionLimitReachedErrorObject</a>
- <a href="https://pkg.go.dev/github.com/anthropics/anthropic-sdk-go/v2">anthropic</a>.<a href="https://pkg.go.dev/github.com/anthropics/anthropic-sdk-go/v2#BetaManagedAgentsCredentialHostUnreachableErrorObject">BetaManagedAgentsCredentialHostUnreachableErrorObject</a>
- <a href="https://pkg.go.dev/github.com/anthropics/anthropic-sdk-go/v2">anthropic</a>.<a href="https://pkg.go.dev/github.com/anthropics/anthropic-sdk-go/v2#BetaManagedAgentsDocumentBlock">BetaManagedAgentsDocumentBlock</a>
- <a href="https://pkg.go.dev/github.com/anthropics/anthropic-sdk-go/v2">anthropic</a>.<a href="https://pkg.go.dev/github.com/anthropics/anthropic-sdk-go/v2#BetaManagedAgentsFileDocumentSource">BetaManagedAgentsFileDocumentSource</a>
- <a href="https://pkg.go.dev/github.com/anthropics/anthropic-sdk-go/v2">anthropic</a>.<a href="https://pkg.go.dev/github.com/anthropics/anthropic-sdk-go/v2#BetaManagedAgentsFileImageSource">BetaManagedAgentsFileImageSource</a>
- <a href="https://pkg.go.dev/github.com/anthropics/anthropic-sdk-go/v2">anthropic</a>.<a href="https://pkg.go.dev/github.com/anthropics/anthropic-sdk-go/v2#BetaManagedAgentsFileNotFoundErrorObject">BetaManagedAgentsFileNotFoundErrorObject</a>
- <a href="https://pkg.go.dev/github.com/anthropics/anthropic-sdk-go/v2">anthropic</a>.<a href="https://pkg.go.dev/github.com/anthropics/anthropic-sdk-go/v2#BetaManagedAgentsFileRubric">BetaManagedAgentsFileRubric</a>
- <a href="https://pkg.go.dev/github.com/anthropics/anthropic-sdk-go/v2">anthropic</a>.<a href="https://pkg.go.dev/github.com/anthropics/anthropic-sdk-go/v2#BetaManagedAgentsImageBlock">BetaManagedAgentsImageBlock</a>
- <a href="https://pkg.go.dev/github.com/anthropics/anthropic-sdk-go/v2">anthropic</a>.<a href="https://pkg.go.dev/github.com/anthropics/anthropic-sdk-go/v2#BetaManagedAgentsImageDimensionsTooLargeErrorObject">BetaManagedAgentsImageDimensionsTooLargeErrorObject</a>
- <a href="https://pkg.go.dev/github.com/anthropics/anthropic-sdk-go/v2">anthropic</a>.<a href="https://pkg.go.dev/github.com/anthropics/anthropic-sdk-go/v2#BetaManagedAgentsMaxWorkflowRunsWorkflowRunErrorObject">BetaManagedAgentsMaxWorkflowRunsWorkflowRunErrorObject</a>
- <a href="https://pkg.go.dev/github.com/anthropics/anthropic-sdk-go/v2">anthropic</a>.<a href="https://pkg.go.dev/github.com/anthropics/anthropic-sdk-go/v2#BetaManagedAgentsMCPAuthenticationFailedErrorObject">BetaManagedAgentsMCPAuthenticationFailedErrorObject</a>
- <a href="https://pkg.go.dev/github.com/anthropics/anthropic-sdk-go/v2">anthropic</a>.<a href="https://pkg.go.dev/github.com/anthropics/anthropic-sdk-go/v2#BetaManagedAgentsMCPConnectionFailedErrorObject">BetaManagedAgentsMCPConnectionFailedErrorObject</a>
- <a href="https://pkg.go.dev/github.com/anthropics/anthropic-sdk-go/v2">anthropic</a>.<a href="https://pkg.go.dev/github.com/anthropics/anthropic-sdk-go/v2#BetaManagedAgentsMediaDownloadFailedErrorObject">BetaManagedAgentsMediaDownloadFailedErrorObject</a>
- <a href="https://pkg.go.dev/github.com/anthropics/anthropic-sdk-go/v2">anthropic</a>.<a href="https://pkg.go.dev/github.com/anthropics/anthropic-sdk-go/v2#BetaManagedAgentsMediaProcessingFailedErrorObject">BetaManagedAgentsMediaProcessingFailedErrorObject</a>
- <a href="https://pkg.go.dev/github.com/anthropics/anthropic-sdk-go/v2">anthropic</a>.<a href="https://pkg.go.dev/github.com/anthropics/anthropic-sdk-go/v2#BetaManagedAgentsMediaRejectedErrorObject">BetaManagedAgentsMediaRejectedErrorObject</a>
- <a href="https://pkg.go.dev/github.com/anthropics/anthropic-sdk-go/v2">anthropic</a>.<a href="https://pkg.go.dev/github.com/anthropics/anthropic-sdk-go/v2#BetaManagedAgentsModelOverloadedErrorObject">BetaManagedAgentsModelOverloadedErrorObject</a>
- <a href="https://pkg.go.dev/github.com/anthropics/anthropic-sdk-go/v2">anthropic</a>.<a href="https://pkg.go.dev/github.com/anthropics/anthropic-sdk-go/v2#BetaManagedAgentsModelRateLimitedErrorObject">BetaManagedAgentsModelRateLimitedErrorObject</a>
- <a href="https://pkg.go.dev/github.com/anthropics/anthropic-sdk-go/v2">anthropic</a>.<a href="https://pkg.go.dev/github.com/anthropics/anthropic-sdk-go/v2#BetaManagedAgentsModelRequestFailedErrorObject">BetaManagedAgentsModelRequestFailedErrorObject</a>
- <a href="https://pkg.go.dev/github.com/anthropics/anthropic-sdk-go/v2">anthropic</a>.<a href="https://pkg.go.dev/github.com/anthropics/anthropic-sdk-go/v2#BetaManagedAgentsPlainTextDocumentSource">BetaManagedAgentsPlainTextDocumentSource</a>
- <a href="https://pkg.go.dev/github.com/anthropics/anthropic-sdk-go/v2">anthropic</a>.<a href="https://pkg.go.dev/github.com/anthropics/anthropic-sdk-go/v2#BetaManagedAgentsProgramWorkflowRunErrorObject">BetaManagedAgentsProgramWorkflowRunErrorObject</a>
- <a href="https://pkg.go.dev/github.com/anthropics/anthropic-sdk-go/v2">anthropic</a>.<a href="https://pkg.go.dev/github.com/anthropics/anthropic-sdk-go/v2#BetaManagedAgentsRedactedBlock">BetaManagedAgentsRedactedBlock</a>
- <a href="https://pkg.go.dev/github.com/anthropics/anthropic-sdk-go/v2">anthropic</a>.<a href="https://pkg.go.dev/github.com/anthropics/anthropic-sdk-go/v2#BetaManagedAgentsRepositoryAuthenticationErrorObject">BetaManagedAgentsRepositoryAuthenticationErrorObject</a>
- <a href="https://pkg.go.dev/github.com/anthropics/anthropic-sdk-go/v2">anthropic</a>.<a href="https://pkg.go.dev/github.com/anthropics/anthropic-sdk-go/v2#BetaManagedAgentsRepositoryCheckoutErrorObject">BetaManagedAgentsRepositoryCheckoutErrorObject</a>
- <a href="https://pkg.go.dev/github.com/anthropics/anthropic-sdk-go/v2">anthropic</a>.<a href="https://pkg.go.dev/github.com/anthropics/anthropic-sdk-go/v2#BetaManagedAgentsRepositoryCloneErrorObject">BetaManagedAgentsRepositoryCloneErrorObject</a>
- <a href="https://pkg.go.dev/github.com/anthropics/anthropic-sdk-go/v2">anthropic</a>.<a href="https://pkg.go.dev/github.com/anthropics/anthropic-sdk-go/v2#BetaManagedAgentsRepositoryForbiddenErrorObject">BetaManagedAgentsRepositoryForbiddenErrorObject</a>
- <a href="https://pkg.go.dev/github.com/anthropics/anthropic-sdk-go/v2">anthropic</a>.<a href="https://pkg.go.dev/github.com/anthropics/anthropic-sdk-go/v2#BetaManagedAgentsRepositoryNotFoundErrorObject">BetaManagedAgentsRepositoryNotFoundErrorObject</a>
- <a href="https://pkg.go.dev/github.com/anthropics/anthropic-sdk-go/v2">anthropic</a>.<a href="https://pkg.go.dev/github.com/anthropics/anthropic-sdk-go/v2#BetaManagedAgentsRetryStatusExhausted">BetaManagedAgentsRetryStatusExhausted</a>
- <a href="https://pkg.go.dev/github.com/anthropics/anthropic-sdk-go/v2">anthropic</a>.<a href="https://pkg.go.dev/github.com/anthropics/anthropic-sdk-go/v2#BetaManagedAgentsRetryStatusRetrying">BetaManagedAgentsRetryStatusRetrying</a>
- <a href="https://pkg.go.dev/github.com/anthropics/anthropic-sdk-go/v2">anthropic</a>.<a href="https://pkg.go.dev/github.com/anthropics/anthropic-sdk-go/v2#BetaManagedAgentsRetryStatusTerminal">BetaManagedAgentsRetryStatusTerminal</a>
- <a href="https://pkg.go.dev/github.com/anthropics/anthropic-sdk-go/v2">anthropic</a>.<a href="https://pkg.go.dev/github.com/anthropics/anthropic-sdk-go/v2#BetaManagedAgentsSearchResultBlock">BetaManagedAgentsSearchResultBlock</a>
- <a href="https://pkg.go.dev/github.com/anthropics/anthropic-sdk-go/v2">anthropic</a>.<a href="https://pkg.go.dev/github.com/anthropics/anthropic-sdk-go/v2#BetaManagedAgentsSearchResultCitations">BetaManagedAgentsSearchResultCitations</a>
- <a href="https://pkg.go.dev/github.com/anthropics/anthropic-sdk-go/v2">anthropic</a>.<a href="https://pkg.go.dev/github.com/anthropics/anthropic-sdk-go/v2#BetaManagedAgentsSearchResultContent">BetaManagedAgentsSearchResultContent</a>
- <a href="https://pkg.go.dev/github.com/anthropics/anthropic-sdk-go/v2">anthropic</a>.<a href="https://pkg.go.dev/github.com/anthropics/anthropic-sdk-go/v2#BetaManagedAgentsSendSessionEvents">BetaManagedAgentsSendSessionEvents</a>
- <a href="https://pkg.go.dev/github.com/anthropics/anthropic-sdk-go/v2">anthropic</a>.<a href="https://pkg.go.dev/github.com/anthropics/anthropic-sdk-go/v2#BetaManagedAgentsSessionBudgetReached">BetaManagedAgentsSessionBudgetReached</a>
- <a href="https://pkg.go.dev/github.com/anthropics/anthropic-sdk-go/v2">anthropic</a>.<a href="https://pkg.go.dev/github.com/anthropics/anthropic-sdk-go/v2#BetaManagedAgentsSessionDeletedEvent">BetaManagedAgentsSessionDeletedEvent</a>
- <a href="https://pkg.go.dev/github.com/anthropics/anthropic-sdk-go/v2">anthropic</a>.<a href="https://pkg.go.dev/github.com/anthropics/anthropic-sdk-go/v2#BetaManagedAgentsSessionEndTurn">BetaManagedAgentsSessionEndTurn</a>
- <a href="https://pkg.go.dev/github.com/anthropics/anthropic-sdk-go/v2">anthropic</a>.<a href="https://pkg.go.dev/github.com/anthropics/anthropic-sdk-go/v2#BetaManagedAgentsSessionErrorEvent">BetaManagedAgentsSessionErrorEvent</a>
- <a href="https://pkg.go.dev/github.com/anthropics/anthropic-sdk-go/v2">anthropic</a>.<a href="https://pkg.go.dev/github.com/anthropics/anthropic-sdk-go/v2#BetaManagedAgentsSessionEventUnion">BetaManagedAgentsSessionEventUnion</a>
- <a href="https://pkg.go.dev/github.com/anthropics/anthropic-sdk-go/v2">anthropic</a>.<a href="https://pkg.go.dev/github.com/anthropics/anthropic-sdk-go/v2#BetaManagedAgentsSessionRefusal">BetaManagedAgentsSessionRefusal</a>
- <a href="https://pkg.go.dev/github.com/anthropics/anthropic-sdk-go/v2">anthropic</a>.<a href="https://pkg.go.dev/github.com/anthropics/anthropic-sdk-go/v2#BetaManagedAgentsSessionRefusalStopDetails">BetaManagedAgentsSessionRefusalStopDetails</a>
- <a href="https://pkg.go.dev/github.com/anthropics/anthropic-sdk-go/v2">anthropic</a>.<a href="https://pkg.go.dev/github.com/anthropics/anthropic-sdk-go/v2#BetaManagedAgentsSessionRequiresAction">BetaManagedAgentsSessionRequiresAction</a>
- <a href="https://pkg.go.dev/github.com/anthropics/anthropic-sdk-go/v2">anthropic</a>.<a href="https://pkg.go.dev/github.com/anthropics/anthropic-sdk-go/v2#BetaManagedAgentsSessionRetriesExhausted">BetaManagedAgentsSessionRetriesExhausted</a>
- <a href="https://pkg.go.dev/github.com/anthropics/anthropic-sdk-go/v2">anthropic</a>.<a href="https://pkg.go.dev/github.com/anthropics/anthropic-sdk-go/v2#BetaManagedAgentsSessionStatusIdleEvent">BetaManagedAgentsSessionStatusIdleEvent</a>
- <a href="https://pkg.go.dev/github.com/anthropics/anthropic-sdk-go/v2">anthropic</a>.<a href="https://pkg.go.dev/github.com/anthropics/anthropic-sdk-go/v2#BetaManagedAgentsSessionStatusRescheduledEvent">BetaManagedAgentsSessionStatusRescheduledEvent</a>
- <a href="https://pkg.go.dev/github.com/anthropics/anthropic-sdk-go/v2">anthropic</a>.<a href="https://pkg.go.dev/github.com/anthropics/anthropic-sdk-go/v2#BetaManagedAgentsSessionStatusRunningEvent">BetaManagedAgentsSessionStatusRunningEvent</a>
- <a href="https://pkg.go.dev/github.com/anthropics/anthropic-sdk-go/v2">anthropic</a>.<a href="https://pkg.go.dev/github.com/anthropics/anthropic-sdk-go/v2#BetaManagedAgentsSessionStatusTerminatedEvent">BetaManagedAgentsSessionStatusTerminatedEvent</a>
- <a href="https://pkg.go.dev/github.com/anthropics/anthropic-sdk-go/v2">anthropic</a>.<a href="https://pkg.go.dev/github.com/anthropics/anthropic-sdk-go/v2#BetaManagedAgentsSessionThreadCreatedEvent">BetaManagedAgentsSessionThreadCreatedEvent</a>
- <a href="https://pkg.go.dev/github.com/anthropics/anthropic-sdk-go/v2">anthropic</a>.<a href="https://pkg.go.dev/github.com/anthropics/anthropic-sdk-go/v2#BetaManagedAgentsSessionThreadStatusIdleEvent">BetaManagedAgentsSessionThreadStatusIdleEvent</a>
- <a href="https://pkg.go.dev/github.com/anthropics/anthropic-sdk-go/v2">anthropic</a>.<a href="https://pkg.go.dev/github.com/anthropics/anthropic-sdk-go/v2#BetaManagedAgentsSessionThreadStatusRescheduledEvent">BetaManagedAgentsSessionThreadStatusRescheduledEvent</a>
- <a href="https://pkg.go.dev/github.com/anthropics/anthropic-sdk-go/v2">anthropic</a>.<a href="https://pkg.go.dev/github.com/anthropics/anthropic-sdk-go/v2#BetaManagedAgentsSessionThreadStatusRunningEvent">BetaManagedAgentsSessionThreadStatusRunningEvent</a>
- <a href="https://pkg.go.dev/github.com/anthropics/anthropic-sdk-go/v2">anthropic</a>.<a href="https://pkg.go.dev/github.com/anthropics/anthropic-sdk-go/v2#BetaManagedAgentsSessionThreadStatusTerminatedEvent">BetaManagedAgentsSessionThreadStatusTerminatedEvent</a>
- <a href="https://pkg.go.dev/github.com/anthropics/anthropic-sdk-go/v2">anthropic</a>.<a href="https://pkg.go.dev/github.com/anthropics/anthropic-sdk-go/v2#BetaManagedAgentsSessionUsageSnapshot">BetaManagedAgentsSessionUsageSnapshot</a>
- <a href="https://pkg.go.dev/github.com/anthropics/anthropic-sdk-go/v2">anthropic</a>.<a href="https://pkg.go.dev/github.com/anthropics/anthropic-sdk-go/v2#BetaManagedAgentsSpanModelRequestEndEvent">BetaManagedAgentsSpanModelRequestEndEvent</a>
- <a href="https://pkg.go.dev/github.com/anthropics/anthropic-sdk-go/v2">anthropic</a>.<a href="https://pkg.go.dev/github.com/anthropics/anthropic-sdk-go/v2#BetaManagedAgentsSpanModelRequestStartEvent">BetaManagedAgentsSpanModelRequestStartEvent</a>
- <a href="https://pkg.go.dev/github.com/anthropics/anthropic-sdk-go/v2">anthropic</a>.<a href="https://pkg.go.dev/github.com/anthropics/anthropic-sdk-go/v2#BetaManagedAgentsSpanModelUsage">BetaManagedAgentsSpanModelUsage</a>
- <a href="https://pkg.go.dev/github.com/anthropics/anthropic-sdk-go/v2">anthropic</a>.<a href="https://pkg.go.dev/github.com/anthropics/anthropic-sdk-go/v2#BetaManagedAgentsSpanOutcomeEvaluationEndEvent">BetaManagedAgentsSpanOutcomeEvaluationEndEvent</a>
- <a href="https://pkg.go.dev/github.com/anthropics/anthropic-sdk-go/v2">anthropic</a>.<a href="https://pkg.go.dev/github.com/anthropics/anthropic-sdk-go/v2#BetaManagedAgentsSpanOutcomeEvaluationOngoingEvent">BetaManagedAgentsSpanOutcomeEvaluationOngoingEvent</a>
- <a href="https://pkg.go.dev/github.com/anthropics/anthropic-sdk-go/v2">anthropic</a>.<a href="https://pkg.go.dev/github.com/anthropics/anthropic-sdk-go/v2#BetaManagedAgentsSpanOutcomeEvaluationStartEvent">BetaManagedAgentsSpanOutcomeEvaluationStartEvent</a>
- <a href="https://pkg.go.dev/github.com/anthropics/anthropic-sdk-go/v2">anthropic</a>.<a href="https://pkg.go.dev/github.com/anthropics/anthropic-sdk-go/v2#BetaManagedAgentsStreamSessionEventsUnion">BetaManagedAgentsStreamSessionEventsUnion</a>
- <a href="https://pkg.go.dev/github.com/anthropics/anthropic-sdk-go/v2">anthropic</a>.<a href="https://pkg.go.dev/github.com/anthropics/anthropic-sdk-go/v2#BetaManagedAgentsTextBlock">BetaManagedAgentsTextBlock</a>
- <a href="https://pkg.go.dev/github.com/anthropics/anthropic-sdk-go/v2">anthropic</a>.<a href="https://pkg.go.dev/github.com/anthropics/anthropic-sdk-go/v2#BetaManagedAgentsTextRubric">BetaManagedAgentsTextRubric</a>
- <a href="https://pkg.go.dev/github.com/anthropics/anthropic-sdk-go/v2">anthropic</a>.<a href="https://pkg.go.dev/github.com/anthropics/anthropic-sdk-go/v2#BetaManagedAgentsThreadLimitWorkflowRunErrorObject">BetaManagedAgentsThreadLimitWorkflowRunErrorObject</a>
- <a href="https://pkg.go.dev/github.com/anthropics/anthropic-sdk-go/v2">anthropic</a>.<a href="https://pkg.go.dev/github.com/anthropics/anthropic-sdk-go/v2#BetaManagedAgentsTimeoutWorkflowRunErrorObject">BetaManagedAgentsTimeoutWorkflowRunErrorObject</a>
- <a href="https://pkg.go.dev/github.com/anthropics/anthropic-sdk-go/v2">anthropic</a>.<a href="https://pkg.go.dev/github.com/anthropics/anthropic-sdk-go/v2#BetaManagedAgentsToolUseLimitReachedErrorObject">BetaManagedAgentsToolUseLimitReachedErrorObject</a>
- <a href="https://pkg.go.dev/github.com/anthropics/anthropic-sdk-go/v2">anthropic</a>.<a href="https://pkg.go.dev/github.com/anthropics/anthropic-sdk-go/v2#BetaManagedAgentsUnknownErrorObject">BetaManagedAgentsUnknownErrorObject</a>
- <a href="https://pkg.go.dev/github.com/anthropics/anthropic-sdk-go/v2">anthropic</a>.<a href="https://pkg.go.dev/github.com/anthropics/anthropic-sdk-go/v2#BetaManagedAgentsUnknownWorkflowRunErrorObject">BetaManagedAgentsUnknownWorkflowRunErrorObject</a>
- <a href="https://pkg.go.dev/github.com/anthropics/anthropic-sdk-go/v2">anthropic</a>.<a href="https://pkg.go.dev/github.com/anthropics/anthropic-sdk-go/v2#BetaManagedAgentsURLDocumentSource">BetaManagedAgentsURLDocumentSource</a>
- <a href="https://pkg.go.dev/github.com/anthropics/anthropic-sdk-go/v2">anthropic</a>.<a href="https://pkg.go.dev/github.com/anthropics/anthropic-sdk-go/v2#BetaManagedAgentsURLImageSource">BetaManagedAgentsURLImageSource</a>
- <a href="https://pkg.go.dev/github.com/anthropics/anthropic-sdk-go/v2">anthropic</a>.<a href="https://pkg.go.dev/github.com/anthropics/anthropic-sdk-go/v2#BetaManagedAgentsUserCustomToolResultEvent">BetaManagedAgentsUserCustomToolResultEvent</a>
- <a href="https://pkg.go.dev/github.com/anthropics/anthropic-sdk-go/v2">anthropic</a>.<a href="https://pkg.go.dev/github.com/anthropics/anthropic-sdk-go/v2#BetaManagedAgentsUserDefineOutcomeEvent">BetaManagedAgentsUserDefineOutcomeEvent</a>
- <a href="https://pkg.go.dev/github.com/anthropics/anthropic-sdk-go/v2">anthropic</a>.<a href="https://pkg.go.dev/github.com/anthropics/anthropic-sdk-go/v2#BetaManagedAgentsUserInterruptEvent">BetaManagedAgentsUserInterruptEvent</a>
- <a href="https://pkg.go.dev/github.com/anthropics/anthropic-sdk-go/v2">anthropic</a>.<a href="https://pkg.go.dev/github.com/anthropics/anthropic-sdk-go/v2#BetaManagedAgentsUserMessageEvent">BetaManagedAgentsUserMessageEvent</a>
- <a href="https://pkg.go.dev/github.com/anthropics/anthropic-sdk-go/v2">anthropic</a>.<a href="https://pkg.go.dev/github.com/anthropics/anthropic-sdk-go/v2#BetaManagedAgentsUserToolConfirmationEvent">BetaManagedAgentsUserToolConfirmationEvent</a>
- <a href="https://pkg.go.dev/github.com/anthropics/anthropic-sdk-go/v2">anthropic</a>.<a href="https://pkg.go.dev/github.com/anthropics/anthropic-sdk-go/v2#BetaManagedAgentsWorkflowRunCreatedEvent">BetaManagedAgentsWorkflowRunCreatedEvent</a>
- <a href="https://pkg.go.dev/github.com/anthropics/anthropic-sdk-go/v2">anthropic</a>.<a href="https://pkg.go.dev/github.com/anthropics/anthropic-sdk-go/v2#BetaManagedAgentsWorkflowRunErrorEvent">BetaManagedAgentsWorkflowRunErrorEvent</a>
- <a href="https://pkg.go.dev/github.com/anthropics/anthropic-sdk-go/v2">anthropic</a>.<a href="https://pkg.go.dev/github.com/anthropics/anthropic-sdk-go/v2#BetaManagedAgentsWorkflowRunErrorObjectUnion">BetaManagedAgentsWorkflowRunErrorObjectUnion</a>
- <a href="https://pkg.go.dev/github.com/anthropics/anthropic-sdk-go/v2">anthropic</a>.<a href="https://pkg.go.dev/github.com/anthropics/anthropic-sdk-go/v2#BetaManagedAgentsWorkflowRunPhase">BetaManagedAgentsWorkflowRunPhase</a>
- <a href="https://pkg.go.dev/github.com/anthropics/anthropic-sdk-go/v2">anthropic</a>.<a href="https://pkg.go.dev/github.com/anthropics/anthropic-sdk-go/v2#BetaManagedAgentsWorkflowRunPhaseEndedEvent">BetaManagedAgentsWorkflowRunPhaseEndedEvent</a>
- <a href="https://pkg.go.dev/github.com/anthropics/anthropic-sdk-go/v2">anthropic</a>.<a href="https://pkg.go.dev/github.com/anthropics/anthropic-sdk-go/v2#BetaManagedAgentsWorkflowRunPhaseStartedEvent">BetaManagedAgentsWorkflowRunPhaseStartedEvent</a>
- <a href="https://pkg.go.dev/github.com/anthropics/anthropic-sdk-go/v2">anthropic</a>.<a href="https://pkg.go.dev/github.com/anthropics/anthropic-sdk-go/v2#BetaManagedAgentsWorkflowRunResultUnion">BetaManagedAgentsWorkflowRunResultUnion</a>
- <a href="https://pkg.go.dev/github.com/anthropics/anthropic-sdk-go/v2">anthropic</a>.<a href="https://pkg.go.dev/github.com/anthropics/anthropic-sdk-go/v2#BetaManagedAgentsWorkflowRunResultCompleted">BetaManagedAgentsWorkflowRunResultCompleted</a>
- <a href="https://pkg.go.dev/github.com/anthropics/anthropic-sdk-go/v2">anthropic</a>.<a href="https://pkg.go.dev/github.com/anthropics/anthropic-sdk-go/v2#BetaManagedAgentsWorkflowRunResultErrorObject">BetaManagedAgentsWorkflowRunResultErrorObject</a>
- <a href="https://pkg.go.dev/github.com/anthropics/anthropic-sdk-go/v2">anthropic</a>.<a href="https://pkg.go.dev/github.com/anthropics/anthropic-sdk-go/v2#BetaManagedAgentsWorkflowRunResultStopped">BetaManagedAgentsWorkflowRunResultStopped</a>
- <a href="https://pkg.go.dev/github.com/anthropics/anthropic-sdk-go/v2">anthropic</a>.<a href="https://pkg.go.dev/github.com/anthropics/anthropic-sdk-go/v2#BetaManagedAgentsWorkflowRunStatusEndedEvent">BetaManagedAgentsWorkflowRunStatusEndedEvent</a>
- <a href="https://pkg.go.dev/github.com/anthropics/anthropic-sdk-go/v2">anthropic</a>.<a href="https://pkg.go.dev/github.com/anthropics/anthropic-sdk-go/v2#BetaManagedAgentsWorkflowRunStatusIdleEvent">BetaManagedAgentsWorkflowRunStatusIdleEvent</a>
- <a href="https://pkg.go.dev/github.com/anthropics/anthropic-sdk-go/v2">anthropic</a>.<a href="https://pkg.go.dev/github.com/anthropics/anthropic-sdk-go/v2#BetaManagedAgentsWorkflowRunStatusRunningEvent">BetaManagedAgentsWorkflowRunStatusRunningEvent</a>
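
Many of the types above are individual event variants, while `BetaManagedAgentsSessionEventUnion` and `BetaManagedAgentsStreamSessionEventsUnion` are unions. The following is a minimal, standard-library-only sketch of how such a union can be dispatched on each event's `type` discriminator. The `type`, `id`, and `stop_reason` fields and the strings `agent.message` and `session.status_idle` match the session event stream. The structs are simplified stand-ins, not the SDK's definitions. Check the linked types for the real fields and accessors.

```go
package main

import (
	"encoding/json"
	"fmt"
)

// agentMessage is a hypothetical stand-in for an agent message event.
type agentMessage struct {
	ID string `json:"id"`
}

// statusIdle is a hypothetical stand-in for a session idle event.
// The event reports why the session stopped.
type statusIdle struct {
	StopReason struct {
		Type string `json:"type"`
	} `json:"stop_reason"`
}

// unknownEvent records the type of any event this program does not handle.
type unknownEvent struct {
	Type string
}

// decodeEvent reads the discriminator first, then decodes the matching variant.
func decodeEvent(raw []byte) (any, error) {
	var head struct {
		Type string `json:"type"`
	}
	if err := json.Unmarshal(raw, &head); err != nil {
		return nil, err
	}
	switch head.Type {
	case "agent.message":
		var e agentMessage
		err := json.Unmarshal(raw, &e)
		return e, err
	case "session.status_idle":
		var e statusIdle
		err := json.Unmarshal(raw, &e)
		return e, err
	default:
		return unknownEvent{Type: head.Type}, nil
	}
}

// describe uses a type switch to handle each decoded variant.
func describe(event any) string {
	switch e := event.(type) {
	case agentMessage:
		return "message " + e.ID
	case statusIdle:
		return "idle: " + e.StopReason.Type
	case unknownEvent:
		return "ignored " + e.Type
	default:
		return "unexpected value"
	}
}

func main() {
	// Hypothetical payloads, not captured API output.
	payloads := []string{
		`{"type":"agent.message","id":"sevt_1"}`,
		`{"type":"session.status_idle","stop_reason":{"type":"end_turn"}}`,
		`{"type":"some.future_event"}`,
	}
	for _, p := range payloads {
		event, err := decodeEvent([]byte(p))
		if err != nil {
			fmt.Println("decode error:", err)
			continue
		}
		fmt.Println(describe(event))
	}
}
```

The `default` branch lets the consumer skip variants it does not handle instead of failing on them, which helps when only a few of the listed events are relevant.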

Methods:

- <code title="get /v1/sessions/{session_id}/events">client.Beta.Sessions.Events.<a href="https://pkg.go.dev/github.com/anthropics/anthropic-sdk-go/v2#BetaSessionEventService.List">List</a>(ctx <a href="https://pkg.go.dev/context">context</a>.<a href="https://pkg.go.dev/context#Context">Context</a>, sessionID <a href="https://pkg.go.dev/builtin#string">string</a>, params <a href="https://pkg.go.dev/github.com/anthropics/anthropic-sdk-go/v2">anthropic</a>.<a href="https://pkg.go.dev/github.com/anthropics/anthropic-sdk-go/v2#BetaSessionEventListParams">BetaSessionEventListParams</a>) (\*<a href="https://pkg.go.dev/github.com/anthropics/anthropic-sdk-go/v2/packages/pagination">pagination</a>.<a href="https://pkg.go.dev/github.com/anthropics/anthropic-sdk-go/v2/packages/pagination#PageCursor">PageCursor</a>[<a href="https://pkg.go.dev/github.com/anthropics/anthropic-sdk-go/v2">anthropic</a>.<a href="https://pkg.go.dev/github.com/anthropics/anthropic-sdk-go/v2#BetaManagedAgentsSessionEventUnion">BetaManagedAgentsSessionEventUnion</a>], <a href="https://pkg.go.dev/builtin#error">error</a>)</code>
- <code title="post /v1/sessions/{session_id}/events">client.Beta.Sessions.Events.<a href="https://pkg.go.dev/github.com/anthropics/anthropic-sdk-go/v2#BetaSessionEventService.Send">Send</a>(ctx <a href="https://pkg.go.dev/context">context</a>.<a href="https://pkg.go.dev/context#Context">Context</a>, sessionID <a href="https://pkg.go.dev/builtin#string">string</a>, params <a href="https://pkg.go.dev/github.com/anthropics/anthropic-sdk-go/v2">anthropic</a>.<a href="https://pkg.go.dev/github.com/anthropics/anthropic-sdk-go/v2#BetaSessionEventSendParams">BetaSessionEventSendParams</a>) (\*<a href="https://pkg.go.dev/github.com/anthropics/anthropic-sdk-go/v2">anthropic</a>.<a href="https://pkg.go.dev/github.com/anthropics/anthropic-sdk-go/v2#BetaManagedAgentsSendSessionEvents">BetaManagedAgentsSendSessionEvents</a>, <a href="https://pkg.go.dev/builtin#error">error</a>)</code>
- <code title="get /v1/sessions/{session_id}/events/stream">client.Beta.Sessions.Events.<a href="https://pkg.go.dev/github.com/anthropics/anthropic-sdk-go/v2#BetaSessionEventService.StreamEvents">StreamEvents</a>(ctx <a href="https://pkg.go.dev/context">context</a>.<a href="https://pkg.go.dev/context#Context">Context</a>, sessionID <a href="https://pkg.go.dev/builtin#string">string</a>, params <a href="https://pkg.go.dev/github.com/anthropics/anthropic-sdk-go/v2">anthropic</a>.<a href="https://pkg.go.dev/github.com/anthropics/anthropic-sdk-go/v2#BetaSessionEventStreamParams">BetaSessionEventStreamParams</a>) \*<a href="https://pkg.go.dev/github.com/anthropics/anthropic-sdk-go/v2/packages/ssestream">ssestream</a>.<a href="https://pkg.go.dev/github.com/anthropics/anthropic-sdk-go/v2/packages/ssestream#Stream">Stream</a>[<a href="https://pkg.go.dev/github.com/anthropics/anthropic-sdk-go/v2">anthropic</a>.<a href="https://pkg.go.dev/github.com/anthropics/anthropic-sdk-go/v2#BetaManagedAgentsStreamSessionEventsUnion">BetaManagedAgentsStreamSessionEventsUnion</a>]</code>

### Resources

Response Types:

- <a href="https://pkg.go.dev/github.com/anthropics/anthropic-sdk-go/v2">anthropic</a>.<a href="https://pkg.go.dev/github.com/anthropics/anthropic-sdk-go/v2#BetaManagedAgentsDeleteSessionResource">BetaManagedAgentsDeleteSessionResource</a>
- <a href="https://pkg.go.dev/github.com/anthropics/anthropic-sdk-go/v2">anthropic</a>.<a href="https://pkg.go.dev/github.com/anthropics/anthropic-sdk-go/v2#BetaManagedAgentsFileResource">BetaManagedAgentsFileResource</a>
- <a href="https://pkg.go.dev/github.com/anthropics/anthropic-sdk-go/v2">anthropic</a>.<a href="https://pkg.go.dev/github.com/anthropics/anthropic-sdk-go/v2#BetaManagedAgentsGitHubRepositoryResource">BetaManagedAgentsGitHubRepositoryResource</a>
- <a href="https://pkg.go.dev/github.com/anthropics/anthropic-sdk-go/v2">anthropic</a>.<a href="https://pkg.go.dev/github.com/anthropics/anthropic-sdk-go/v2#BetaManagedAgentsMemoryStoreResource">BetaManagedAgentsMemoryStoreResource</a>
- <a href="https://pkg.go.dev/github.com/anthropics/anthropic-sdk-go/v2">anthropic</a>.<a href="https://pkg.go.dev/github.com/anthropics/anthropic-sdk-go/v2#BetaManagedAgentsSessionResourceUnion">BetaManagedAgentsSessionResourceUnion</a>
- <a href="https://pkg.go.dev/github.com/anthropics/anthropic-sdk-go/v2">anthropic</a>.<a href="https://pkg.go.dev/github.com/anthropics/anthropic-sdk-go/v2#BetaSessionResourceGetResponseUnion">BetaSessionResourceGetResponseUnion</a>
- <a href="https://pkg.go.dev/github.com/anthropics/anthropic-sdk-go/v2">anthropic</a>.<a href="https://pkg.go.dev/github.com/anthropics/anthropic-sdk-go/v2#BetaSessionResourceUpdateResponseUnion">BetaSessionResourceUpdateResponseUnion</a>

Methods:

- <code title="get /v1/sessions/{session_id}/resources/{resource_id}">client.Beta.Sessions.Resources.<a href="https://pkg.go.dev/github.com/anthropics/anthropic-sdk-go/v2#BetaSessionResourceService.Get">Get</a>(ctx <a href="https://pkg.go.dev/context">context</a>.<a href="https://pkg.go.dev/context#Context">Context</a>, resourceID <a href="https://pkg.go.dev/builtin#string">string</a>, params <a href="https://pkg.go.dev/github.com/anthropics/anthropic-sdk-go/v2">anthropic</a>.<a href="https://pkg.go.dev/github.com/anthropics/anthropic-sdk-go/v2#BetaSessionResourceGetParams">BetaSessionResourceGetParams</a>) (\*<a href="https://pkg.go.dev/github.com/anthropics/anthropic-sdk-go/v2">anthropic</a>.<a href="https://pkg.go.dev/github.com/anthropics/anthropic-sdk-go/v2#BetaSessionResourceGetResponseUnion">BetaSessionResourceGetResponseUnion</a>, <a href="https://pkg.go.dev/builtin#error">error</a>)</code>
- <code title="post /v1/sessions/{session_id}/resources/{resource_id}">client.Beta.Sessions.Resources.<a href="https://pkg.go.dev/github.com/anthropics/anthropic-sdk-go/v2#BetaSessionResourceService.Update">Update</a>(ctx <a href="https://pkg.go.dev/context">context</a>.<a href="https://pkg.go.dev/context#Context">Context</a>, resourceID <a href="https://pkg.go.dev/builtin#string">string</a>, params <a href="https://pkg.go.dev/github.com/anthropics/anthropic-sdk-go/v2">anthropic</a>.<a href="https://pkg.go.dev/github.com/anthropics/anthropic-sdk-go/v2#BetaSessionResourceUpdateParams">BetaSessionResourceUpdateParams</a>) (\*<a href="https://pkg.go.dev/github.com/anthropics/anthropic-sdk-go/v2">anthropic</a>.<a href="https://pkg.go.dev/github.com/anthropics/anthropic-sdk-go/v2#BetaSessionResourceUpdateResponseUnion">BetaSessionResourceUpdateResponseUnion</a>, <a href="https://pkg.go.dev/builtin#error">error</a>)</code>
- <code title="get /v1/sessions/{session_id}/resources">client.Beta.Sessions.Resources.<a href="https://pkg.go.dev/github.com/anthropics/anthropic-sdk-go/v2#BetaSessionResourceService.List">List</a>(ctx <a href="https://pkg.go.dev/context">context</a>.<a href="https://pkg.go.dev/context#Context">Context</a>, sessionID <a href="https://pkg.go.dev/builtin#string">string</a>, params <a href="https://pkg.go.dev/github.com/anthropics/anthropic-sdk-go/v2">anthropic</a>.<a href="https://pkg.go.dev/github.com/anthropics/anthropic-sdk-go/v2#BetaSessionResourceListParams">BetaSessionResourceListParams</a>) (\*<a href="https://pkg.go.dev/github.com/anthropics/anthropic-sdk-go/v2/packages/pagination">pagination</a>.<a href="https://pkg.go.dev/github.com/anthropics/anthropic-sdk-go/v2/packages/pagination#PageCursor">PageCursor</a>[<a href="https://pkg.go.dev/github.com/anthropics/anthropic-sdk-go/v2">anthropic</a>.<a href="https://pkg.go.dev/github.com/anthropics/anthropic-sdk-go/v2#BetaManagedAgentsSessionResourceUnion">BetaManagedAgentsSessionResourceUnion</a>], <a href="https://pkg.go.dev/builtin#error">error</a>)</code>
- <code title="delete /v1/sessions/{session_id}/resources/{resource_id}">client.Beta.Sessions.Resources.<a href="https://pkg.go.dev/github.com/anthropics/anthropic-sdk-go/v2#BetaSessionResourceService.Delete">Delete</a>(ctx <a href="https://pkg.go.dev/context">context</a>.<a href="https://pkg.go.dev/context#Context">Context</a>, resourceID <a href="https://pkg.go.dev/builtin#string">string</a>, params <a href="https://pkg.go.dev/github.com/anthropics/anthropic-sdk-go/v2">anthropic</a>.<a href="https://pkg.go.dev/github.com/anthropics/anthropic-sdk-go/v2#BetaSessionResourceDeleteParams">BetaSessionResourceDeleteParams</a>) (\*<a href="https://pkg.go.dev/github.com/anthropics/anthropic-sdk-go/v2">anthropic</a>.<a href="https://pkg.go.dev/github.com/anthropics/anthropic-sdk-go/v2#BetaManagedAgentsDeleteSessionResource">BetaManagedAgentsDeleteSessionResource</a>, <a href="https://pkg.go.dev/builtin#error">error</a>)</code>
- <code title="post /v1/sessions/{session_id}/resources">client.Beta.Sessions.Resources.<a href="https://pkg.go.dev/github.com/anthropics/anthropic-sdk-go/v2#BetaSessionResourceService.Add">Add</a>(ctx <a href="https://pkg.go.dev/context">context</a>.<a href="https://pkg.go.dev/context#Context">Context</a>, sessionID <a href="https://pkg.go.dev/builtin#string">string</a>, params <a href="https://pkg.go.dev/github.com/anthropics/anthropic-sdk-go/v2">anthropic</a>.<a href="https://pkg.go.dev/github.com/anthropics/anthropic-sdk-go/v2#BetaSessionResourceAddParams">BetaSessionResourceAddParams</a>) (\*<a href="https://pkg.go.dev/github.com/anthropics/anthropic-sdk-go/v2">anthropic</a>.<a href="https://pkg.go.dev/github.com/anthropics/anthropic-sdk-go/v2#BetaManagedAgentsFileResource">BetaManagedAgentsFileResource</a>, <a href="https://pkg.go.dev/builtin#error">error</a>)</code>
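
`List` and `Add` take `sessionID` as a positional argument, while `Get`, `Update`, and `Delete` take only `resourceID` even though their routes also contain `{session_id}`. The session ID therefore likely travels in the params struct. This sketch shows how the two route shapes could be assembled under that assumption; `resourceParams`, its `SessionID` field, both helper functions, and the sample IDs are hypothetical.

```go
package main

import (
	"errors"
	"fmt"
	"net/url"
)

// resourceParams is hypothetical. Assumption: the Get, Update, and Delete
// params structs carry the parent session ID in a field like this one.
type resourceParams struct {
	SessionID string
}

// collectionPath builds the route used by List and Add.
func collectionPath(sessionID string) (string, error) {
	if sessionID == "" {
		return "", errors.New("missing session ID")
	}
	return fmt.Sprintf("/v1/sessions/%s/resources", url.PathEscape(sessionID)), nil
}

// itemPath builds the route used by Get, Update, and Delete, taking the
// session ID from params and the resource ID from the positional argument.
func itemPath(resourceID string, params resourceParams) (string, error) {
	base, err := collectionPath(params.SessionID)
	if err != nil {
		return "", err
	}
	if resourceID == "" {
		return "", errors.New("missing resource ID")
	}
	return base + "/" + url.PathEscape(resourceID), nil
}

func main() {
	path, err := itemPath("res_1", resourceParams{SessionID: "sess_1"})
	if err != nil {
		fmt.Println("error:", err)
		return
	}
	fmt.Println(path) // prints /v1/sessions/sess_1/resources/res_1
}
```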

### Threads

Params Types:

- <a href="https://pkg.go.dev/github.com/anthropics/anthropic-sdk-go/v2">anthropic</a>.<a href="https://pkg.go.dev/github.com/anthropics/anthropic-sdk-go/v2#BetaManagedAgentsSessionThreadStatus">BetaManagedAgentsSessionThreadStatus</a>

Response Types:

- <a href="https://pkg.go.dev/github.com/anthropics/anthropic-sdk-go/v2">anthropic</a>.<a href="https://pkg.go.dev/github.com/anthropics/anthropic-sdk-go/v2#BetaManagedAgentsInlineAgent">BetaManagedAgentsInlineAgent</a>
- <a href="https://pkg.go.dev/github.com/anthropics/anthropic-sdk-go/v2">anthropic</a>.<a href="https://pkg.go.dev/github.com/anthropics/anthropic-sdk-go/v2#BetaManagedAgentsSessionThread">BetaManagedAgentsSessionThread</a>
- <a href="https://pkg.go.dev/github.com/anthropics/anthropic-sdk-go/v2">anthropic</a>.<a href="https://pkg.go.dev/github.com/anthropics/anthropic-sdk-go/v2#BetaManagedAgentsSessionThreadStats">BetaManagedAgentsSessionThreadStats</a>
- <a href="https://pkg.go.dev/github.com/anthropics/anthropic-sdk-go/v2">anthropic</a>.<a href="https://pkg.go.dev/github.com/anthropics/anthropic-sdk-go/v2#BetaManagedAgentsSessionThreadStatus">BetaManagedAgentsSessionThreadStatus</a>
- <a href="https://pkg.go.dev/github.com/anthropics/anthropic-sdk-go/v2">anthropic</a>.<a href="https://pkg.go.dev/github.com/anthropics/anthropic-sdk-go/v2#BetaManagedAgentsSessionThreadUsage">BetaManagedAgentsSessionThreadUsage</a>
- <a href="https://pkg.go.dev/github.com/anthropics/anthropic-sdk-go/v2">anthropic</a>.<a href="https://pkg.go.dev/github.com/anthropics/anthropic-sdk-go/v2#BetaManagedAgentsStreamSessionThreadEventsUnion">BetaManagedAgentsStreamSessionThreadEventsUnion</a>

Methods:

- <code title="get /v1/sessions/{session_id}/threads/{thread_id}">client.Beta.Sessions.Threads.<a href="https://pkg.go.dev/github.com/anthropics/anthropic-sdk-go/v2#BetaSessionThreadService.Get">Get</a>(ctx <a href="https://pkg.go.dev/context">context</a>.<a href="https://pkg.go.dev/context#Context">Context</a>, threadID <a href="https://pkg.go.dev/builtin#string">string</a>, params <a href="https://pkg.go.dev/github.com/anthropics/anthropic-sdk-go/v2">anthropic</a>.<a href="https://pkg.go.dev/github.com/anthropics/anthropic-sdk-go/v2#BetaSessionThreadGetParams">BetaSessionThreadGetParams</a>) (\*<a href="https://pkg.go.dev/github.com/anthropics/anthropic-sdk-go/v2">anthropic</a>.<a href="https://pkg.go.dev/github.com/anthropics/anthropic-sdk-go/v2#BetaManagedAgentsSessionThread">BetaManagedAgentsSessionThread</a>, <a href="https://pkg.go.dev/builtin#error">error</a>)</code>
- <code title="get /v1/sessions/{session_id}/threads">client.Beta.Sessions.Threads.<a href="https://pkg.go.dev/github.com/anthropics/anthropic-sdk-go/v2#BetaSessionThreadService.List">List</a>(ctx <a href="https://pkg.go.dev/context">context</a>.<a href="https://pkg.go.dev/context#Context">Context</a>, sessionID <a href="https://pkg.go.dev/builtin#string">string</a>, params <a href="https://pkg.go.dev/github.com/anthropics/anthropic-sdk-go/v2">anthropic</a>.<a href="https://pkg.go.dev/github.com/anthropics/anthropic-sdk-go/v2#BetaSessionThreadListParams">BetaSessionThreadListParams</a>) (\*<a href="https://pkg.go.dev/github.com/anthropics/anthropic-sdk-go/v2/packages/pagination">pagination</a>.<a href="https://pkg.go.dev/github.com/anthropics/anthropic-sdk-go/v2/packages/pagination#PageCursor">PageCursor</a>[<a href="https://pkg.go.dev/github.com/anthropics/anthropic-sdk-go/v2">anthropic</a>.<a href="https://pkg.go.dev/github.com/anthropics/anthropic-sdk-go/v2#BetaManagedAgentsSessionThread">BetaManagedAgentsSessionThread</a>], <a href="https://pkg.go.dev/builtin#error">error</a>)</code>
- <code title="post /v1/sessions/{session_id}/threads/{thread_id}/archive">client.Beta.Sessions.Threads.<a href="https://pkg.go.dev/github.com/anthropics/anthropic-sdk-go/v2#BetaSessionThreadService.Archive">Archive</a>(ctx <a href="https://pkg.go.dev/context">context</a>.<a href="https://pkg.go.dev/context#Context">Context</a>, threadID <a href="https://pkg.go.dev/builtin#string">string</a>, params <a href="https://pkg.go.dev/github.com/anthropics/anthropic-sdk-go/v2">anthropic</a>.<a href="https://pkg.go.dev/github.com/anthropics/anthropic-sdk-go/v2#BetaSessionThreadArchiveParams">BetaSessionThreadArchiveParams</a>) (\*<a href="https://pkg.go.dev/github.com/anthropics/anthropic-sdk-go/v2">anthropic</a>.<a href="https://pkg.go.dev/github.com/anthropics/anthropic-sdk-go/v2#BetaManagedAgentsSessionThread">BetaManagedAgentsSessionThread</a>, <a href="https://pkg.go.dev/builtin#error">error</a>)</code>

#### Events

Methods:

- <code title="get /v1/sessions/{session_id}/threads/{thread_id}/events">client.Beta.Sessions.Threads.Events.<a href="https://pkg.go.dev/github.com/anthropics/anthropic-sdk-go/v2#BetaSessionThreadEventService.List">List</a>(ctx <a href="https://pkg.go.dev/context">context</a>.<a href="https://pkg.go.dev/context#Context">Context</a>, threadID <a href="https://pkg.go.dev/builtin#string">string</a>, params <a href="https://pkg.go.dev/github.com/anthropics/anthropic-sdk-go/v2">anthropic</a>.<a href="https://pkg.go.dev/github.com/anthropics/anthropic-sdk-go/v2#BetaSessionThreadEventListParams">BetaSessionThreadEventListParams</a>) (\*<a href="https://pkg.go.dev/github.com/anthropics/anthropic-sdk-go/v2/packages/pagination">pagination</a>.<a href="https://pkg.go.dev/github.com/anthropics/anthropic-sdk-go/v2/packages/pagination#PageCursor">PageCursor</a>[<a href="https://pkg.go.dev/github.com/anthropics/anthropic-sdk-go/v2">anthropic</a>.<a href="https://pkg.go.dev/github.com/anthropics/anthropic-sdk-go/v2#BetaManagedAgentsSessionEventUnion">BetaManagedAgentsSessionEventUnion</a>], <a href="https://pkg.go.dev/builtin#error">error</a>)</code>
- <code title="get /v1/sessions/{session_id}/threads/{thread_id}/stream">client.Beta.Sessions.Threads.Events.<a href="https://pkg.go.dev/github.com/anthropics/anthropic-sdk-go/v2#BetaSessionThreadEventService.StreamEvents">StreamEvents</a>(ctx <a href="https://pkg.go.dev/context">context</a>.<a href="https://pkg.go.dev/context#Context">Context</a>, threadID <a href="https://pkg.go.dev/builtin#string">string</a>, params <a href="https://pkg.go.dev/github.com/anthropics/anthropic-sdk-go/v2">anthropic</a>.<a href="https://pkg.go.dev/github.com/anthropics/anthropic-sdk-go/v2#BetaSessionThreadEventStreamParams">BetaSessionThreadEventStreamParams</a>) \*<a href="https://pkg.go.dev/github.com/anthropics/anthropic-sdk-go/v2/packages/ssestream">ssestream</a>.<a href="https://pkg.go.dev/github.com/anthropics/anthropic-sdk-go/v2/packages/ssestream#Stream">Stream</a>[<a href="https://pkg.go.dev/github.com/anthropics/anthropic-sdk-go/v2">anthropic</a>.<a href="https://pkg.go.dev/github.com/anthropics/anthropic-sdk-go/v2#BetaManagedAgentsStreamSessionThreadEventsUnion">BetaManagedAgentsStreamSessionThreadEventsUnion</a>]</code>
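
One way to combine these two methods is to open the stream first, fetch past events with `List`, and then drop any event seen twice. The sketch below shows only that merge step. It assumes every event has a unique ID and that listed and streamed events (which use different union types) have been mapped to one shape; `event`, `replay`, and the sample IDs are hypothetical.

```go
package main

import "fmt"

// event is hypothetical. Assumption: events carry a unique ID that is the
// same whether the event was listed or streamed.
type event struct {
	ID string
}

// replay handles the listed history first, then live events until the
// channel closes, skipping any ID that was already handled.
func replay(history []event, live <-chan event, handle func(event)) {
	seen := make(map[string]struct{}, len(history))
	emit := func(ev event) {
		if _, dup := seen[ev.ID]; dup {
			return
		}
		seen[ev.ID] = struct{}{}
		handle(ev)
	}
	for _, ev := range history {
		emit(ev)
	}
	for ev := range live {
		emit(ev)
	}
}

func main() {
	history := []event{{ID: "e1"}, {ID: "e2"}}

	// e2 arrives in both sources because the stream was opened first.
	live := make(chan event, 2)
	live <- event{ID: "e2"}
	live <- event{ID: "e3"}
	close(live)

	// Prints e1, e2, e3, one per line.
	replay(history, live, func(ev event) { fmt.Println(ev.ID) })
}
```

Opening the stream before listing accepts some duplicates in exchange for not missing events emitted between the two calls.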

## Deployments

Params Types:

- <a href="https://pkg.go.dev/github.com/anthropics/anthropic-sdk-go/v2">anthropic</a>.<a href="https://pkg.go.dev/github.com/anthropics/anthropic-sdk-go/v2#BetaManagedAgentsDeploymentInitialEventParamsUnion">BetaManagedAgentsDeploymentInitialEventParamsUnion</a>
- <a href="https://pkg.go.dev/github.com/anthropics/anthropic-sdk-go/v2">anthropic</a>.<a href="https://pkg.go.dev/github.com/anthropics/anthropic-sdk-go/v2#BetaManagedAgentsDeploymentStatus">BetaManagedAgentsDeploymentStatus</a>
- <a href="https://pkg.go.dev/github.com/anthropics/anthropic-sdk-go/v2">anthropic</a>.<a href="https://pkg.go.dev/github.com/anthropics/anthropic-sdk-go/v2#BetaManagedAgentsScheduleParams">BetaManagedAgentsScheduleParams</a>

Response Types:

- <a href="https://pkg.go.dev/github.com/anthropics/anthropic-sdk-go/v2">anthropic</a>.<a href="https://pkg.go.dev/github.com/anthropics/anthropic-sdk-go/v2#BetaManagedAgentsAgentArchivedDeploymentPausedReasonErrorObject">BetaManagedAgentsAgentArchivedDeploymentPausedReasonErrorObject</a>
- <a href="https://pkg.go.dev/github.com/anthropics/anthropic-sdk-go/v2">anthropic</a>.<a href="https://pkg.go.dev/github.com/anthropics/anthropic-sdk-go/v2#BetaManagedAgentsDeployment">BetaManagedAgentsDeployment</a>
- <a href="https://pkg.go.dev/github.com/anthropics/anthropic-sdk-go/v2">anthropic</a>.<a href="https://pkg.go.dev/github.com/anthropics/anthropic-sdk-go/v2#BetaManagedAgentsDeploymentInitialEventUnion">BetaManagedAgentsDeploymentInitialEventUnion</a>
- <a href="https://pkg.go.dev/github.com/anthropics/anthropic-sdk-go/v2">anthropic</a>.<a href="https://pkg.go.dev/github.com/anthropics/anthropic-sdk-go/v2#BetaManagedAgentsDeploymentPausedReasonUnion">BetaManagedAgentsDeploymentPausedReasonUnion</a>
- <a href="https://pkg.go.dev/github.com/anthropics/anthropic-sdk-go/v2">anthropic</a>.<a href="https://pkg.go.dev/github.com/anthropics/anthropic-sdk-go/v2#BetaManagedAgentsDeploymentPausedReasonErrorObjectUnion">BetaManagedAgentsDeploymentPausedReasonErrorObjectUnion</a>
- <a href="https://pkg.go.dev/github.com/anthropics/anthropic-sdk-go/v2">anthropic</a>.<a href="https://pkg.go.dev/github.com/anthropics/anthropic-sdk-go/v2#BetaManagedAgentsDeploymentStatus">BetaManagedAgentsDeploymentStatus</a>
- <a href="https://pkg.go.dev/github.com/anthropics/anthropic-sdk-go/v2">anthropic</a>.<a href="https://pkg.go.dev/github.com/anthropics/anthropic-sdk-go/v2#BetaManagedAgentsDeploymentSystemMessageEvent">BetaManagedAgentsDeploymentSystemMessageEvent</a>
- <a href="https://pkg.go.dev/github.com/anthropics/anthropic-sdk-go/v2">anthropic</a>.<a href="https://pkg.go.dev/github.com/anthropics/anthropic-sdk-go/v2#BetaManagedAgentsDeploymentUserDefineOutcomeEvent">BetaManagedAgentsDeploymentUserDefineOutcomeEvent</a>
- <a href="https://pkg.go.dev/github.com/anthropics/anthropic-sdk-go/v2">anthropic</a>.<a href="https://pkg.go.dev/github.com/anthropics/anthropic-sdk-go/v2#BetaManagedAgentsDeploymentUserMessageEvent">BetaManagedAgentsDeploymentUserMessageEvent</a>
- <a href="https://pkg.go.dev/github.com/anthropics/anthropic-sdk-go/v2">anthropic</a>.<a href="https://pkg.go.dev/github.com/anthropics/anthropic-sdk-go/v2#BetaManagedAgentsEnvironmentArchivedDeploymentPausedReasonErrorObject">BetaManagedAgentsEnvironmentArchivedDeploymentPausedReasonErrorObject</a>
- <a href="https://pkg.go.dev/github.com/anthropics/anthropic-sdk-go/v2">anthropic</a>.<a href="https://pkg.go.dev/github.com/anthropics/anthropic-sdk-go/v2#BetaManagedAgentsEnvironmentNotFoundDeploymentPausedReasonErrorObject">BetaManagedAgentsEnvironmentNotFoundDeploymentPausedReasonErrorObject</a>
- <a href="https://pkg.go.dev/github.com/anthropics/anthropic-sdk-go/v2">anthropic</a>.<a href="https://pkg.go.dev/github.com/anthropics/anthropic-sdk-go/v2#BetaManagedAgentsErrorDeploymentPausedReason">BetaManagedAgentsErrorDeploymentPausedReason</a>
- <a href="https://pkg.go.dev/github.com/anthropics/anthropic-sdk-go/v2">anthropic</a>.<a href="https://pkg.go.dev/github.com/anthropics/anthropic-sdk-go/v2#BetaManagedAgentsFileNotFoundDeploymentPausedReasonErrorObject">BetaManagedAgentsFileNotFoundDeploymentPausedReasonErrorObject</a>
- <a href="https://pkg.go.dev/github.com/anthropics/anthropic-sdk-go/v2">anthropic</a>.<a href="https://pkg.go.dev/github.com/anthropics/anthropic-sdk-go/v2#BetaManagedAgentsFileResourceConfig">BetaManagedAgentsFileResourceConfig</a>
- <a href="https://pkg.go.dev/github.com/anthropics/anthropic-sdk-go/v2">anthropic</a>.<a href="https://pkg.go.dev/github.com/anthropics/anthropic-sdk-go/v2#BetaManagedAgentsGitHubRepositoryResourceConfig">BetaManagedAgentsGitHubRepositoryResourceConfig</a>
- <a href="https://pkg.go.dev/github.com/anthropics/anthropic-sdk-go/v2">anthropic</a>.<a href="https://pkg.go.dev/github.com/anthropics/anthropic-sdk-go/v2#BetaManagedAgentsManualDeploymentPausedReason">BetaManagedAgentsManualDeploymentPausedReason</a>
- <a href="https://pkg.go.dev/github.com/anthropics/anthropic-sdk-go/v2">anthropic</a>.<a href="https://pkg.go.dev/github.com/anthropics/anthropic-sdk-go/v2#BetaManagedAgentsMCPEgressBlockedDeploymentPausedReasonErrorObject">BetaManagedAgentsMCPEgressBlockedDeploymentPausedReasonErrorObject</a>
- <a href="https://pkg.go.dev/github.com/anthropics/anthropic-sdk-go/v2">anthropic</a>.<a href="https://pkg.go.dev/github.com/anthropics/anthropic-sdk-go/v2#BetaManagedAgentsMemoryStoreArchivedDeploymentPausedReasonErrorObject">BetaManagedAgentsMemoryStoreArchivedDeploymentPausedReasonErrorObject</a>
- <a href="https://pkg.go.dev/github.com/anthropics/anthropic-sdk-go/v2">anthropic</a>.<a href="https://pkg.go.dev/github.com/anthropics/anthropic-sdk-go/v2#BetaManagedAgentsMemoryStoreResourceConfig">BetaManagedAgentsMemoryStoreResourceConfig</a>
- <a href="https://pkg.go.dev/github.com/anthropics/anthropic-sdk-go/v2">anthropic</a>.<a href="https://pkg.go.dev/github.com/anthropics/anthropic-sdk-go/v2#BetaManagedAgentsOrganizationDisabledDeploymentPausedReasonErrorObject">BetaManagedAgentsOrganizationDisabledDeploymentPausedReasonErrorObject</a>
- <a href="https://pkg.go.dev/github.com/anthropics/anthropic-sdk-go/v2">anthropic</a>.<a href="https://pkg.go.dev/github.com/anthropics/anthropic-sdk-go/v2#BetaManagedAgentsSchedule">BetaManagedAgentsSchedule</a>
- <a href="https://pkg.go.dev/github.com/anthropics/anthropic-sdk-go/v2">anthropic</a>.<a href="https://pkg.go.dev/github.com/anthropics/anthropic-sdk-go/v2#BetaManagedAgentsSelfHostedResourcesUnsupportedDeploymentPausedReasonErrorObject">BetaManagedAgentsSelfHostedResourcesUnsupportedDeploymentPausedReasonErrorObject</a>
- <a href="https://pkg.go.dev/github.com/anthropics/anthropic-sdk-go/v2">anthropic</a>.<a href="https://pkg.go.dev/github.com/anthropics/anthropic-sdk-go/v2#BetaManagedAgentsSessionResourceConfigUnion">BetaManagedAgentsSessionResourceConfigUnion</a>
- <a href="https://pkg.go.dev/github.com/anthropics/anthropic-sdk-go/v2">anthropic</a>.<a href="https://pkg.go.dev/github.com/anthropics/anthropic-sdk-go/v2#BetaManagedAgentsSessionResourceNotFoundDeploymentPausedReasonErrorObject">BetaManagedAgentsSessionResourceNotFoundDeploymentPausedReasonErrorObject</a>
- <a href="https://pkg.go.dev/github.com/anthropics/anthropic-sdk-go/v2">anthropic</a>.<a href="https://pkg.go.dev/github.com/anthropics/anthropic-sdk-go/v2#BetaManagedAgentsSkillNotFoundDeploymentPausedReasonErrorObject">BetaManagedAgentsSkillNotFoundDeploymentPausedReasonErrorObject</a>
- <a href="https://pkg.go.dev/github.com/anthropics/anthropic-sdk-go/v2">anthropic</a>.<a href="https://pkg.go.dev/github.com/anthropics/anthropic-sdk-go/v2#BetaManagedAgentsUnknownDeploymentPausedReasonErrorObject">BetaManagedAgentsUnknownDeploymentPausedReasonErrorObject</a>
- <a href="https://pkg.go.dev/github.com/anthropics/anthropic-sdk-go/v2">anthropic</a>.<a href="https://pkg.go.dev/github.com/anthropics/anthropic-sdk-go/v2#BetaManagedAgentsVaultArchivedDeploymentPausedReasonErrorObject">BetaManagedAgentsVaultArchivedDeploymentPausedReasonErrorObject</a>
- <a href="https://pkg.go.dev/github.com/anthropics/anthropic-sdk-go/v2">anthropic</a>.<a href="https://pkg.go.dev/github.com/anthropics/anthropic-sdk-go/v2#BetaManagedAgentsVaultNotFoundDeploymentPausedReasonErrorObject">BetaManagedAgentsVaultNotFoundDeploymentPausedReasonErrorObject</a>
- <a href="https://pkg.go.dev/github.com/anthropics/anthropic-sdk-go/v2">anthropic</a>.<a href="https://pkg.go.dev/github.com/anthropics/anthropic-sdk-go/v2#BetaManagedAgentsWorkspaceArchivedDeploymentPausedReasonErrorObject">BetaManagedAgentsWorkspaceArchivedDeploymentPausedReasonErrorObject</a>

Methods:

- <code title="post /v1/deployments">client.Beta.Deployments.<a href="https://pkg.go.dev/github.com/anthropics/anthropic-sdk-go/v2#BetaDeploymentService.New">New</a>(ctx <a href="https://pkg.go.dev/context">context</a>.<a href="https://pkg.go.dev/context#Context">Context</a>, params <a href="https://pkg.go.dev/github.com/anthropics/anthropic-sdk-go/v2">anthropic</a>.<a href="https://pkg.go.dev/github.com/anthropics/anthropic-sdk-go/v2#BetaDeploymentNewParams">BetaDeploymentNewParams</a>) (\*<a href="https://pkg.go.dev/github.com/anthropics/anthropic-sdk-go/v2">anthropic</a>.<a href="https://pkg.go.dev/github.com/anthropics/anthropic-sdk-go/v2#BetaManagedAgentsDeployment">BetaManagedAgentsDeployment</a>, <a href="https://pkg.go.dev/builtin#error">error</a>)</code>
- <code title="get /v1/deployments/{deployment_id}">client.Beta.Deployments.<a href="https://pkg.go.dev/github.com/anthropics/anthropic-sdk-go/v2#BetaDeploymentService.Get">Get</a>(ctx <a href="https://pkg.go.dev/context">context</a>.<a href="https://pkg.go.dev/context#Context">Context</a>, deploymentID <a href="https://pkg.go.dev/builtin#string">string</a>, query <a href="https://pkg.go.dev/github.com/anthropics/anthropic-sdk-go/v2">anthropic</a>.<a href="https://pkg.go.dev/github.com/anthropics/anthropic-sdk-go/v2#BetaDeploymentGetParams">BetaDeploymentGetParams</a>) (\*<a href="https://pkg.go.dev/github.com/anthropics/anthropic-sdk-go/v2">anthropic</a>.<a href="https://pkg.go.dev/github.com/anthropics/anthropic-sdk-go/v2#BetaManagedAgentsDeployment">BetaManagedAgentsDeployment</a>, <a href="https://pkg.go.dev/builtin#error">error</a>)</code>
- <code title="post /v1/deployments/{deployment_id}">client.Beta.Deployments.<a href="https://pkg.go.dev/github.com/anthropics/anthropic-sdk-go/v2#BetaDeploymentService.Update">Update</a>(ctx <a href="https://pkg.go.dev/context">context</a>.<a href="https://pkg.go.dev/context#Context">Context</a>, deploymentID <a href="https://pkg.go.dev/builtin#string">string</a>, params <a href="https://pkg.go.dev/github.com/anthropics/anthropic-sdk-go/v2">anthropic</a>.<a href="https://pkg.go.dev/github.com/anthropics/anthropic-sdk-go/v2#BetaDeploymentUpdateParams">BetaDeploymentUpdateParams</a>) (\*<a href="https://pkg.go.dev/github.com/anthropics/anthropic-sdk-go/v2">anthropic</a>.<a href="https://pkg.go.dev/github.com/anthropics/anthropic-sdk-go/v2#BetaManagedAgentsDeployment">BetaManagedAgentsDeployment</a>, <a href="https://pkg.go.dev/builtin#error">error</a>)</code>
- <code title="get /v1/deployments">client.Beta.Deployments.<a href="https://pkg.go.dev/github.com/anthropics/anthropic-sdk-go/v2#BetaDeploymentService.List">List</a>(ctx <a href="https://pkg.go.dev/context">context</a>.<a href="https://pkg.go.dev/context#Context">Context</a>, params <a href="https://pkg.go.dev/github.com/anthropics/anthropic-sdk-go/v2">anthropic</a>.<a href="https://pkg.go.dev/github.com/anthropics/anthropic-sdk-go/v2#BetaDeploymentListParams">BetaDeploymentListParams</a>) (\*<a href="https://pkg.go.dev/github.com/anthropics/anthropic-sdk-go/v2/packages/pagination">pagination</a>.<a href="https://pkg.go.dev/github.com/anthropics/anthropic-sdk-go/v2/packages/pagination#PageCursor">PageCursor</a>[<a href="https://pkg.go.dev/github.com/anthropics/anthropic-sdk-go/v2">anthropic</a>.<a href="https://pkg.go.dev/github.com/anthropics/anthropic-sdk-go/v2#BetaManagedAgentsDeployment">BetaManagedAgentsDeployment</a>], <a href="https://pkg.go.dev/builtin#error">error</a>)</code>
- <code title="post /v1/deployments/{deployment_id}/archive">client.Beta.Deployments.<a href="https://pkg.go.dev/github.com/anthropics/anthropic-sdk-go/v2#BetaDeploymentService.Archive">Archive</a>(ctx <a href="https://pkg.go.dev/context">context</a>.<a href="https://pkg.go.dev/context#Context">Context</a>, deploymentID <a href="https://pkg.go.dev/builtin#string">string</a>, body <a href="https://pkg.go.dev/github.com/anthropics/anthropic-sdk-go/v2">anthropic</a>.<a href="https://pkg.go.dev/github.com/anthropics/anthropic-sdk-go/v2#BetaDeploymentArchiveParams">BetaDeploymentArchiveParams</a>) (\*<a href="https://pkg.go.dev/github.com/anthropics/anthropic-sdk-go/v2">anthropic</a>.<a href="https://pkg.go.dev/github.com/anthropics/anthropic-sdk-go/v2#BetaManagedAgentsDeployment">BetaManagedAgentsDeployment</a>, <a href="https://pkg.go.dev/builtin#error">error</a>)</code>
- <code title="post /v1/deployments/{deployment_id}/pause">client.Beta.Deployments.<a href="https://pkg.go.dev/github.com/anthropics/anthropic-sdk-go/v2#BetaDeploymentService.Pause">Pause</a>(ctx <a href="https://pkg.go.dev/context">context</a>.<a href="https://pkg.go.dev/context#Context">Context</a>, deploymentID <a href="https://pkg.go.dev/builtin#string">string</a>, body <a href="https://pkg.go.dev/github.com/anthropics/anthropic-sdk-go/v2">anthropic</a>.<a href="https://pkg.go.dev/github.com/anthropics/anthropic-sdk-go/v2#BetaDeploymentPauseParams">BetaDeploymentPauseParams</a>) (\*<a href="https://pkg.go.dev/github.com/anthropics/anthropic-sdk-go/v2">anthropic</a>.<a href="https://pkg.go.dev/github.com/anthropics/anthropic-sdk-go/v2#BetaManagedAgentsDeployment">BetaManagedAgentsDeployment</a>, <a href="https://pkg.go.dev/builtin#error">error</a>)</code>
- <code title="post /v1/deployments/{deployment_id}/run">client.Beta.Deployments.<a href="https://pkg.go.dev/github.com/anthropics/anthropic-sdk-go/v2#BetaDeploymentService.Run">Run</a>(ctx <a href="https://pkg.go.dev/context">context</a>.<a href="https://pkg.go.dev/context#Context">Context</a>, deploymentID <a href="https://pkg.go.dev/builtin#string">string</a>, body <a href="https://pkg.go.dev/github.com/anthropics/anthropic-sdk-go/v2">anthropic</a>.<a href="https://pkg.go.dev/github.com/anthropics/anthropic-sdk-go/v2#BetaDeploymentRunParams">BetaDeploymentRunParams</a>) (\*<a href="https://pkg.go.dev/github.com/anthropics/anthropic-sdk-go/v2">anthropic</a>.<a href="https://pkg.go.dev/github.com/anthropics/anthropic-sdk-go/v2#BetaManagedAgentsDeploymentRun">BetaManagedAgentsDeploymentRun</a>, <a href="https://pkg.go.dev/builtin#error">error</a>)</code>
- <code title="post /v1/deployments/{deployment_id}/unpause">client.Beta.Deployments.<a href="https://pkg.go.dev/github.com/anthropics/anthropic-sdk-go/v2#BetaDeploymentService.Unpause">Unpause</a>(ctx <a href="https://pkg.go.dev/context">context</a>.<a href="https://pkg.go.dev/context#Context">Context</a>, deploymentID <a href="https://pkg.go.dev/builtin#string">string</a>, body <a href="https://pkg.go.dev/github.com/anthropics/anthropic-sdk-go/v2">anthropic</a>.<a href="https://pkg.go.dev/github.com/anthropics/anthropic-sdk-go/v2#BetaDeploymentUnpauseParams">BetaDeploymentUnpauseParams</a>) (\*<a href="https://pkg.go.dev/github.com/anthropics/anthropic-sdk-go/v2">anthropic</a>.<a href="https://pkg.go.dev/github.com/anthropics/anthropic-sdk-go/v2#BetaManagedAgentsDeployment">BetaManagedAgentsDeployment</a>, <a href="https://pkg.go.dev/builtin#error">error</a>)</code>
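
`Pause` and `Unpause` form a natural pair around maintenance work such as an `Update`. The following is a minimal sketch of that pattern, not a required sequence. The `pauser` interface deliberately simplifies the real signatures (it omits the params argument and the returned deployment), and `withPaused`, `recorder`, the 30-second timeout, and the sample ID are hypothetical.

```go
package main

import (
	"context"
	"fmt"
	"time"
)

// pauser is a hypothetical, simplified view of the deployment service.
type pauser interface {
	Pause(ctx context.Context, deploymentID string) error
	Unpause(ctx context.Context, deploymentID string) error
}

// withPaused pauses a deployment, runs work, and always attempts to
// unpause afterwards. An error from work takes precedence over an error
// from Unpause.
func withPaused(ctx context.Context, svc pauser, id string, work func(context.Context) error) (err error) {
	if perr := svc.Pause(ctx, id); perr != nil {
		return fmt.Errorf("pause %s: %w", id, perr)
	}
	defer func() {
		// A fresh context lets Unpause run even if ctx was cancelled.
		// The timeout value is an arbitrary assumption.
		uctx, cancel := context.WithTimeout(context.Background(), 30*time.Second)
		defer cancel()
		if uerr := svc.Unpause(uctx, id); uerr != nil && err == nil {
			err = fmt.Errorf("unpause %s: %w", id, uerr)
		}
	}()
	return work(ctx)
}

// recorder is a hypothetical fake that logs the calls it receives.
type recorder struct{ calls []string }

func (r *recorder) Pause(_ context.Context, id string) error {
	r.calls = append(r.calls, "pause:"+id)
	return nil
}

func (r *recorder) Unpause(_ context.Context, id string) error {
	r.calls = append(r.calls, "unpause:"+id)
	return nil
}

func main() {
	rec := &recorder{}
	err := withPaused(context.Background(), rec, "dep_1", func(context.Context) error {
		rec.calls = append(rec.calls, "update")
		return nil
	})
	fmt.Println(rec.calls, err) // prints [pause:dep_1 update unpause:dep_1] <nil>
}
```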

## DeploymentRuns

Params Types:

- <a href="https://pkg.go.dev/github.com/anthropics/anthropic-sdk-go/v2">anthropic</a>.<a href="https://pkg.go.dev/github.com/anthropics/anthropic-sdk-go/v2#BetaManagedAgentsTriggerType">BetaManagedAgentsTriggerType</a>

Response Types:

- <a href="https://pkg.go.dev/github.com/anthropics/anthropic-sdk-go/v2">anthropic</a>.<a href="https://pkg.go.dev/github.com/anthropics/anthropic-sdk-go/v2#BetaManagedAgentsAgentArchivedRunErrorObject">BetaManagedAgentsAgentArchivedRunErrorObject</a>
- <a href="https://pkg.go.dev/github.com/anthropics/anthropic-sdk-go/v2">anthropic</a>.<a href="https://pkg.go.dev/github.com/anthropics/anthropic-sdk-go/v2#BetaManagedAgentsDeploymentRun">BetaManagedAgentsDeploymentRun</a>
- <a href="https://pkg.go.dev/github.com/anthropics/anthropic-sdk-go/v2">anthropic</a>.<a href="https://pkg.go.dev/github.com/anthropics/anthropic-sdk-go/v2#BetaManagedAgentsEnvironmentArchivedRunErrorObject">BetaManagedAgentsEnvironmentArchivedRunErrorObject</a>
- <a href="https://pkg.go.dev/github.com/anthropics/anthropic-sdk-go/v2">anthropic</a>.<a href="https://pkg.go.dev/github.com/anthropics/anthropic-sdk-go/v2#BetaManagedAgentsEnvironmentNotFoundRunErrorObject">BetaManagedAgentsEnvironmentNotFoundRunErrorObject</a>
- <a href="https://pkg.go.dev/github.com/anthropics/anthropic-sdk-go/v2">anthropic</a>.<a href="https://pkg.go.dev/github.com/anthropics/anthropic-sdk-go/v2#BetaManagedAgentsFileNotFoundRunErrorObject">BetaManagedAgentsFileNotFoundRunErrorObject</a>
- <a href="https://pkg.go.dev/github.com/anthropics/anthropic-sdk-go/v2">anthropic</a>.<a href="https://pkg.go.dev/github.com/anthropics/anthropic-sdk-go/v2#BetaManagedAgentsManualTriggerContext">BetaManagedAgentsManualTriggerContext</a>
- <a href="https://pkg.go.dev/github.com/anthropics/anthropic-sdk-go/v2">anthropic</a>.<a href="https://pkg.go.dev/github.com/anthropics/anthropic-sdk-go/v2#BetaManagedAgentsMCPEgressBlockedRunErrorObject">BetaManagedAgentsMCPEgressBlockedRunErrorObject</a>
- <a href="https://pkg.go.dev/github.com/anthropics/anthropic-sdk-go/v2">anthropic</a>.<a href="https://pkg.go.dev/github.com/anthropics/anthropic-sdk-go/v2#BetaManagedAgentsMemoryStoreArchivedRunErrorObject">BetaManagedAgentsMemoryStoreArchivedRunErrorObject</a>
- <a href="https://pkg.go.dev/github.com/anthropics/anthropic-sdk-go/v2">anthropic</a>.<a href="https://pkg.go.dev/github.com/anthropics/anthropic-sdk-go/v2#BetaManagedAgentsOrganizationDisabledRunErrorObject">BetaManagedAgentsOrganizationDisabledRunErrorObject</a>
- <a href="https://pkg.go.dev/github.com/anthropics/anthropic-sdk-go/v2">anthropic</a>.<a href="https://pkg.go.dev/github.com/anthropics/anthropic-sdk-go/v2#BetaManagedAgentsScheduleTriggerContext">BetaManagedAgentsScheduleTriggerContext</a>
- <a href="https://pkg.go.dev/github.com/anthropics/anthropic-sdk-go/v2">anthropic</a>.<a href="https://pkg.go.dev/github.com/anthropics/anthropic-sdk-go/v2#BetaManagedAgentsSelfHostedResourcesUnsupportedRunErrorObject">BetaManagedAgentsSelfHostedResourcesUnsupportedRunErrorObject</a>
- <a href="https://pkg.go.dev/github.com/anthropics/anthropic-sdk-go/v2">anthropic</a>.<a href="https://pkg.go.dev/github.com/anthropics/anthropic-sdk-go/v2#BetaManagedAgentsSessionCreationRejectedRunErrorObject">BetaManagedAgentsSessionCreationRejectedRunErrorObject</a>
- <a href="https://pkg.go.dev/github.com/anthropics/anthropic-sdk-go/v2">anthropic</a>.<a href="https://pkg.go.dev/github.com/anthropics/anthropic-sdk-go/v2#BetaManagedAgentsSessionRateLimitedRunErrorObject">BetaManagedAgentsSessionRateLimitedRunErrorObject</a>
- <a href="https://pkg.go.dev/github.com/anthropics/anthropic-sdk-go/v2">anthropic</a>.<a href="https://pkg.go.dev/github.com/anthropics/anthropic-sdk-go/v2#BetaManagedAgentsSessionResourceNotFoundRunErrorObject">BetaManagedAgentsSessionResourceNotFoundRunErrorObject</a>
- <a href="https://pkg.go.dev/github.com/anthropics/anthropic-sdk-go/v2">anthropic</a>.<a href="https://pkg.go.dev/github.com/anthropics/anthropic-sdk-go/v2#BetaManagedAgentsSkillNotFoundRunErrorObject">BetaManagedAgentsSkillNotFoundRunErrorObject</a>
- <a href="https://pkg.go.dev/github.com/anthropics/anthropic-sdk-go/v2">anthropic</a>.<a href="https://pkg.go.dev/github.com/anthropics/anthropic-sdk-go/v2#BetaManagedAgentsTriggerContextUnion">BetaManagedAgentsTriggerContextUnion</a>
- <a href="https://pkg.go.dev/github.com/anthropics/anthropic-sdk-go/v2">anthropic</a>.<a href="https://pkg.go.dev/github.com/anthropics/anthropic-sdk-go/v2#BetaManagedAgentsUnknownRunErrorObject">BetaManagedAgentsUnknownRunErrorObject</a>
- <a href="https://pkg.go.dev/github.com/anthropics/anthropic-sdk-go/v2">anthropic</a>.<a href="https://pkg.go.dev/github.com/anthropics/anthropic-sdk-go/v2#BetaManagedAgentsVaultArchivedRunErrorObject">BetaManagedAgentsVaultArchivedRunErrorObject</a>
- <a href="https://pkg.go.dev/github.com/anthropics/anthropic-sdk-go/v2">anthropic</a>.<a href="https://pkg.go.dev/github.com/anthropics/anthropic-sdk-go/v2#BetaManagedAgentsVaultNotFoundRunErrorObject">BetaManagedAgentsVaultNotFoundRunErrorObject</a>
- <a href="https://pkg.go.dev/github.com/anthropics/anthropic-sdk-go/v2">anthropic</a>.<a href="https://pkg.go.dev/github.com/anthropics/anthropic-sdk-go/v2#BetaManagedAgentsWorkspaceArchivedRunErrorObject">BetaManagedAgentsWorkspaceArchivedRunErrorObject</a>

Methods:

- <code title="get /v1/deployment_runs/{deployment_run_id}">client.Beta.DeploymentRuns.<a href="https://pkg.go.dev/github.com/anthropics/anthropic-sdk-go/v2#BetaDeploymentRunService.Get">Get</a>(ctx <a href="https://pkg.go.dev/context">context</a>.<a href="https://pkg.go.dev/context#Context">Context</a>, deploymentRunID <a href="https://pkg.go.dev/builtin#string">string</a>, query <a href="https://pkg.go.dev/github.com/anthropics/anthropic-sdk-go/v2">anthropic</a>.<a href="https://pkg.go.dev/github.com/anthropics/anthropic-sdk-go/v2#BetaDeploymentRunGetParams">BetaDeploymentRunGetParams</a>) (\*<a href="https://pkg.go.dev/github.com/anthropics/anthropic-sdk-go/v2">anthropic</a>.<a href="https://pkg.go.dev/github.com/anthropics/anthropic-sdk-go/v2#BetaManagedAgentsDeploymentRun">BetaManagedAgentsDeploymentRun</a>, <a href="https://pkg.go.dev/builtin#error">error</a>)</code>
- <code title="get /v1/deployment_runs">client.Beta.DeploymentRuns.<a href="https://pkg.go.dev/github.com/anthropics/anthropic-sdk-go/v2#BetaDeploymentRunService.List">List</a>(ctx <a href="https://pkg.go.dev/context">context</a>.<a href="https://pkg.go.dev/context#Context">Context</a>, params <a href="https://pkg.go.dev/github.com/anthropics/anthropic-sdk-go/v2">anthropic</a>.<a href="https://pkg.go.dev/github.com/anthropics/anthropic-sdk-go/v2#BetaDeploymentRunListParams">BetaDeploymentRunListParams</a>) (\*<a href="https://pkg.go.dev/github.com/anthropics/anthropic-sdk-go/v2/packages/pagination">pagination</a>.<a href="https://pkg.go.dev/github.com/anthropics/anthropic-sdk-go/v2/packages/pagination#PageCursor">PageCursor</a>[<a href="https://pkg.go.dev/github.com/anthropics/anthropic-sdk-go/v2">anthropic</a>.<a href="https://pkg.go.dev/github.com/anthropics/anthropic-sdk-go/v2#BetaManagedAgentsDeploymentRun">BetaManagedAgentsDeploymentRun</a>], <a href="https://pkg.go.dev/builtin#error">error</a>)</code>

## Vaults

Response Types:

- <a href="https://pkg.go.dev/github.com/anthropics/anthropic-sdk-go/v2">anthropic</a>.<a href="https://pkg.go.dev/github.com/anthropics/anthropic-sdk-go/v2#BetaManagedAgentsDeletedVault">BetaManagedAgentsDeletedVault</a>
- <a href="https://pkg.go.dev/github.com/anthropics/anthropic-sdk-go/v2">anthropic</a>.<a href="https://pkg.go.dev/github.com/anthropics/anthropic-sdk-go/v2#BetaManagedAgentsVault">BetaManagedAgentsVault</a>

Methods:

- <code title="post /v1/vaults">client.Beta.Vaults.<a href="https://pkg.go.dev/github.com/anthropics/anthropic-sdk-go/v2#BetaVaultService.New">New</a>(ctx <a href="https://pkg.go.dev/context">context</a>.<a href="https://pkg.go.dev/context#Context">Context</a>, params <a href="https://pkg.go.dev/github.com/anthropics/anthropic-sdk-go/v2">anthropic</a>.<a href="https://pkg.go.dev/github.com/anthropics/anthropic-sdk-go/v2#BetaVaultNewParams">BetaVaultNewParams</a>) (\*<a href="https://pkg.go.dev/github.com/anthropics/anthropic-sdk-go/v2">anthropic</a>.<a href="https://pkg.go.dev/github.com/anthropics/anthropic-sdk-go/v2#BetaManagedAgentsVault">BetaManagedAgentsVault</a>, <a href="https://pkg.go.dev/builtin#error">error</a>)</code>
- <code title="get /v1/vaults/{vault_id}">client.Beta.Vaults.<a href="https://pkg.go.dev/github.com/anthropics/anthropic-sdk-go/v2#BetaVaultService.Get">Get</a>(ctx <a href="https://pkg.go.dev/context">context</a>.<a href="https://pkg.go.dev/context#Context">Context</a>, vaultID <a href="https://pkg.go.dev/builtin#string">string</a>, query <a href="https://pkg.go.dev/github.com/anthropics/anthropic-sdk-go/v2">anthropic</a>.<a href="https://pkg.go.dev/github.com/anthropics/anthropic-sdk-go/v2#BetaVaultGetParams">BetaVaultGetParams</a>) (\*<a href="https://pkg.go.dev/github.com/anthropics/anthropic-sdk-go/v2">anthropic</a>.<a href="https://pkg.go.dev/github.com/anthropics/anthropic-sdk-go/v2#BetaManagedAgentsVault">BetaManagedAgentsVault</a>, <a href="https://pkg.go.dev/builtin#error">error</a>)</code>
- <code title="post /v1/vaults/{vault_id}">client.Beta.Vaults.<a href="https://pkg.go.dev/github.com/anthropics/anthropic-sdk-go/v2#BetaVaultService.Update">Update</a>(ctx <a href="https://pkg.go.dev/context">context</a>.<a href="https://pkg.go.dev/context#Context">Context</a>, vaultID <a href="https://pkg.go.dev/builtin#string">string</a>, params <a href="https://pkg.go.dev/github.com/anthropics/anthropic-sdk-go/v2">anthropic</a>.<a href="https://pkg.go.dev/github.com/anthropics/anthropic-sdk-go/v2#BetaVaultUpdateParams">BetaVaultUpdateParams</a>) (\*<a href="https://pkg.go.dev/github.com/anthropics/anthropic-sdk-go/v2">anthropic</a>.<a href="https://pkg.go.dev/github.com/anthropics/anthropic-sdk-go/v2#BetaManagedAgentsVault">BetaManagedAgentsVault</a>, <a href="https://pkg.go.dev/builtin#error">error</a>)</code>
- <code title="get /v1/vaults">client.Beta.Vaults.<a href="https://pkg.go.dev/github.com/anthropics/anthropic-sdk-go/v2#BetaVaultService.List">List</a>(ctx <a href="https://pkg.go.dev/context">context</a>.<a href="https://pkg.go.dev/context#Context">Context</a>, params <a href="https://pkg.go.dev/github.com/anthropics/anthropic-sdk-go/v2">anthropic</a>.<a href="https://pkg.go.dev/github.com/anthropics/anthropic-sdk-go/v2#BetaVaultListParams">BetaVaultListParams</a>) (\*<a href="https://pkg.go.dev/github.com/anthropics/anthropic-sdk-go/v2/packages/pagination">pagination</a>.<a href="https://pkg.go.dev/github.com/anthropics/anthropic-sdk-go/v2/packages/pagination#PageCursor">PageCursor</a>[<a href="https://pkg.go.dev/github.com/anthropics/anthropic-sdk-go/v2">anthropic</a>.<a href="https://pkg.go.dev/github.com/anthropics/anthropic-sdk-go/v2#BetaManagedAgentsVault">BetaManagedAgentsVault</a>], <a href="https://pkg.go.dev/builtin#error">error</a>)</code>
- <code title="delete /v1/vaults/{vault_id}">client.Beta.Vaults.<a href="https://pkg.go.dev/github.com/anthropics/anthropic-sdk-go/v2#BetaVaultService.Delete">Delete</a>(ctx <a href="https://pkg.go.dev/context">context</a>.<a href="https://pkg.go.dev/context#Context">Context</a>, vaultID <a href="https://pkg.go.dev/builtin#string">string</a>, body <a href="https://pkg.go.dev/github.com/anthropics/anthropic-sdk-go/v2">anthropic</a>.<a href="https://pkg.go.dev/github.com/anthropics/anthropic-sdk-go/v2#BetaVaultDeleteParams">BetaVaultDeleteParams</a>) (\*<a href="https://pkg.go.dev/github.com/anthropics/anthropic-sdk-go/v2">anthropic</a>.<a href="https://pkg.go.dev/github.com/anthropics/anthropic-sdk-go/v2#BetaManagedAgentsDeletedVault">BetaManagedAgentsDeletedVault</a>, <a href="https://pkg.go.dev/builtin#error">error</a>)</code>
- <code title="post /v1/vaults/{vault_id}/archive">client.Beta.Vaults.<a href="https://pkg.go.dev/github.com/anthropics/anthropic-sdk-go/v2#BetaVaultService.Archive">Archive</a>(ctx <a href="https://pkg.go.dev/context">context</a>.<a href="https://pkg.go.dev/context#Context">Context</a>, vaultID <a href="https://pkg.go.dev/builtin#string">string</a>, body <a href="https://pkg.go.dev/github.com/anthropics/anthropic-sdk-go/v2">anthropic</a>.<a href="https://pkg.go.dev/github.com/anthropics/anthropic-sdk-go/v2#BetaVaultArchiveParams">BetaVaultArchiveParams</a>) (\*<a href="https://pkg.go.dev/github.com/anthropics/anthropic-sdk-go/v2">anthropic</a>.<a href="https://pkg.go.dev/github.com/anthropics/anthropic-sdk-go/v2#BetaManagedAgentsVault">BetaManagedAgentsVault</a>, <a href="https://pkg.go.dev/builtin#error">error</a>)</code>
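
The HTTP route behind each method appears only in its `title` attribute. The sketch below collects those routes in one place, which may help when reading request logs or writing a mock server. The verbs and paths come from the list above; `vaultRoute` and the vault ID are hypothetical.

```go
package main

import (
	"fmt"
	"net/http"
	"net/url"
)

// vaultRoute is a hypothetical helper that maps a Vaults method name to
// its HTTP verb and path. vaultID is ignored by New and List.
func vaultRoute(op, vaultID string) (method, path string, err error) {
	const collection = "/v1/vaults"
	item := collection + "/" + url.PathEscape(vaultID)
	switch op {
	case "New":
		return http.MethodPost, collection, nil
	case "Get":
		return http.MethodGet, item, nil
	case "Update":
		return http.MethodPost, item, nil // POST, not PUT or PATCH
	case "List":
		return http.MethodGet, collection, nil
	case "Delete":
		return http.MethodDelete, item, nil
	case "Archive":
		return http.MethodPost, item + "/archive", nil
	}
	return "", "", fmt.Errorf("unknown operation %q", op)
}

func main() {
	method, path, err := vaultRoute("Archive", "vault_123") // hypothetical ID
	if err != nil {
		panic(err)
	}
	fmt.Println(method, path) // prints POST /v1/vaults/vault_123/archive
}
```

`New`, `Update`, and `Archive` all use `POST`, so the path is what tells them apart.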

### Credentials

Params Types:

- <a href="https://pkg.go.dev/github.com/anthropics/anthropic-sdk-go/v2">anthropic</a>.<a href="https://pkg.go.dev/github.com/anthropics/anthropic-sdk-go/v2#BetaManagedAgentsCredentialNetworkingParamsUnion">BetaManagedAgentsCredentialNetworkingParamsUnion</a>
- <a href="https://pkg.go.dev/github.com/anthropics/anthropic-sdk-go/v2">anthropic</a>.<a href="https://pkg.go.dev/github.com/anthropics/anthropic-sdk-go/v2#BetaManagedAgentsEnvironmentVariableCreateParams">BetaManagedAgentsEnvironmentVariableCreateParams</a>
- <a href="https://pkg.go.dev/github.com/anthropics/anthropic-sdk-go/v2">anthropic</a>.<a href="https://pkg.go.dev/github.com/anthropics/anthropic-sdk-go/v2#BetaManagedAgentsEnvironmentVariableUpdateParams">BetaManagedAgentsEnvironmentVariableUpdateParams</a>
- <a href="https://pkg.go.dev/github.com/anthropics/anthropic-sdk-go/v2">anthropic</a>.<a href="https://pkg.go.dev/github.com/anthropics/anthropic-sdk-go/v2#BetaManagedAgentsInjectionLocationParams">BetaManagedAgentsInjectionLocationParams</a>
- <a href="https://pkg.go.dev/github.com/anthropics/anthropic-sdk-go/v2">anthropic</a>.<a href="https://pkg.go.dev/github.com/anthropics/anthropic-sdk-go/v2#BetaManagedAgentsInjectionLocationUpdateParams">BetaManagedAgentsInjectionLocationUpdateParams</a>
- <a href="https://pkg.go.dev/github.com/anthropics/anthropic-sdk-go/v2">anthropic</a>.<a href="https://pkg.go.dev/github.com/anthropics/anthropic-sdk-go/v2#BetaManagedAgentsLimitedCredentialNetworkingParams">BetaManagedAgentsLimitedCredentialNetworkingParams</a>
- <a href="https://pkg.go.dev/github.com/anthropics/anthropic-sdk-go/v2">anthropic</a>.<a href="https://pkg.go.dev/github.com/anthropics/anthropic-sdk-go/v2#BetaManagedAgentsMCPOAuthCreateParams">BetaManagedAgentsMCPOAuthCreateParams</a>
- <a href="https://pkg.go.dev/github.com/anthropics/anthropic-sdk-go/v2">anthropic</a>.<a href="https://pkg.go.dev/github.com/anthropics/anthropic-sdk-go/v2#BetaManagedAgentsMCPOAuthRefreshParams">BetaManagedAgentsMCPOAuthRefreshParams</a>
- <a href="https://pkg.go.dev/github.com/anthropics/anthropic-sdk-go/v2">anthropic</a>.<a href="https://pkg.go.dev/github.com/anthropics/anthropic-sdk-go/v2#BetaManagedAgentsMCPOAuthRefreshUpdateParams">BetaManagedAgentsMCPOAuthRefreshUpdateParams</a>
- <a href="https://pkg.go.dev/github.com/anthropics/anthropic-sdk-go/v2">anthropic</a>.<a href="https://pkg.go.dev/github.com/anthropics/anthropic-sdk-go/v2#BetaManagedAgentsMCPOAuthUpdateParams">BetaManagedAgentsMCPOAuthUpdateParams</a>
- <a href="https://pkg.go.dev/github.com/anthropics/anthropic-sdk-go/v2">anthropic</a>.<a href="https://pkg.go.dev/github.com/anthropics/anthropic-sdk-go/v2#BetaManagedAgentsStaticBearerCreateParams">BetaManagedAgentsStaticBearerCreateParams</a>
- <a href="https://pkg.go.dev/github.com/anthropics/anthropic-sdk-go/v2">anthropic</a>.<a href="https://pkg.go.dev/github.com/anthropics/anthropic-sdk-go/v2#BetaManagedAgentsStaticBearerUpdateParams">BetaManagedAgentsStaticBearerUpdateParams</a>
- <a href="https://pkg.go.dev/github.com/anthropics/anthropic-sdk-go/v2">anthropic</a>.<a href="https://pkg.go.dev/github.com/anthropics/anthropic-sdk-go/v2#BetaManagedAgentsTokenEndpointAuthBasicParam">BetaManagedAgentsTokenEndpointAuthBasicParam</a>
- <a href="https://pkg.go.dev/github.com/anthropics/anthropic-sdk-go/v2">anthropic</a>.<a href="https://pkg.go.dev/github.com/anthropics/anthropic-sdk-go/v2#BetaManagedAgentsTokenEndpointAuthBasicUpdateParam">BetaManagedAgentsTokenEndpointAuthBasicUpdateParam</a>
- <a href="https://pkg.go.dev/github.com/anthropics/anthropic-sdk-go/v2">anthropic</a>.<a href="https://pkg.go.dev/github.com/anthropics/anthropic-sdk-go/v2#BetaManagedAgentsTokenEndpointAuthNoneParam">BetaManagedAgentsTokenEndpointAuthNoneParam</a>
- <a href="https://pkg.go.dev/github.com/anthropics/anthropic-sdk-go/v2">anthropic</a>.<a href="https://pkg.go.dev/github.com/anthropics/anthropic-sdk-go/v2#BetaManagedAgentsTokenEndpointAuthPostParam">BetaManagedAgentsTokenEndpointAuthPostParam</a>
- <a href="https://pkg.go.dev/github.com/anthropics/anthropic-sdk-go/v2">anthropic</a>.<a href="https://pkg.go.dev/github.com/anthropics/anthropic-sdk-go/v2#BetaManagedAgentsTokenEndpointAuthPostUpdateParam">BetaManagedAgentsTokenEndpointAuthPostUpdateParam</a>
- <a href="https://pkg.go.dev/github.com/anthropics/anthropic-sdk-go/v2">anthropic</a>.<a href="https://pkg.go.dev/github.com/anthropics/anthropic-sdk-go/v2#BetaManagedAgentsUnrestrictedCredentialNetworkingParams">BetaManagedAgentsUnrestrictedCredentialNetworkingParams</a>

Response Types:

- <a href="https://pkg.go.dev/github.com/anthropics/anthropic-sdk-go/v2">anthropic</a>.<a href="https://pkg.go.dev/github.com/anthropics/anthropic-sdk-go/v2#BetaManagedAgentsCredential">BetaManagedAgentsCredential</a>
- <a href="https://pkg.go.dev/github.com/anthropics/anthropic-sdk-go/v2">anthropic</a>.<a href="https://pkg.go.dev/github.com/anthropics/anthropic-sdk-go/v2#BetaManagedAgentsCredentialValidation">BetaManagedAgentsCredentialValidation</a>
- <a href="https://pkg.go.dev/github.com/anthropics/anthropic-sdk-go/v2">anthropic</a>.<a href="https://pkg.go.dev/github.com/anthropics/anthropic-sdk-go/v2#BetaManagedAgentsCredentialValidationStatus">BetaManagedAgentsCredentialValidationStatus</a>
- <a href="https://pkg.go.dev/github.com/anthropics/anthropic-sdk-go/v2">anthropic</a>.<a href="https://pkg.go.dev/github.com/anthropics/anthropic-sdk-go/v2#BetaManagedAgentsDeletedCredential">BetaManagedAgentsDeletedCredential</a>
- <a href="https://pkg.go.dev/github.com/anthropics/anthropic-sdk-go/v2">anthropic</a>.<a href="https://pkg.go.dev/github.com/anthropics/anthropic-sdk-go/v2#BetaManagedAgentsEnvironmentVariableAuthResponse">BetaManagedAgentsEnvironmentVariableAuthResponse</a>
- <a href="https://pkg.go.dev/github.com/anthropics/anthropic-sdk-go/v2">anthropic</a>.<a href="https://pkg.go.dev/github.com/anthropics/anthropic-sdk-go/v2#BetaManagedAgentsInjectionLocationResponse">BetaManagedAgentsInjectionLocationResponse</a>
- <a href="https://pkg.go.dev/github.com/anthropics/anthropic-sdk-go/v2">anthropic</a>.<a href="https://pkg.go.dev/github.com/anthropics/anthropic-sdk-go/v2#BetaManagedAgentsLimitedCredentialNetworkingResponse">BetaManagedAgentsLimitedCredentialNetworkingResponse</a>
- <a href="https://pkg.go.dev/github.com/anthropics/anthropic-sdk-go/v2">anthropic</a>.<a href="https://pkg.go.dev/github.com/anthropics/anthropic-sdk-go/v2#BetaManagedAgentsMCPOAuthAuthResponse">BetaManagedAgentsMCPOAuthAuthResponse</a>
- <a href="https://pkg.go.dev/github.com/anthropics/anthropic-sdk-go/v2">anthropic</a>.<a href="https://pkg.go.dev/github.com/anthropics/anthropic-sdk-go/v2#BetaManagedAgentsMCPOAuthRefreshResponse">BetaManagedAgentsMCPOAuthRefreshResponse</a>
- <a href="https://pkg.go.dev/github.com/anthropics/anthropic-sdk-go/v2">anthropic</a>.<a href="https://pkg.go.dev/github.com/anthropics/anthropic-sdk-go/v2#BetaManagedAgentsMCPProbe">BetaManagedAgentsMCPProbe</a>
- <a href="https://pkg.go.dev/github.com/anthropics/anthropic-sdk-go/v2">anthropic</a>.<a href="https://pkg.go.dev/github.com/anthropics/anthropic-sdk-go/v2#BetaManagedAgentsRefreshHTTPResponse">BetaManagedAgentsRefreshHTTPResponse</a>
- <a href="https://pkg.go.dev/github.com/anthropics/anthropic-sdk-go/v2">anthropic</a>.<a href="https://pkg.go.dev/github.com/anthropics/anthropic-sdk-go/v2#BetaManagedAgentsRefreshObject">BetaManagedAgentsRefreshObject</a>
- <a href="https://pkg.go.dev/github.com/anthropics/anthropic-sdk-go/v2">anthropic</a>.<a href="https://pkg.go.dev/github.com/anthropics/anthropic-sdk-go/v2#BetaManagedAgentsStaticBearerAuthResponse">BetaManagedAgentsStaticBearerAuthResponse</a>
- <a href="https://pkg.go.dev/github.com/anthropics/anthropic-sdk-go/v2">anthropic</a>.<a href="https://pkg.go.dev/github.com/anthropics/anthropic-sdk-go/v2#BetaManagedAgentsTokenEndpointAuthBasicResponse">BetaManagedAgentsTokenEndpointAuthBasicResponse</a>
- <a href="https://pkg.go.dev/github.com/anthropics/anthropic-sdk-go/v2">anthropic</a>.<a href="https://pkg.go.dev/github.com/anthropics/anthropic-sdk-go/v2#BetaManagedAgentsTokenEndpointAuthNoneResponse">BetaManagedAgentsTokenEndpointAuthNoneResponse</a>
- <a href="https://pkg.go.dev/github.com/anthropics/anthropic-sdk-go/v2">anthropic</a>.<a href="https://pkg.go.dev/github.com/anthropics/anthropic-sdk-go/v2#BetaManagedAgentsTokenEndpointAuthPostResponse">BetaManagedAgentsTokenEndpointAuthPostResponse</a>
- <a href="https://pkg.go.dev/github.com/anthropics/anthropic-sdk-go/v2">anthropic</a>.<a href="https://pkg.go.dev/github.com/anthropics/anthropic-sdk-go/v2#BetaManagedAgentsUnrestrictedCredentialNetworkingResponse">BetaManagedAgentsUnrestrictedCredentialNetworkingResponse</a>

Methods:

- <code title="post /v1/vaults/{vault_id}/credentials">client.Beta.Vaults.Credentials.<a href="https://pkg.go.dev/github.com/anthropics/anthropic-sdk-go/v2#BetaVaultCredentialService.New">New</a>(ctx <a href="https://pkg.go.dev/context">context</a>.<a href="https://pkg.go.dev/context#Context">Context</a>, vaultID <a href="https://pkg.go.dev/builtin#string">string</a>, params <a href="https://pkg.go.dev/github.com/anthropics/anthropic-sdk-go/v2">anthropic</a>.<a href="https://pkg.go.dev/github.com/anthropics/anthropic-sdk-go/v2#BetaVaultCredentialNewParams">BetaVaultCredentialNewParams</a>) (\*<a href="https://pkg.go.dev/github.com/anthropics/anthropic-sdk-go/v2">anthropic</a>.<a href="https://pkg.go.dev/github.com/anthropics/anthropic-sdk-go/v2#BetaManagedAgentsCredential">BetaManagedAgentsCredential</a>, <a href="https://pkg.go.dev/builtin#error">error</a>)</code>
- <code title="get /v1/vaults/{vault_id}/credentials/{credential_id}">client.Beta.Vaults.Credentials.<a href="https://pkg.go.dev/github.com/anthropics/anthropic-sdk-go/v2#BetaVaultCredentialService.Get">Get</a>(ctx <a href="https://pkg.go.dev/context">context</a>.<a href="https://pkg.go.dev/context#Context">Context</a>, credentialID <a href="https://pkg.go.dev/builtin#string">string</a>, params <a href="https://pkg.go.dev/github.com/anthropics/anthropic-sdk-go/v2">anthropic</a>.<a href="https://pkg.go.dev/github.com/anthropics/anthropic-sdk-go/v2#BetaVaultCredentialGetParams">BetaVaultCredentialGetParams</a>) (\*<a href="https://pkg.go.dev/github.com/anthropics/anthropic-sdk-go/v2">anthropic</a>.<a href="https://pkg.go.dev/github.com/anthropics/anthropic-sdk-go/v2#BetaManagedAgentsCredential">BetaManagedAgentsCredential</a>, <a href="https://pkg.go.dev/builtin#error">error</a>)</code>
- <code title="post /v1/vaults/{vault_id}/credentials/{credential_id}">client.Beta.Vaults.Credentials.<a href="https://pkg.go.dev/github.com/anthropics/anthropic-sdk-go/v2#BetaVaultCredentialService.Update">Update</a>(ctx <a href="https://pkg.go.dev/context">context</a>.<a href="https://pkg.go.dev/context#Context">Context</a>, credentialID <a href="https://pkg.go.dev/builtin#string">string</a>, params <a href="https://pkg.go.dev/github.com/anthropics/anthropic-sdk-go/v2">anthropic</a>.<a href="https://pkg.go.dev/github.com/anthropics/anthropic-sdk-go/v2#BetaVaultCredentialUpdateParams">BetaVaultCredentialUpdateParams</a>) (\*<a href="https://pkg.go.dev/github.com/anthropics/anthropic-sdk-go/v2">anthropic</a>.<a href="https://pkg.go.dev/github.com/anthropics/anthropic-sdk-go/v2#BetaManagedAgentsCredential">BetaManagedAgentsCredential</a>, <a href="https://pkg.go.dev/builtin#error">error</a>)</code>
- <code title="get /v1/vaults/{vault_id}/credentials">client.Beta.Vaults.Credentials.<a href="https://pkg.go.dev/github.com/anthropics/anthropic-sdk-go/v2#BetaVaultCredentialService.List">List</a>(ctx <a href="https://pkg.go.dev/context">context</a>.<a href="https://pkg.go.dev/context#Context">Context</a>, vaultID <a href="https://pkg.go.dev/builtin#string">string</a>, params <a href="https://pkg.go.dev/github.com/anthropics/anthropic-sdk-go/v2">anthropic</a>.<a href="https://pkg.go.dev/github.com/anthropics/anthropic-sdk-go/v2#BetaVaultCredentialListParams">BetaVaultCredentialListParams</a>) (\*<a href="https://pkg.go.dev/github.com/anthropics/anthropic-sdk-go/v2/packages/pagination">pagination</a>.<a href="https://pkg.go.dev/github.com/anthropics/anthropic-sdk-go/v2/packages/pagination#PageCursor">PageCursor</a>[<a href="https://pkg.go.dev/github.com/anthropics/anthropic-sdk-go/v2">anthropic</a>.<a href="https://pkg.go.dev/github.com/anthropics/anthropic-sdk-go/v2#BetaManagedAgentsCredential">BetaManagedAgentsCredential</a>], <a href="https://pkg.go.dev/builtin#error">error</a>)</code>
- <code title="delete /v1/vaults/{vault_id}/credentials/{credential_id}">client.Beta.Vaults.Credentials.<a href="https://pkg.go.dev/github.com/anthropics/anthropic-sdk-go/v2#BetaVaultCredentialService.Delete">Delete</a>(ctx <a href="https://pkg.go.dev/context">context</a>.<a href="https://pkg.go.dev/context#Context">Context</a>, credentialID <a href="https://pkg.go.dev/builtin#string">string</a>, params <a href="https://pkg.go.dev/github.com/anthropics/anthropic-sdk-go/v2">anthropic</a>.<a href="https://pkg.go.dev/github.com/anthropics/anthropic-sdk-go/v2#BetaVaultCredentialDeleteParams">BetaVaultCredentialDeleteParams</a>) (\*<a href="https://pkg.go.dev/github.com/anthropics/anthropic-sdk-go/v2">anthropic</a>.<a href="https://pkg.go.dev/github.com/anthropics/anthropic-sdk-go/v2#BetaManagedAgentsDeletedCredential">BetaManagedAgentsDeletedCredential</a>, <a href="https://pkg.go.dev/builtin#error">error</a>)</code>
- <code title="post /v1/vaults/{vault_id}/credentials/{credential_id}/archive">client.Beta.Vaults.Credentials.<a href="https://pkg.go.dev/github.com/anthropics/anthropic-sdk-go/v2#BetaVaultCredentialService.Archive">Archive</a>(ctx <a href="https://pkg.go.dev/context">context</a>.<a href="https://pkg.go.dev/context#Context">Context</a>, credentialID <a href="https://pkg.go.dev/builtin#string">string</a>, params <a href="https://pkg.go.dev/github.com/anthropics/anthropic-sdk-go/v2">anthropic</a>.<a href="https://pkg.go.dev/github.com/anthropics/anthropic-sdk-go/v2#BetaVaultCredentialArchiveParams">BetaVaultCredentialArchiveParams</a>) (\*<a href="https://pkg.go.dev/github.com/anthropics/anthropic-sdk-go/v2">anthropic</a>.<a href="https://pkg.go.dev/github.com/anthropics/anthropic-sdk-go/v2#BetaManagedAgentsCredential">BetaManagedAgentsCredential</a>, <a href="https://pkg.go.dev/builtin#error">error</a>)</code>
- <code title="post /v1/vaults/{vault_id}/credentials/{credential_id}/mcp_oauth_validate">client.Beta.Vaults.Credentials.<a href="https://pkg.go.dev/github.com/anthropics/anthropic-sdk-go/v2#BetaVaultCredentialService.MCPOAuthValidate">MCPOAuthValidate</a>(ctx <a href="https://pkg.go.dev/context">context</a>.<a href="https://pkg.go.dev/context#Context">Context</a>, credentialID <a href="https://pkg.go.dev/builtin#string">string</a>, params <a href="https://pkg.go.dev/github.com/anthropics/anthropic-sdk-go/v2">anthropic</a>.<a href="https://pkg.go.dev/github.com/anthropics/anthropic-sdk-go/v2#BetaVaultCredentialMCPOAuthValidateParams">BetaVaultCredentialMCPOAuthValidateParams</a>) (\*<a href="https://pkg.go.dev/github.com/anthropics/anthropic-sdk-go/v2">anthropic</a>.<a href="https://pkg.go.dev/github.com/anthropics/anthropic-sdk-go/v2#BetaManagedAgentsCredentialValidation">BetaManagedAgentsCredentialValidation</a>, <a href="https://pkg.go.dev/builtin#error">error</a>)</code>
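
`New` and `List` take `vaultID` as an argument, while `Get`, `Update`, `Delete`, `Archive`, and `MCPOAuthValidate` take only `credentialID` even though their paths also contain `{vault_id}`. The vault ID travels in the `params` struct, in a field named `VaultID`. A minimal sketch of how the two values would combine into a path; `credentialParams`, `credentialPath`, and both IDs are hypothetical.

```go
package main

import (
	"errors"
	"fmt"
	"net/url"
)

// credentialParams is a hypothetical stand-in for types such as
// BetaVaultCredentialMCPOAuthValidateParams, which has a VaultID field.
type credentialParams struct {
	VaultID string
}

// credentialPath builds /v1/vaults/{vault_id}/credentials/{credential_id},
// appending action (for example "archive") when it is not empty.
func credentialPath(credentialID string, params credentialParams, action string) (string, error) {
	if params.VaultID == "" || credentialID == "" {
		return "", errors.New("vault ID and credential ID are both required")
	}
	path := fmt.Sprintf("/v1/vaults/%s/credentials/%s",
		url.PathEscape(params.VaultID), url.PathEscape(credentialID))
	if action != "" {
		path += "/" + action
	}
	return path, nil
}

func main() {
	params := credentialParams{VaultID: "vault_123"} // hypothetical IDs
	path, err := credentialPath("cred_456", params, "mcp_oauth_validate")
	if err != nil {
		panic(err)
	}
	fmt.Println(path) // prints /v1/vaults/vault_123/credentials/cred_456/mcp_oauth_validate
}
```

Go zero-initializes omitted struct fields, so a forgotten vault ID still compiles; the empty check turns it into an error before any request is built.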

## MemoryStores

Response Types:

- <a href="https://pkg.go.dev/github.com/anthropics/anthropic-sdk-go/v2">anthropic</a>.<a href="https://pkg.go.dev/github.com/anthropics/anthropic-sdk-go/v2#BetaManagedAgentsDeletedMemoryStore">BetaManagedAgentsDeletedMemoryStore</a>
- <a href="https://pkg.go.dev/github.com/anthropics/anthropic-sdk-go/v2">anthropic</a>.<a href="https://pkg.go.dev/github.com/anthropics/anthropic-sdk-go/v2#BetaManagedAgentsMemoryStore">BetaManagedAgentsMemoryStore</a>

Methods:

- <code title="post /v1/memory_stores">client.Beta.MemoryStores.<a href="https://pkg.go.dev/github.com/anthropics/anthropic-sdk-go/v2#BetaMemoryStoreService.New">New</a>(ctx <a href="https://pkg.go.dev/context">context</a>.<a href="https://pkg.go.dev/context#Context">Context</a>, params <a href="https://pkg.go.dev/github.com/anthropics/anthropic-sdk-go/v2">anthropic</a>.<a href="https://pkg.go.dev/github.com/anthropics/anthropic-sdk-go/v2#BetaMemoryStoreNewParams">BetaMemoryStoreNewParams</a>) (\*<a href="https://pkg.go.dev/github.com/anthropics/anthropic-sdk-go/v2">anthropic</a>.<a href="https://pkg.go.dev/github.com/anthropics/anthropic-sdk-go/v2#BetaManagedAgentsMemoryStore">BetaManagedAgentsMemoryStore</a>, <a href="https://pkg.go.dev/builtin#error">error</a>)</code>
- <code title="get /v1/memory_stores/{memory_store_id}">client.Beta.MemoryStores.<a href="https://pkg.go.dev/github.com/anthropics/anthropic-sdk-go/v2#BetaMemoryStoreService.Get">Get</a>(ctx <a href="https://pkg.go.dev/context">context</a>.<a href="https://pkg.go.dev/context#Context">Context</a>, memoryStoreID <a href="https://pkg.go.dev/builtin#string">string</a>, query <a href="https://pkg.go.dev/github.com/anthropics/anthropic-sdk-go/v2">anthropic</a>.<a href="https://pkg.go.dev/github.com/anthropics/anthropic-sdk-go/v2#BetaMemoryStoreGetParams">BetaMemoryStoreGetParams</a>) (\*<a href="https://pkg.go.dev/github.com/anthropics/anthropic-sdk-go/v2">anthropic</a>.<a href="https://pkg.go.dev/github.com/anthropics/anthropic-sdk-go/v2#BetaManagedAgentsMemoryStore">BetaManagedAgentsMemoryStore</a>, <a href="https://pkg.go.dev/builtin#error">error</a>)</code>
- <code title="post /v1/memory_stores/{memory_store_id}">client.Beta.MemoryStores.<a href="https://pkg.go.dev/github.com/anthropics/anthropic-sdk-go/v2#BetaMemoryStoreService.Update">Update</a>(ctx <a href="https://pkg.go.dev/context">context</a>.<a href="https://pkg.go.dev/context#Context">Context</a>, memoryStoreID <a href="https://pkg.go.dev/builtin#string">string</a>, params <a href="https://pkg.go.dev/github.com/anthropics/anthropic-sdk-go/v2">anthropic</a>.<a href="https://pkg.go.dev/github.com/anthropics/anthropic-sdk-go/v2#BetaMemoryStoreUpdateParams">BetaMemoryStoreUpdateParams</a>) (\*<a href="https://pkg.go.dev/github.com/anthropics/anthropic-sdk-go/v2">anthropic</a>.<a href="https://pkg.go.dev/github.com/anthropics/anthropic-sdk-go/v2#BetaManagedAgentsMemoryStore">BetaManagedAgentsMemoryStore</a>, <a href="https://pkg.go.dev/builtin#error">error</a>)</code>
- <code title="get /v1/memory_stores">client.Beta.MemoryStores.<a href="https://pkg.go.dev/github.com/anthropics/anthropic-sdk-go/v2#BetaMemoryStoreService.List">List</a>(ctx <a href="https://pkg.go.dev/context">context</a>.<a href="https://pkg.go.dev/context#Context">Context</a>, params <a href="https://pkg.go.dev/github.com/anthropics/anthropic-sdk-go/v2">anthropic</a>.<a href="https://pkg.go.dev/github.com/anthropics/anthropic-sdk-go/v2#BetaMemoryStoreListParams">BetaMemoryStoreListParams</a>) (\*<a href="https://pkg.go.dev/github.com/anthropics/anthropic-sdk-go/v2/packages/pagination">pagination</a>.<a href="https://pkg.go.dev/github.com/anthropics/anthropic-sdk-go/v2/packages/pagination#PageCursor">PageCursor</a>[<a href="https://pkg.go.dev/github.com/anthropics/anthropic-sdk-go/v2">anthropic</a>.<a href="https://pkg.go.dev/github.com/anthropics/anthropic-sdk-go/v2#BetaManagedAgentsMemoryStore">BetaManagedAgentsMemoryStore</a>], <a href="https://pkg.go.dev/builtin#error">error</a>)</code>
- <code title="delete /v1/memory_stores/{memory_store_id}">client.Beta.MemoryStores.<a href="https://pkg.go.dev/github.com/anthropics/anthropic-sdk-go/v2#BetaMemoryStoreService.Delete">Delete</a>(ctx <a href="https://pkg.go.dev/context">context</a>.<a href="https://pkg.go.dev/context#Context">Context</a>, memoryStoreID <a href="https://pkg.go.dev/builtin#string">string</a>, body <a href="https://pkg.go.dev/github.com/anthropics/anthropic-sdk-go/v2">anthropic</a>.<a href="https://pkg.go.dev/github.com/anthropics/anthropic-sdk-go/v2#BetaMemoryStoreDeleteParams">BetaMemoryStoreDeleteParams</a>) (\*<a href="https://pkg.go.dev/github.com/anthropics/anthropic-sdk-go/v2">anthropic</a>.<a href="https://pkg.go.dev/github.com/anthropics/anthropic-sdk-go/v2#BetaManagedAgentsDeletedMemoryStore">BetaManagedAgentsDeletedMemoryStore</a>, <a href="https://pkg.go.dev/builtin#error">error</a>)</code>
- <code title="post /v1/memory_stores/{memory_store_id}/archive">client.Beta.MemoryStores.<a href="https://pkg.go.dev/github.com/anthropics/anthropic-sdk-go/v2#BetaMemoryStoreService.Archive">Archive</a>(ctx <a href="https://pkg.go.dev/context">context</a>.<a href="https://pkg.go.dev/context#Context">Context</a>, memoryStoreID <a href="https://pkg.go.dev/builtin#string">string</a>, body <a href="https://pkg.go.dev/github.com/anthropics/anthropic-sdk-go/v2">anthropic</a>.<a href="https://pkg.go.dev/github.com/anthropics/anthropic-sdk-go/v2#BetaMemoryStoreArchiveParams">BetaMemoryStoreArchiveParams</a>) (\*<a href="https://pkg.go.dev/github.com/anthropics/anthropic-sdk-go/v2">anthropic</a>.<a href="https://pkg.go.dev/github.com/anthropics/anthropic-sdk-go/v2#BetaManagedAgentsMemoryStore">BetaManagedAgentsMemoryStore</a>, <a href="https://pkg.go.dev/builtin#error">error</a>)</code>

### Memories

Params Types:

- <a href="https://pkg.go.dev/github.com/anthropics/anthropic-sdk-go/v2">anthropic</a>.<a href="https://pkg.go.dev/github.com/anthropics/anthropic-sdk-go/v2#BetaManagedAgentsMemoryView">BetaManagedAgentsMemoryView</a>
- <a href="https://pkg.go.dev/github.com/anthropics/anthropic-sdk-go/v2">anthropic</a>.<a href="https://pkg.go.dev/github.com/anthropics/anthropic-sdk-go/v2#BetaManagedAgentsPreconditionParam">BetaManagedAgentsPreconditionParam</a>

Response Types:

- <a href="https://pkg.go.dev/github.com/anthropics/anthropic-sdk-go/v2">anthropic</a>.<a href="https://pkg.go.dev/github.com/anthropics/anthropic-sdk-go/v2#BetaManagedAgentsDeletedMemory">BetaManagedAgentsDeletedMemory</a>
- <a href="https://pkg.go.dev/github.com/anthropics/anthropic-sdk-go/v2">anthropic</a>.<a href="https://pkg.go.dev/github.com/anthropics/anthropic-sdk-go/v2#BetaManagedAgentsMemory">BetaManagedAgentsMemory</a>
- <a href="https://pkg.go.dev/github.com/anthropics/anthropic-sdk-go/v2">anthropic</a>.<a href="https://pkg.go.dev/github.com/anthropics/anthropic-sdk-go/v2#BetaManagedAgentsMemoryListItemUnion">BetaManagedAgentsMemoryListItemUnion</a>
- <a href="https://pkg.go.dev/github.com/anthropics/anthropic-sdk-go/v2">anthropic</a>.<a href="https://pkg.go.dev/github.com/anthropics/anthropic-sdk-go/v2#BetaManagedAgentsMemoryPrefix">BetaManagedAgentsMemoryPrefix</a>

Methods:

- <code title="post /v1/memory_stores/{memory_store_id}/memories">client.Beta.MemoryStores.Memories.<a href="https://pkg.go.dev/github.com/anthropics/anthropic-sdk-go/v2#BetaMemoryStoreMemoryService.New">New</a>(ctx <a href="https://pkg.go.dev/context">context</a>.<a href="https://pkg.go.dev/context#Context">Context</a>, memoryStoreID <a href="https://pkg.go.dev/builtin#string">string</a>, params <a href="https://pkg.go.dev/github.com/anthropics/anthropic-sdk-go/v2">anthropic</a>.<a href="https://pkg.go.dev/github.com/anthropics/anthropic-sdk-go/v2#BetaMemoryStoreMemoryNewParams">BetaMemoryStoreMemoryNewParams</a>) (\*<a href="https://pkg.go.dev/github.com/anthropics/anthropic-sdk-go/v2">anthropic</a>.<a href="https://pkg.go.dev/github.com/anthropics/anthropic-sdk-go/v2#BetaManagedAgentsMemory">BetaManagedAgentsMemory</a>, <a href="https://pkg.go.dev/builtin#error">error</a>)</code>
- <code title="get /v1/memory_stores/{memory_store_id}/memories/{memory_id}">client.Beta.MemoryStores.Memories.<a href="https://pkg.go.dev/github.com/anthropics/anthropic-sdk-go/v2#BetaMemoryStoreMemoryService.Get">Get</a>(ctx <a href="https://pkg.go.dev/context">context</a>.<a href="https://pkg.go.dev/context#Context">Context</a>, memoryID <a href="https://pkg.go.dev/builtin#string">string</a>, params <a href="https://pkg.go.dev/github.com/anthropics/anthropic-sdk-go/v2">anthropic</a>.<a href="https://pkg.go.dev/github.com/anthropics/anthropic-sdk-go/v2#BetaMemoryStoreMemoryGetParams">BetaMemoryStoreMemoryGetParams</a>) (\*<a href="https://pkg.go.dev/github.com/anthropics/anthropic-sdk-go/v2">anthropic</a>.<a href="https://pkg.go.dev/github.com/anthropics/anthropic-sdk-go/v2#BetaManagedAgentsMemory">BetaManagedAgentsMemory</a>, <a href="https://pkg.go.dev/builtin#error">error</a>)</code>
- <code title="post /v1/memory_stores/{memory_store_id}/memories/{memory_id}">client.Beta.MemoryStores.Memories.<a href="https://pkg.go.dev/github.com/anthropics/anthropic-sdk-go/v2#BetaMemoryStoreMemoryService.Update">Update</a>(ctx <a href="https://pkg.go.dev/context">context</a>.<a href="https://pkg.go.dev/context#Context">Context</a>, memoryID <a href="https://pkg.go.dev/builtin#string">string</a>, params <a href="https://pkg.go.dev/github.com/anthropics/anthropic-sdk-go/v2">anthropic</a>.<a href="https://pkg.go.dev/github.com/anthropics/anthropic-sdk-go/v2#BetaMemoryStoreMemoryUpdateParams">BetaMemoryStoreMemoryUpdateParams</a>) (\*<a href="https://pkg.go.dev/github.com/anthropics/anthropic-sdk-go/v2">anthropic</a>.<a href="https://pkg.go.dev/github.com/anthropics/anthropic-sdk-go/v2#BetaManagedAgentsMemory">BetaManagedAgentsMemory</a>, <a href="https://pkg.go.dev/builtin#error">error</a>)</code>
- <code title="get /v1/memory_stores/{memory_store_id}/memories">client.Beta.MemoryStores.Memories.<a href="https://pkg.go.dev/github.com/anthropics/anthropic-sdk-go/v2#BetaMemoryStoreMemoryService.List">List</a>(ctx <a href="https://pkg.go.dev/context">context</a>.<a href="https://pkg.go.dev/context#Context">Context</a>, memoryStoreID <a href="https://pkg.go.dev/builtin#string">string</a>, params <a href="https://pkg.go.dev/github.com/anthropics/anthropic-sdk-go/v2">anthropic</a>.<a href="https://pkg.go.dev/github.com/anthropics/anthropic-sdk-go/v2#BetaMemoryStoreMemoryListParams">BetaMemoryStoreMemoryListParams</a>) (\*<a href="https://pkg.go.dev/github.com/anthropics/anthropic-sdk-go/v2/packages/pagination">pagination</a>.<a href="https://pkg.go.dev/github.com/anthropics/anthropic-sdk-go/v2/packages/pagination#PageCursor">PageCursor</a>[<a href="https://pkg.go.dev/github.com/anthropics/anthropic-sdk-go/v2">anthropic</a>.<a href="https://pkg.go.dev/github.com/anthropics/anthropic-sdk-go/v2#BetaManagedAgentsMemoryListItemUnion">BetaManagedAgentsMemoryListItemUnion</a>], <a href="https://pkg.go.dev/builtin#error">error</a>)</code>
- <code title="delete /v1/memory_stores/{memory_store_id}/memories/{memory_id}">client.Beta.MemoryStores.Memories.<a href="https://pkg.go.dev/github.com/anthropics/anthropic-sdk-go/v2#BetaMemoryStoreMemoryService.Delete">Delete</a>(ctx <a href="https://pkg.go.dev/context">context</a>.<a href="https://pkg.go.dev/context#Context">Context</a>, memoryID <a href="https://pkg.go.dev/builtin#string">string</a>, params <a href="https://pkg.go.dev/github.com/anthropics/anthropic-sdk-go/v2">anthropic</a>.<a href="https://pkg.go.dev/github.com/anthropics/anthropic-sdk-go/v2#BetaMemoryStoreMemoryDeleteParams">BetaMemoryStoreMemoryDeleteParams</a>) (\*<a href="https://pkg.go.dev/github.com/anthropics/anthropic-sdk-go/v2">anthropic</a>.<a href="https://pkg.go.dev/github.com/anthropics/anthropic-sdk-go/v2#BetaManagedAgentsDeletedMemory">BetaManagedAgentsDeletedMemory</a>, <a href="https://pkg.go.dev/builtin#error">error</a>)</code>
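
`New` and `List` take `memoryStoreID` as a positional argument, while `Get`, `Update`, and `Delete` take only `memoryID` even though their routes also contain `{memory_store_id}`. The sketch below shows how the two call shapes map onto the listed routes; the store ID travels in the params struct, in a field named `MemoryStoreID`. The `memoryParams` type, both helper functions, the escaping step, and the sample IDs are hypothetical and are not the SDK's implementation.

```go
package main

import (
	"fmt"
	"net/url"
)

// memoryParams is a hypothetical stand-in for the Get, Update, and Delete
// params structs. The store ID is supplied through the MemoryStoreID
// field, as in BetaMemoryStoreMemoryGetParams.
type memoryParams struct {
	MemoryStoreID string
}

// collectionPath mirrors the route used by New and List, where the store
// ID is the positional argument.
func collectionPath(memoryStoreID string) string {
	return "/v1/memory_stores/" + url.PathEscape(memoryStoreID) + "/memories"
}

// itemPath mirrors the route used by Get, Update, and Delete, where the
// memory ID is positional and the store ID comes from params.
func itemPath(memoryID string, params memoryParams) string {
	return collectionPath(params.MemoryStoreID) + "/" + url.PathEscape(memoryID)
}

func main() {
	fmt.Println(collectionPath("store-a"))
	// prints /v1/memory_stores/store-a/memories
	fmt.Println(itemPath("mem-1", memoryParams{MemoryStoreID: "store-a"}))
	// prints /v1/memory_stores/store-a/memories/mem-1
}
```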

### MemoryVersions

Params Types:

- <a href="https://pkg.go.dev/github.com/anthropics/anthropic-sdk-go/v2">anthropic</a>.<a href="https://pkg.go.dev/github.com/anthropics/anthropic-sdk-go/v2#BetaManagedAgentsMemoryVersionOperation">BetaManagedAgentsMemoryVersionOperation</a>

Response Types:

- <a href="https://pkg.go.dev/github.com/anthropics/anthropic-sdk-go/v2">anthropic</a>.<a href="https://pkg.go.dev/github.com/anthropics/anthropic-sdk-go/v2#BetaManagedAgentsActorUnion">BetaManagedAgentsActorUnion</a>
- <a href="https://pkg.go.dev/github.com/anthropics/anthropic-sdk-go/v2">anthropic</a>.<a href="https://pkg.go.dev/github.com/anthropics/anthropic-sdk-go/v2#BetaManagedAgentsAPIActor">BetaManagedAgentsAPIActor</a>
- <a href="https://pkg.go.dev/github.com/anthropics/anthropic-sdk-go/v2">anthropic</a>.<a href="https://pkg.go.dev/github.com/anthropics/anthropic-sdk-go/v2#BetaManagedAgentsMemoryVersion">BetaManagedAgentsMemoryVersion</a>
- <a href="https://pkg.go.dev/github.com/anthropics/anthropic-sdk-go/v2">anthropic</a>.<a href="https://pkg.go.dev/github.com/anthropics/anthropic-sdk-go/v2#BetaManagedAgentsMemoryVersionOperation">BetaManagedAgentsMemoryVersionOperation</a>
- <a href="https://pkg.go.dev/github.com/anthropics/anthropic-sdk-go/v2">anthropic</a>.<a href="https://pkg.go.dev/github.com/anthropics/anthropic-sdk-go/v2#BetaManagedAgentsServiceAccountActor">BetaManagedAgentsServiceAccountActor</a>
- <a href="https://pkg.go.dev/github.com/anthropics/anthropic-sdk-go/v2">anthropic</a>.<a href="https://pkg.go.dev/github.com/anthropics/anthropic-sdk-go/v2#BetaManagedAgentsSessionActor">BetaManagedAgentsSessionActor</a>
- <a href="https://pkg.go.dev/github.com/anthropics/anthropic-sdk-go/v2">anthropic</a>.<a href="https://pkg.go.dev/github.com/anthropics/anthropic-sdk-go/v2#BetaManagedAgentsUserActor">BetaManagedAgentsUserActor</a>

Methods:

- <code title="get /v1/memory_stores/{memory_store_id}/memory_versions/{memory_version_id}">client.Beta.MemoryStores.MemoryVersions.<a href="https://pkg.go.dev/github.com/anthropics/anthropic-sdk-go/v2#BetaMemoryStoreMemoryVersionService.Get">Get</a>(ctx <a href="https://pkg.go.dev/context">context</a>.<a href="https://pkg.go.dev/context#Context">Context</a>, memoryVersionID <a href="https://pkg.go.dev/builtin#string">string</a>, params <a href="https://pkg.go.dev/github.com/anthropics/anthropic-sdk-go/v2">anthropic</a>.<a href="https://pkg.go.dev/github.com/anthropics/anthropic-sdk-go/v2#BetaMemoryStoreMemoryVersionGetParams">BetaMemoryStoreMemoryVersionGetParams</a>) (\*<a href="https://pkg.go.dev/github.com/anthropics/anthropic-sdk-go/v2">anthropic</a>.<a href="https://pkg.go.dev/github.com/anthropics/anthropic-sdk-go/v2#BetaManagedAgentsMemoryVersion">BetaManagedAgentsMemoryVersion</a>, <a href="https://pkg.go.dev/builtin#error">error</a>)</code>
- <code title="get /v1/memory_stores/{memory_store_id}/memory_versions">client.Beta.MemoryStores.MemoryVersions.<a href="https://pkg.go.dev/github.com/anthropics/anthropic-sdk-go/v2#BetaMemoryStoreMemoryVersionService.List">List</a>(ctx <a href="https://pkg.go.dev/context">context</a>.<a href="https://pkg.go.dev/context#Context">Context</a>, memoryStoreID <a href="https://pkg.go.dev/builtin#string">string</a>, params <a href="https://pkg.go.dev/github.com/anthropics/anthropic-sdk-go/v2">anthropic</a>.<a href="https://pkg.go.dev/github.com/anthropics/anthropic-sdk-go/v2#BetaMemoryStoreMemoryVersionListParams">BetaMemoryStoreMemoryVersionListParams</a>) (\*<a href="https://pkg.go.dev/github.com/anthropics/anthropic-sdk-go/v2/packages/pagination">pagination</a>.<a href="https://pkg.go.dev/github.com/anthropics/anthropic-sdk-go/v2/packages/pagination#PageCursor">PageCursor</a>[<a href="https://pkg.go.dev/github.com/anthropics/anthropic-sdk-go/v2">anthropic</a>.<a href="https://pkg.go.dev/github.com/anthropics/anthropic-sdk-go/v2#BetaManagedAgentsMemoryVersion">BetaManagedAgentsMemoryVersion</a>], <a href="https://pkg.go.dev/builtin#error">error</a>)</code>
- <code title="post /v1/memory_stores/{memory_store_id}/memory_versions/{memory_version_id}/redact">client.Beta.MemoryStores.MemoryVersions.<a href="https://pkg.go.dev/github.com/anthropics/anthropic-sdk-go/v2#BetaMemoryStoreMemoryVersionService.Redact">Redact</a>(ctx <a href="https://pkg.go.dev/context">context</a>.<a href="https://pkg.go.dev/context#Context">Context</a>, memoryVersionID <a href="https://pkg.go.dev/builtin#string">string</a>, params <a href="https://pkg.go.dev/github.com/anthropics/anthropic-sdk-go/v2">anthropic</a>.<a href="https://pkg.go.dev/github.com/anthropics/anthropic-sdk-go/v2#BetaMemoryStoreMemoryVersionRedactParams">BetaMemoryStoreMemoryVersionRedactParams</a>) (\*<a href="https://pkg.go.dev/github.com/anthropics/anthropic-sdk-go/v2">anthropic</a>.<a href="https://pkg.go.dev/github.com/anthropics/anthropic-sdk-go/v2#BetaManagedAgentsMemoryVersion">BetaManagedAgentsMemoryVersion</a>, <a href="https://pkg.go.dev/builtin#error">error</a>)</code>
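
`Redact` accepts one `memoryVersionID` per call, so redacting several versions means one request each. Here is a minimal sketch of that loop, with the call injected as a function so it runs without the SDK. The `redactFunc` type, `redactAll`, `demo`, and the sample IDs are hypothetical, and stopping at the first failure is a design choice of this sketch.

```go
package main

import (
	"context"
	"errors"
	"fmt"
)

// redactFunc is a hypothetical adapter type for a single Redact call.
type redactFunc func(ctx context.Context, memoryVersionID string) error

// redactAll redacts versions in order and stops at the first failure.
// It returns how many versions were redacted before stopping.
func redactAll(ctx context.Context, ids []string, redact redactFunc) (int, error) {
	for i, id := range ids {
		if err := redact(ctx, id); err != nil {
			return i, fmt.Errorf("redact %s: %w", id, err)
		}
	}
	return len(ids), nil
}

// demo uses a fake call that fails on the second hypothetical ID.
func demo() (int, error) {
	fake := func(_ context.Context, id string) error {
		if id == "ver-2" {
			return errors.New("simulated failure")
		}
		return nil
	}
	return redactAll(context.Background(), []string{"ver-1", "ver-2", "ver-3"}, fake)
}

func main() {
	n, err := demo()
	fmt.Println(n, err) // prints 1 redact ver-2: simulated failure
}
```

With the SDK, `redact` could be a closure around `client.Beta.MemoryStores.MemoryVersions.Redact` that fills in `BetaMemoryStoreMemoryVersionRedactParams` and returns only the error. The returned count lets a caller resume from `ids[n:]`.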

## Files

Response Types:

- <a href="https://pkg.go.dev/github.com/anthropics/anthropic-sdk-go/v2">anthropic</a>.<a href="https://pkg.go.dev/github.com/anthropics/anthropic-sdk-go/v2#BetaDeletedFile">BetaDeletedFile</a>
- <a href="https://pkg.go.dev/github.com/anthropics/anthropic-sdk-go/v2">anthropic</a>.<a href="https://pkg.go.dev/github.com/anthropics/anthropic-sdk-go/v2#BetaFileMetadata">BetaFileMetadata</a>
- <a href="https://pkg.go.dev/github.com/anthropics/anthropic-sdk-go/v2">anthropic</a>.<a href="https://pkg.go.dev/github.com/anthropics/anthropic-sdk-go/v2#BetaFileScope">BetaFileScope</a>

Methods:

- <code title="get /v1/files">client.Beta.Files.<a href="https://pkg.go.dev/github.com/anthropics/anthropic-sdk-go/v2#BetaFileService.List">List</a>(ctx <a href="https://pkg.go.dev/context">context</a>.<a href="https://pkg.go.dev/context#Context">Context</a>, params <a href="https://pkg.go.dev/github.com/anthropics/anthropic-sdk-go/v2">anthropic</a>.<a href="https://pkg.go.dev/github.com/anthropics/anthropic-sdk-go/v2#BetaFileListParams">BetaFileListParams</a>) (\*<a href="https://pkg.go.dev/github.com/anthropics/anthropic-sdk-go/v2/packages/pagination">pagination</a>.<a href="https://pkg.go.dev/github.com/anthropics/anthropic-sdk-go/v2/packages/pagination#PageCursor">PageCursor</a>[<a href="https://pkg.go.dev/github.com/anthropics/anthropic-sdk-go/v2">anthropic</a>.<a href="https://pkg.go.dev/github.com/anthropics/anthropic-sdk-go/v2#BetaFileMetadata">BetaFileMetadata</a>], <a href="https://pkg.go.dev/builtin#error">error</a>)</code>
- <code title="delete /v1/files/{file_id}">client.Beta.Files.<a href="https://pkg.go.dev/github.com/anthropics/anthropic-sdk-go/v2#BetaFileService.Delete">Delete</a>(ctx <a href="https://pkg.go.dev/context">context</a>.<a href="https://pkg.go.dev/context#Context">Context</a>, fileID <a href="https://pkg.go.dev/builtin#string">string</a>, body <a href="https://pkg.go.dev/github.com/anthropics/anthropic-sdk-go/v2">anthropic</a>.<a href="https://pkg.go.dev/github.com/anthropics/anthropic-sdk-go/v2#BetaFileDeleteParams">BetaFileDeleteParams</a>) (\*<a href="https://pkg.go.dev/github.com/anthropics/anthropic-sdk-go/v2">anthropic</a>.<a href="https://pkg.go.dev/github.com/anthropics/anthropic-sdk-go/v2#BetaDeletedFile">BetaDeletedFile</a>, <a href="https://pkg.go.dev/builtin#error">error</a>)</code>
- <code title="get /v1/files/{file_id}/content">client.Beta.Files.<a href="https://pkg.go.dev/github.com/anthropics/anthropic-sdk-go/v2#BetaFileService.Download">Download</a>(ctx <a href="https://pkg.go.dev/context">context</a>.<a href="https://pkg.go.dev/context#Context">Context</a>, fileID <a href="https://pkg.go.dev/builtin#string">string</a>, query <a href="https://pkg.go.dev/github.com/anthropics/anthropic-sdk-go/v2">anthropic</a>.<a href="https://pkg.go.dev/github.com/anthropics/anthropic-sdk-go/v2#BetaFileDownloadParams">BetaFileDownloadParams</a>) (\*http.Response, <a href="https://pkg.go.dev/builtin#error">error</a>)</code>
- <code title="get /v1/files/{file_id}">client.Beta.Files.<a href="https://pkg.go.dev/github.com/anthropics/anthropic-sdk-go/v2#BetaFileService.GetMetadata">GetMetadata</a>(ctx <a href="https://pkg.go.dev/context">context</a>.<a href="https://pkg.go.dev/context#Context">Context</a>, fileID <a href="https://pkg.go.dev/builtin#string">string</a>, query <a href="https://pkg.go.dev/github.com/anthropics/anthropic-sdk-go/v2">anthropic</a>.<a href="https://pkg.go.dev/github.com/anthropics/anthropic-sdk-go/v2#BetaFileGetMetadataParams">BetaFileGetMetadataParams</a>) (\*<a href="https://pkg.go.dev/github.com/anthropics/anthropic-sdk-go/v2">anthropic</a>.<a href="https://pkg.go.dev/github.com/anthropics/anthropic-sdk-go/v2#BetaFileMetadata">BetaFileMetadata</a>, <a href="https://pkg.go.dev/builtin#error">error</a>)</code>
- <code title="post /v1/files">client.Beta.Files.<a href="https://pkg.go.dev/github.com/anthropics/anthropic-sdk-go/v2#BetaFileService.Upload">Upload</a>(ctx <a href="https://pkg.go.dev/context">context</a>.<a href="https://pkg.go.dev/context#Context">Context</a>, params <a href="https://pkg.go.dev/github.com/anthropics/anthropic-sdk-go/v2">anthropic</a>.<a href="https://pkg.go.dev/github.com/anthropics/anthropic-sdk-go/v2#BetaFileUploadParams">BetaFileUploadParams</a>) (\*<a href="https://pkg.go.dev/github.com/anthropics/anthropic-sdk-go/v2">anthropic</a>.<a href="https://pkg.go.dev/github.com/anthropics/anthropic-sdk-go/v2#BetaFileMetadata">BetaFileMetadata</a>, <a href="https://pkg.go.dev/builtin#error">error</a>)</code>
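
`Download` returns a raw `*http.Response` instead of a decoded struct, so the caller reads the body and, per the usual `net/http` contract, closes it. This is a minimal sketch of that handling, with the call injected as a function so it runs without the SDK. The `downloadFunc` type, `copyDownload`, `demo`, the file ID, and the content are hypothetical.

```go
package main

import (
	"context"
	"fmt"
	"io"
	"net/http"
	"strings"
)

// downloadFunc is a hypothetical adapter type for a single Download call.
type downloadFunc func(ctx context.Context, fileID string) (*http.Response, error)

// copyDownload streams the response body into w and closes the body.
// It returns the number of bytes written.
func copyDownload(ctx context.Context, download downloadFunc, fileID string, w io.Writer) (int64, error) {
	resp, err := download(ctx, fileID)
	if err != nil {
		return 0, err
	}
	defer resp.Body.Close()
	return io.Copy(w, resp.Body)
}

// demo substitutes an in-memory response for a real request.
func demo() (string, error) {
	fake := func(_ context.Context, _ string) (*http.Response, error) {
		return &http.Response{
			StatusCode: http.StatusOK,
			Body:       io.NopCloser(strings.NewReader("hello")),
		}, nil
	}
	var out strings.Builder
	_, err := copyDownload(context.Background(), fake, "file-a", &out)
	return out.String(), err
}

func main() {
	content, err := demo()
	if err != nil {
		panic(err)
	}
	fmt.Println(content) // prints hello
}
```

With the SDK, `download` could be a closure returning `client.Beta.Files.Download(ctx, fileID, anthropic.BetaFileDownloadParams{})`, assuming no params field is required. Passing an `*os.File` as `w` streams the content to disk without buffering it all in memory.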

## Skills

Response Types:

- <a href="https://pkg.go.dev/github.com/anthropics/anthropic-sdk-go/v2">anthropic</a>.<a href="https://pkg.go.dev/github.com/anthropics/anthropic-sdk-go/v2#BetaDeletedSkill">BetaDeletedSkill</a>
- <a href="https://pkg.go.dev/github.com/anthropics/anthropic-sdk-go/v2">anthropic</a>.<a href="https://pkg.go.dev/github.com/anthropics/anthropic-sdk-go/v2#BetaSkill">BetaSkill</a>
- <a href="https://pkg.go.dev/github.com/anthropics/anthropic-sdk-go/v2">anthropic</a>.<a href="https://pkg.go.dev/github.com/anthropics/anthropic-sdk-go/v2#BetaSkillSource">BetaSkillSource</a>

Methods:

- <code title="post /v1/skills">client.Beta.Skills.<a href="https://pkg.go.dev/github.com/anthropics/anthropic-sdk-go/v2#BetaSkillService.New">New</a>(ctx <a href="https://pkg.go.dev/context">context</a>.<a href="https://pkg.go.dev/context#Context">Context</a>, params <a href="https://pkg.go.dev/github.com/anthropics/anthropic-sdk-go/v2">anthropic</a>.<a href="https://pkg.go.dev/github.com/anthropics/anthropic-sdk-go/v2#BetaSkillNewParams">BetaSkillNewParams</a>) (\*<a href="https://pkg.go.dev/github.com/anthropics/anthropic-sdk-go/v2">anthropic</a>.<a href="https://pkg.go.dev/github.com/anthropics/anthropic-sdk-go/v2#BetaSkill">BetaSkill</a>, <a href="https://pkg.go.dev/builtin#error">error</a>)</code>
- <code title="get /v1/skills/{skill_id}">client.Beta.Skills.<a href="https://pkg.go.dev/github.com/anthropics/anthropic-sdk-go/v2#BetaSkillService.Get">Get</a>(ctx <a href="https://pkg.go.dev/context">context</a>.<a href="https://pkg.go.dev/context#Context">Context</a>, skillID <a href="https://pkg.go.dev/builtin#string">string</a>, query <a href="https://pkg.go.dev/github.com/anthropics/anthropic-sdk-go/v2">anthropic</a>.<a href="https://pkg.go.dev/github.com/anthropics/anthropic-sdk-go/v2#BetaSkillGetParams">BetaSkillGetParams</a>) (\*<a href="https://pkg.go.dev/github.com/anthropics/anthropic-sdk-go/v2">anthropic</a>.<a href="https://pkg.go.dev/github.com/anthropics/anthropic-sdk-go/v2#BetaSkill">BetaSkill</a>, <a href="https://pkg.go.dev/builtin#error">error</a>)</code>
- <code title="get /v1/skills">client.Beta.Skills.<a href="https://pkg.go.dev/github.com/anthropics/anthropic-sdk-go/v2#BetaSkillService.List">List</a>(ctx <a href="https://pkg.go.dev/context">context</a>.<a href="https://pkg.go.dev/context#Context">Context</a>, params <a href="https://pkg.go.dev/github.com/anthropics/anthropic-sdk-go/v2">anthropic</a>.<a href="https://pkg.go.dev/github.com/anthropics/anthropic-sdk-go/v2#BetaSkillListParams">BetaSkillListParams</a>) (\*<a href="https://pkg.go.dev/github.com/anthropics/anthropic-sdk-go/v2/packages/pagination">pagination</a>.<a href="https://pkg.go.dev/github.com/anthropics/anthropic-sdk-go/v2/packages/pagination#PageCursor">PageCursor</a>[<a href="https://pkg.go.dev/github.com/anthropics/anthropic-sdk-go/v2">anthropic</a>.<a href="https://pkg.go.dev/github.com/anthropics/anthropic-sdk-go/v2#BetaSkill">BetaSkill</a>], <a href="https://pkg.go.dev/builtin#error">error</a>)</code>
- <code title="delete /v1/skills/{skill_id}">client.Beta.Skills.<a href="https://pkg.go.dev/github.com/anthropics/anthropic-sdk-go/v2#BetaSkillService.Delete">Delete</a>(ctx <a href="https://pkg.go.dev/context">context</a>.<a href="https://pkg.go.dev/context#Context">Context</a>, skillID <a href="https://pkg.go.dev/builtin#string">string</a>, body <a href="https://pkg.go.dev/github.com/anthropics/anthropic-sdk-go/v2">anthropic</a>.<a href="https://pkg.go.dev/github.com/anthropics/anthropic-sdk-go/v2#BetaSkillDeleteParams">BetaSkillDeleteParams</a>) (\*<a href="https://pkg.go.dev/github.com/anthropics/anthropic-sdk-go/v2">anthropic</a>.<a href="https://pkg.go.dev/github.com/anthropics/anthropic-sdk-go/v2#BetaDeletedSkill">BetaDeletedSkill</a>, <a href="https://pkg.go.dev/builtin#error">error</a>)</code>

### Versions

Response Types:

- <a href="https://pkg.go.dev/github.com/anthropics/anthropic-sdk-go/v2">anthropic</a>.<a href="https://pkg.go.dev/github.com/anthropics/anthropic-sdk-go/v2#BetaDeletedSkillVersion">BetaDeletedSkillVersion</a>
- <a href="https://pkg.go.dev/github.com/anthropics/anthropic-sdk-go/v2">anthropic</a>.<a href="https://pkg.go.dev/github.com/anthropics/anthropic-sdk-go/v2#BetaSkillVersion">BetaSkillVersion</a>

Methods:

- <code title="post /v1/skills/{skill_id}/versions">client.Beta.Skills.Versions.<a href="https://pkg.go.dev/github.com/anthropics/anthropic-sdk-go/v2#BetaSkillVersionService.New">New</a>(ctx <a href="https://pkg.go.dev/context">context</a>.<a href="https://pkg.go.dev/context#Context">Context</a>, skillID <a href="https://pkg.go.dev/builtin#string">string</a>, params <a href="https://pkg.go.dev/github.com/anthropics/anthropic-sdk-go/v2">anthropic</a>.<a href="https://pkg.go.dev/github.com/anthropics/anthropic-sdk-go/v2#BetaSkillVersionNewParams">BetaSkillVersionNewParams</a>) (\*<a href="https://pkg.go.dev/github.com/anthropics/anthropic-sdk-go/v2">anthropic</a>.<a href="https://pkg.go.dev/github.com/anthropics/anthropic-sdk-go/v2#BetaSkillVersion">BetaSkillVersion</a>, <a href="https://pkg.go.dev/builtin#error">error</a>)</code>
- <code title="get /v1/skills/{skill_id}/versions/{version}">client.Beta.Skills.Versions.<a href="https://pkg.go.dev/github.com/anthropics/anthropic-sdk-go/v2#BetaSkillVersionService.Get">Get</a>(ctx <a href="https://pkg.go.dev/context">context</a>.<a href="https://pkg.go.dev/context#Context">Context</a>, version <a href="https://pkg.go.dev/builtin#string">string</a>, params <a href="https://pkg.go.dev/github.com/anthropics/anthropic-sdk-go/v2">anthropic</a>.<a href="https://pkg.go.dev/github.com/anthropics/anthropic-sdk-go/v2#BetaSkillVersionGetParams">BetaSkillVersionGetParams</a>) (\*<a href="https://pkg.go.dev/github.com/anthropics/anthropic-sdk-go/v2">anthropic</a>.<a href="https://pkg.go.dev/github.com/anthropics/anthropic-sdk-go/v2#BetaSkillVersion">BetaSkillVersion</a>, <a href="https://pkg.go.dev/builtin#error">error</a>)</code>
- <code title="get /v1/skills/{skill_id}/versions">client.Beta.Skills.Versions.<a href="https://pkg.go.dev/github.com/anthropics/anthropic-sdk-go/v2#BetaSkillVersionService.List">List</a>(ctx <a href="https://pkg.go.dev/context">context</a>.<a href="https://pkg.go.dev/context#Context">Context</a>, skillID <a href="https://pkg.go.dev/builtin#string">string</a>, params <a href="https://pkg.go.dev/github.com/anthropics/anthropic-sdk-go/v2">anthropic</a>.<a href="https://pkg.go.dev/github.com/anthropics/anthropic-sdk-go/v2#BetaSkillVersionListParams">BetaSkillVersionListParams</a>) (\*<a href="https://pkg.go.dev/github.com/anthropics/anthropic-sdk-go/v2/packages/pagination">pagination</a>.<a href="https://pkg.go.dev/github.com/anthropics/anthropic-sdk-go/v2/packages/pagination#PageCursor">PageCursor</a>[<a href="https://pkg.go.dev/github.com/anthropics/anthropic-sdk-go/v2">anthropic</a>.<a href="https://pkg.go.dev/github.com/anthropics/anthropic-sdk-go/v2#BetaSkillVersion">BetaSkillVersion</a>], <a href="https://pkg.go.dev/builtin#error">error</a>)</code>
- <code title="delete /v1/skills/{skill_id}/versions/{version}">client.Beta.Skills.Versions.<a href="https://pkg.go.dev/github.com/anthropics/anthropic-sdk-go/v2#BetaSkillVersionService.Delete">Delete</a>(ctx <a href="https://pkg.go.dev/context">context</a>.<a href="https://pkg.go.dev/context#Context">Context</a>, version <a href="https://pkg.go.dev/builtin#string">string</a>, params <a href="https://pkg.go.dev/github.com/anthropics/anthropic-sdk-go/v2">anthropic</a>.<a href="https://pkg.go.dev/github.com/anthropics/anthropic-sdk-go/v2#BetaSkillVersionDeleteParams">BetaSkillVersionDeleteParams</a>) (\*<a href="https://pkg.go.dev/github.com/anthropics/anthropic-sdk-go/v2">anthropic</a>.<a href="https://pkg.go.dev/github.com/anthropics/anthropic-sdk-go/v2#BetaDeletedSkillVersion">BetaDeletedSkillVersion</a>, <a href="https://pkg.go.dev/builtin#error">error</a>)</code>
- <code title="get /v1/skills/{skill_id}/versions/{version}/content">client.Beta.Skills.Versions.<a href="https://pkg.go.dev/github.com/anthropics/anthropic-sdk-go/v2#BetaSkillVersionService.Download">Download</a>(ctx <a href="https://pkg.go.dev/context">context</a>.<a href="https://pkg.go.dev/context#Context">Context</a>, version <a href="https://pkg.go.dev/builtin#string">string</a>, params <a href="https://pkg.go.dev/github.com/anthropics/anthropic-sdk-go/v2">anthropic</a>.<a href="https://pkg.go.dev/github.com/anthropics/anthropic-sdk-go/v2#BetaSkillVersionDownloadParams">BetaSkillVersionDownloadParams</a>) (\*http.Response, <a href="https://pkg.go.dev/builtin#error">error</a>)</code>

## Webhooks

Response Types:

- <a href="https://pkg.go.dev/github.com/anthropics/anthropic-sdk-go/v2">anthropic</a>.<a href="https://pkg.go.dev/github.com/anthropics/anthropic-sdk-go/v2#BetaWebhookAgentArchivedEventData">BetaWebhookAgentArchivedEventData</a>
- <a href="https://pkg.go.dev/github.com/anthropics/anthropic-sdk-go/v2">anthropic</a>.<a href="https://pkg.go.dev/github.com/anthropics/anthropic-sdk-go/v2#BetaWebhookAgentCreatedEventData">BetaWebhookAgentCreatedEventData</a>
- <a href="https://pkg.go.dev/github.com/anthropics/anthropic-sdk-go/v2">anthropic</a>.<a href="https://pkg.go.dev/github.com/anthropics/anthropic-sdk-go/v2#BetaWebhookAgentDeletedEventData">BetaWebhookAgentDeletedEventData</a>
- <a href="https://pkg.go.dev/github.com/anthropics/anthropic-sdk-go/v2">anthropic</a>.<a href="https://pkg.go.dev/github.com/anthropics/anthropic-sdk-go/v2#BetaWebhookAgentUpdatedEventData">BetaWebhookAgentUpdatedEventData</a>
- <a href="https://pkg.go.dev/github.com/anthropics/anthropic-sdk-go/v2">anthropic</a>.<a href="https://pkg.go.dev/github.com/anthropics/anthropic-sdk-go/v2#BetaWebhookDeploymentArchivedEventData">BetaWebhookDeploymentArchivedEventData</a>
- <a href="https://pkg.go.dev/github.com/anthropics/anthropic-sdk-go/v2">anthropic</a>.<a href="https://pkg.go.dev/github.com/anthropics/anthropic-sdk-go/v2#BetaWebhookDeploymentCreatedEventData">BetaWebhookDeploymentCreatedEventData</a>
- <a href="https://pkg.go.dev/github.com/anthropics/anthropic-sdk-go/v2">anthropic</a>.<a href="https://pkg.go.dev/github.com/anthropics/anthropic-sdk-go/v2#BetaWebhookDeploymentDeletedEventData">BetaWebhookDeploymentDeletedEventData</a>
- <a href="https://pkg.go.dev/github.com/anthropics/anthropic-sdk-go/v2">anthropic</a>.<a href="https://pkg.go.dev/github.com/anthropics/anthropic-sdk-go/v2#BetaWebhookDeploymentPausedEventData">BetaWebhookDeploymentPausedEventData</a>
- <a href="https://pkg.go.dev/github.com/anthropics/anthropic-sdk-go/v2">anthropic</a>.<a href="https://pkg.go.dev/github.com/anthropics/anthropic-sdk-go/v2#BetaWebhookDeploymentRunFailedEventData">BetaWebhookDeploymentRunFailedEventData</a>
- <a href="https://pkg.go.dev/github.com/anthropics/anthropic-sdk-go/v2">anthropic</a>.<a href="https://pkg.go.dev/github.com/anthropics/anthropic-sdk-go/v2#BetaWebhookDeploymentRunStartedEventData">BetaWebhookDeploymentRunStartedEventData</a>
- <a href="https://pkg.go.dev/github.com/anthropics/anthropic-sdk-go/v2">anthropic</a>.<a href="https://pkg.go.dev/github.com/anthropics/anthropic-sdk-go/v2#BetaWebhookDeploymentRunSucceededEventData">BetaWebhookDeploymentRunSucceededEventData</a>
- <a href="https://pkg.go.dev/github.com/anthropics/anthropic-sdk-go/v2">anthropic</a>.<a href="https://pkg.go.dev/github.com/anthropics/anthropic-sdk-go/v2#BetaWebhookDeploymentUnpausedEventData">BetaWebhookDeploymentUnpausedEventData</a>
- <a href="https://pkg.go.dev/github.com/anthropics/anthropic-sdk-go/v2">anthropic</a>.<a href="https://pkg.go.dev/github.com/anthropics/anthropic-sdk-go/v2#BetaWebhookDeploymentUpdatedEventData">BetaWebhookDeploymentUpdatedEventData</a>
- <a href="https://pkg.go.dev/github.com/anthropics/anthropic-sdk-go/v2">anthropic</a>.<a href="https://pkg.go.dev/github.com/anthropics/anthropic-sdk-go/v2#BetaWebhookEnvironmentArchivedEventData">BetaWebhookEnvironmentArchivedEventData</a>
- <a href="https://pkg.go.dev/github.com/anthropics/anthropic-sdk-go/v2">anthropic</a>.<a href="https://pkg.go.dev/github.com/anthropics/anthropic-sdk-go/v2#BetaWebhookEnvironmentCreatedEventData">BetaWebhookEnvironmentCreatedEventData</a>
- <a href="https://pkg.go.dev/github.com/anthropics/anthropic-sdk-go/v2">anthropic</a>.<a href="https://pkg.go.dev/github.com/anthropics/anthropic-sdk-go/v2#BetaWebhookEnvironmentDeletedEventData">BetaWebhookEnvironmentDeletedEventData</a>
- <a href="https://pkg.go.dev/github.com/anthropics/anthropic-sdk-go/v2">anthropic</a>.<a href="https://pkg.go.dev/github.com/anthropics/anthropic-sdk-go/v2#BetaWebhookEnvironmentUpdatedEventData">BetaWebhookEnvironmentUpdatedEventData</a>
- <a href="https://pkg.go.dev/github.com/anthropics/anthropic-sdk-go/v2">anthropic</a>.<a href="https://pkg.go.dev/github.com/anthropics/anthropic-sdk-go/v2#UnwrapWebhookEvent">UnwrapWebhookEvent</a>
- <a href="https://pkg.go.dev/github.com/anthropics/anthropic-sdk-go/v2">anthropic</a>.<a href="https://pkg.go.dev/github.com/anthropics/anthropic-sdk-go/v2#BetaWebhookEventDataUnion">BetaWebhookEventDataUnion</a>
- <a href="https://pkg.go.dev/github.com/anthropics/anthropic-sdk-go/v2">anthropic</a>.<a href="https://pkg.go.dev/github.com/anthropics/anthropic-sdk-go/v2#BetaWebhookExternalKeyFailedEventData">BetaWebhookExternalKeyFailedEventData</a>
- <a href="https://pkg.go.dev/github.com/anthropics/anthropic-sdk-go/v2">anthropic</a>.<a href="https://pkg.go.dev/github.com/anthropics/anthropic-sdk-go/v2#BetaWebhookExternalKeyRecoveredEventData">BetaWebhookExternalKeyRecoveredEventData</a>
- <a href="https://pkg.go.dev/github.com/anthropics/anthropic-sdk-go/v2">anthropic</a>.<a href="https://pkg.go.dev/github.com/anthropics/anthropic-sdk-go/v2#BetaWebhookExternalStorageFailedEventData">BetaWebhookExternalStorageFailedEventData</a>
- <a href="https://pkg.go.dev/github.com/anthropics/anthropic-sdk-go/v2">anthropic</a>.<a href="https://pkg.go.dev/github.com/anthropics/anthropic-sdk-go/v2#BetaWebhookExternalStorageRecoveredEventData">BetaWebhookExternalStorageRecoveredEventData</a>
- <a href="https://pkg.go.dev/github.com/anthropics/anthropic-sdk-go/v2">anthropic</a>.<a href="https://pkg.go.dev/github.com/anthropics/anthropic-sdk-go/v2#BetaWebhookMemoryStoreArchivedEventData">BetaWebhookMemoryStoreArchivedEventData</a>
- <a href="https://pkg.go.dev/github.com/anthropics/anthropic-sdk-go/v2">anthropic</a>.<a href="https://pkg.go.dev/github.com/anthropics/anthropic-sdk-go/v2#BetaWebhookMemoryStoreCreatedEventData">BetaWebhookMemoryStoreCreatedEventData</a>
- <a href="https://pkg.go.dev/github.com/anthropics/anthropic-sdk-go/v2">anthropic</a>.<a href="https://pkg.go.dev/github.com/anthropics/anthropic-sdk-go/v2#BetaWebhookMemoryStoreDeletedEventData">BetaWebhookMemoryStoreDeletedEventData</a>
- <a href="https://pkg.go.dev/github.com/anthropics/anthropic-sdk-go/v2">anthropic</a>.<a href="https://pkg.go.dev/github.com/anthropics/anthropic-sdk-go/v2#BetaWebhookSessionArchivedEventData">BetaWebhookSessionArchivedEventData</a>
- <a href="https://pkg.go.dev/github.com/anthropics/anthropic-sdk-go/v2">anthropic</a>.<a href="https://pkg.go.dev/github.com/anthropics/anthropic-sdk-go/v2#BetaWebhookSessionBudgetReachedEventData">BetaWebhookSessionBudgetReachedEventData</a>
- <a href="https://pkg.go.dev/github.com/anthropics/anthropic-sdk-go/v2">anthropic</a>.<a href="https://pkg.go.dev/github.com/anthropics/anthropic-sdk-go/v2#BetaWebhookSessionCreatedEventData">BetaWebhookSessionCreatedEventData</a>
- <a href="https://pkg.go.dev/github.com/anthropics/anthropic-sdk-go/v2">anthropic</a>.<a href="https://pkg.go.dev/github.com/anthropics/anthropic-sdk-go/v2#BetaWebhookSessionDeletedEventData">BetaWebhookSessionDeletedEventData</a>
- <a href="https://pkg.go.dev/github.com/anthropics/anthropic-sdk-go/v2">anthropic</a>.<a href="https://pkg.go.dev/github.com/anthropics/anthropic-sdk-go/v2#BetaWebhookSessionIdledEventData">BetaWebhookSessionIdledEventData</a>
- <a href="https://pkg.go.dev/github.com/anthropics/anthropic-sdk-go/v2">anthropic</a>.<a href="https://pkg.go.dev/github.com/anthropics/anthropic-sdk-go/v2#BetaWebhookSessionOutcomeEvaluationEndedEventData">BetaWebhookSessionOutcomeEvaluationEndedEventData</a>
- <a href="https://pkg.go.dev/github.com/anthropics/anthropic-sdk-go/v2">anthropic</a>.<a href="https://pkg.go.dev/github.com/anthropics/anthropic-sdk-go/v2#BetaWebhookSessionPendingEventData">BetaWebhookSessionPendingEventData</a>
- <a href="https://pkg.go.dev/github.com/anthropics/anthropic-sdk-go/v2">anthropic</a>.<a href="https://pkg.go.dev/github.com/anthropics/anthropic-sdk-go/v2#BetaWebhookSessionRequiresActionEventData">BetaWebhookSessionRequiresActionEventData</a>
- <a href="https://pkg.go.dev/github.com/anthropics/anthropic-sdk-go/v2">anthropic</a>.<a href="https://pkg.go.dev/github.com/anthropics/anthropic-sdk-go/v2#BetaWebhookSessionRunningEventData">BetaWebhookSessionRunningEventData</a>
- <a href="https://pkg.go.dev/github.com/anthropics/anthropic-sdk-go/v2">anthropic</a>.<a href="https://pkg.go.dev/github.com/anthropics/anthropic-sdk-go/v2#BetaWebhookSessionStatusIdledEventData">BetaWebhookSessionStatusIdledEventData</a>
- <a href="https://pkg.go.dev/github.com/anthropics/anthropic-sdk-go/v2">anthropic</a>.<a href="https://pkg.go.dev/github.com/anthropics/anthropic-sdk-go/v2#BetaWebhookSessionStatusRescheduledEventData">BetaWebhookSessionStatusRescheduledEventData</a>
- <a href="https://pkg.go.dev/github.com/anthropics/anthropic-sdk-go/v2">anthropic</a>.<a href="https://pkg.go.dev/github.com/anthropics/anthropic-sdk-go/v2#BetaWebhookSessionStatusRunStartedEventData">BetaWebhookSessionStatusRunStartedEventData</a>
- <a href="https://pkg.go.dev/github.com/anthropics/anthropic-sdk-go/v2">anthropic</a>.<a href="https://pkg.go.dev/github.com/anthropics/anthropic-sdk-go/v2#BetaWebhookSessionStatusTerminatedEventData">BetaWebhookSessionStatusTerminatedEventData</a>
- <a href="https://pkg.go.dev/github.com/anthropics/anthropic-sdk-go/v2">anthropic</a>.<a href="https://pkg.go.dev/github.com/anthropics/anthropic-sdk-go/v2#BetaWebhookSessionThreadCreatedEventData">BetaWebhookSessionThreadCreatedEventData</a>
- <a href="https://pkg.go.dev/github.com/anthropics/anthropic-sdk-go/v2">anthropic</a>.<a href="https://pkg.go.dev/github.com/anthropics/anthropic-sdk-go/v2#BetaWebhookSessionThreadIdledEventData">BetaWebhookSessionThreadIdledEventData</a>
- <a href="https://pkg.go.dev/github.com/anthropics/anthropic-sdk-go/v2">anthropic</a>.<a href="https://pkg.go.dev/github.com/anthropics/anthropic-sdk-go/v2#BetaWebhookSessionThreadTerminatedEventData">BetaWebhookSessionThreadTerminatedEventData</a>
- <a href="https://pkg.go.dev/github.com/anthropics/anthropic-sdk-go/v2">anthropic</a>.<a href="https://pkg.go.dev/github.com/anthropics/anthropic-sdk-go/v2#BetaWebhookSessionUpdatedEventData">BetaWebhookSessionUpdatedEventData</a>
- <a href="https://pkg.go.dev/github.com/anthropics/anthropic-sdk-go/v2">anthropic</a>.<a href="https://pkg.go.dev/github.com/anthropics/anthropic-sdk-go/v2#BetaWebhookUserProfileEnforcementActionOpenedEventData">BetaWebhookUserProfileEnforcementActionOpenedEventData</a>
- <a href="https://pkg.go.dev/github.com/anthropics/anthropic-sdk-go/v2">anthropic</a>.<a href="https://pkg.go.dev/github.com/anthropics/anthropic-sdk-go/v2#BetaWebhookUserProfileEnforcementActionResolvedEventData">BetaWebhookUserProfileEnforcementActionResolvedEventData</a>
- <a href="https://pkg.go.dev/github.com/anthropics/anthropic-sdk-go/v2">anthropic</a>.<a href="https://pkg.go.dev/github.com/anthropics/anthropic-sdk-go/v2#BetaWebhookUserProfileProgramStatusUpdatedEventData">BetaWebhookUserProfileProgramStatusUpdatedEventData</a>
- <a href="https://pkg.go.dev/github.com/anthropics/anthropic-sdk-go/v2">anthropic</a>.<a href="https://pkg.go.dev/github.com/anthropics/anthropic-sdk-go/v2#BetaWebhookVaultArchivedEventData">BetaWebhookVaultArchivedEventData</a>
- <a href="https://pkg.go.dev/github.com/anthropics/anthropic-sdk-go/v2">anthropic</a>.<a href="https://pkg.go.dev/github.com/anthropics/anthropic-sdk-go/v2#BetaWebhookVaultCreatedEventData">BetaWebhookVaultCreatedEventData</a>
- <a href="https://pkg.go.dev/github.com/anthropics/anthropic-sdk-go/v2">anthropic</a>.<a href="https://pkg.go.dev/github.com/anthropics/anthropic-sdk-go/v2#BetaWebhookVaultCredentialArchivedEventData">BetaWebhookVaultCredentialArchivedEventData</a>
- <a href="https://pkg.go.dev/github.com/anthropics/anthropic-sdk-go/v2">anthropic</a>.<a href="https://pkg.go.dev/github.com/anthropics/anthropic-sdk-go/v2#BetaWebhookVaultCredentialCreatedEventData">BetaWebhookVaultCredentialCreatedEventData</a>
- <a href="https://pkg.go.dev/github.com/anthropics/anthropic-sdk-go/v2">anthropic</a>.<a href="https://pkg.go.dev/github.com/anthropics/anthropic-sdk-go/v2#BetaWebhookVaultCredentialDeletedEventData">BetaWebhookVaultCredentialDeletedEventData</a>
- <a href="https://pkg.go.dev/github.com/anthropics/anthropic-sdk-go/v2">anthropic</a>.<a href="https://pkg.go.dev/github.com/anthropics/anthropic-sdk-go/v2#BetaWebhookVaultCredentialRefreshFailedEventData">BetaWebhookVaultCredentialRefreshFailedEventData</a>
- <a href="https://pkg.go.dev/github.com/anthropics/anthropic-sdk-go/v2">anthropic</a>.<a href="https://pkg.go.dev/github.com/anthropics/anthropic-sdk-go/v2#BetaWebhookVaultDeletedEventData">BetaWebhookVaultDeletedEventData</a>

## UserProfiles

Params Types:

- <a href="https://pkg.go.dev/github.com/anthropics/anthropic-sdk-go/v2">anthropic</a>.<a href="https://pkg.go.dev/github.com/anthropics/anthropic-sdk-go/v2#BetaUserProfileEnforcementStatus">BetaUserProfileEnforcementStatus</a>
- <a href="https://pkg.go.dev/github.com/anthropics/anthropic-sdk-go/v2">anthropic</a>.<a href="https://pkg.go.dev/github.com/anthropics/anthropic-sdk-go/v2#BetaUserProfileExternalUserDetailsParams">BetaUserProfileExternalUserDetailsParams</a>
- <a href="https://pkg.go.dev/github.com/anthropics/anthropic-sdk-go/v2">anthropic</a>.<a href="https://pkg.go.dev/github.com/anthropics/anthropic-sdk-go/v2#BetaUserProfilePolicyAttestationDefinitionParam">BetaUserProfilePolicyAttestationDefinitionParam</a>
- <a href="https://pkg.go.dev/github.com/anthropics/anthropic-sdk-go/v2">anthropic</a>.<a href="https://pkg.go.dev/github.com/anthropics/anthropic-sdk-go/v2#BetaUserProfilePolicyAttestationListMatchParam">BetaUserProfilePolicyAttestationListMatchParam</a>
- <a href="https://pkg.go.dev/github.com/anthropics/anthropic-sdk-go/v2">anthropic</a>.<a href="https://pkg.go.dev/github.com/anthropics/anthropic-sdk-go/v2#BetaUserProfilePolicyAttestationParamsUnion">BetaUserProfilePolicyAttestationParamsUnion</a>

Response Types:

- <a href="https://pkg.go.dev/github.com/anthropics/anthropic-sdk-go/v2">anthropic</a>.<a href="https://pkg.go.dev/github.com/anthropics/anthropic-sdk-go/v2#BetaDeletedUserProfile">BetaDeletedUserProfile</a>
- <a href="https://pkg.go.dev/github.com/anthropics/anthropic-sdk-go/v2">anthropic</a>.<a href="https://pkg.go.dev/github.com/anthropics/anthropic-sdk-go/v2#BetaUserProfile">BetaUserProfile</a>
- <a href="https://pkg.go.dev/github.com/anthropics/anthropic-sdk-go/v2">anthropic</a>.<a href="https://pkg.go.dev/github.com/anthropics/anthropic-sdk-go/v2#BetaUserProfileCyberProgram">BetaUserProfileCyberProgram</a>
- <a href="https://pkg.go.dev/github.com/anthropics/anthropic-sdk-go/v2">anthropic</a>.<a href="https://pkg.go.dev/github.com/anthropics/anthropic-sdk-go/v2#BetaUserProfileCyberRequirements">BetaUserProfileCyberRequirements</a>
- <a href="https://pkg.go.dev/github.com/anthropics/anthropic-sdk-go/v2">anthropic</a>.<a href="https://pkg.go.dev/github.com/anthropics/anthropic-sdk-go/v2#BetaUserProfileCyberTier">BetaUserProfileCyberTier</a>
- <a href="https://pkg.go.dev/github.com/anthropics/anthropic-sdk-go/v2">anthropic</a>.<a href="https://pkg.go.dev/github.com/anthropics/anthropic-sdk-go/v2#BetaUserProfileEfsFeature">BetaUserProfileEfsFeature</a>
- <a href="https://pkg.go.dev/github.com/anthropics/anthropic-sdk-go/v2">anthropic</a>.<a href="https://pkg.go.dev/github.com/anthropics/anthropic-sdk-go/v2#BetaUserProfileEfsProgram">BetaUserProfileEfsProgram</a>
- <a href="https://pkg.go.dev/github.com/anthropics/anthropic-sdk-go/v2">anthropic</a>.<a href="https://pkg.go.dev/github.com/anthropics/anthropic-sdk-go/v2#BetaUserProfileEnforcementActionUnion">BetaUserProfileEnforcementActionUnion</a>
- <a href="https://pkg.go.dev/github.com/anthropics/anthropic-sdk-go/v2">anthropic</a>.<a href="https://pkg.go.dev/github.com/anthropics/anthropic-sdk-go/v2#BetaUserProfileEnforcementActionBan">BetaUserProfileEnforcementActionBan</a>
- <a href="https://pkg.go.dev/github.com/anthropics/anthropic-sdk-go/v2">anthropic</a>.<a href="https://pkg.go.dev/github.com/anthropics/anthropic-sdk-go/v2#BetaUserProfileEnforcementActionNextStep">BetaUserProfileEnforcementActionNextStep</a>
- <a href="https://pkg.go.dev/github.com/anthropics/anthropic-sdk-go/v2">anthropic</a>.<a href="https://pkg.go.dev/github.com/anthropics/anthropic-sdk-go/v2#BetaUserProfileEnforcementActionReason">BetaUserProfileEnforcementActionReason</a>
- <a href="https://pkg.go.dev/github.com/anthropics/anthropic-sdk-go/v2">anthropic</a>.<a href="https://pkg.go.dev/github.com/anthropics/anthropic-sdk-go/v2#BetaUserProfileEnforcementActionRestriction">BetaUserProfileEnforcementActionRestriction</a>
- <a href="https://pkg.go.dev/github.com/anthropics/anthropic-sdk-go/v2">anthropic</a>.<a href="https://pkg.go.dev/github.com/anthropics/anthropic-sdk-go/v2#BetaUserProfileEnforcementStatus">BetaUserProfileEnforcementStatus</a>
- <a href="https://pkg.go.dev/github.com/anthropics/anthropic-sdk-go/v2">anthropic</a>.<a href="https://pkg.go.dev/github.com/anthropics/anthropic-sdk-go/v2#BetaUserProfileEnrollmentURL">BetaUserProfileEnrollmentURL</a>
- <a href="https://pkg.go.dev/github.com/anthropics/anthropic-sdk-go/v2">anthropic</a>.<a href="https://pkg.go.dev/github.com/anthropics/anthropic-sdk-go/v2#BetaUserProfileExternalUserDetails">BetaUserProfileExternalUserDetails</a>
- <a href="https://pkg.go.dev/github.com/anthropics/anthropic-sdk-go/v2">anthropic</a>.<a href="https://pkg.go.dev/github.com/anthropics/anthropic-sdk-go/v2#BetaUserProfilePolicyAttestationUnion">BetaUserProfilePolicyAttestationUnion</a>
- <a href="https://pkg.go.dev/github.com/anthropics/anthropic-sdk-go/v2">anthropic</a>.<a href="https://pkg.go.dev/github.com/anthropics/anthropic-sdk-go/v2#BetaUserProfilePolicyAttestationDefinition">BetaUserProfilePolicyAttestationDefinition</a>
- <a href="https://pkg.go.dev/github.com/anthropics/anthropic-sdk-go/v2">anthropic</a>.<a href="https://pkg.go.dev/github.com/anthropics/anthropic-sdk-go/v2#BetaUserProfilePolicyAttestationListMatch">BetaUserProfilePolicyAttestationListMatch</a>
- <a href="https://pkg.go.dev/github.com/anthropics/anthropic-sdk-go/v2">anthropic</a>.<a href="https://pkg.go.dev/github.com/anthropics/anthropic-sdk-go/v2#BetaUserProfilePolicyAttestationUnspecified">BetaUserProfilePolicyAttestationUnspecified</a>
- <a href="https://pkg.go.dev/github.com/anthropics/anthropic-sdk-go/v2">anthropic</a>.<a href="https://pkg.go.dev/github.com/anthropics/anthropic-sdk-go/v2#BetaUserProfileProgramStatus">BetaUserProfileProgramStatus</a>
- <a href="https://pkg.go.dev/github.com/anthropics/anthropic-sdk-go/v2">anthropic</a>.<a href="https://pkg.go.dev/github.com/anthropics/anthropic-sdk-go/v2#BetaUserProfilePrograms">BetaUserProfilePrograms</a>

Methods:

- <code title="post /v1/user_profiles">client.Beta.UserProfiles.<a href="https://pkg.go.dev/github.com/anthropics/anthropic-sdk-go/v2#BetaUserProfileService.New">New</a>(ctx <a href="https://pkg.go.dev/context">context</a>.<a href="https://pkg.go.dev/context#Context">Context</a>, params <a href="https://pkg.go.dev/github.com/anthropics/anthropic-sdk-go/v2">anthropic</a>.<a href="https://pkg.go.dev/github.com/anthropics/anthropic-sdk-go/v2#BetaUserProfileNewParams">BetaUserProfileNewParams</a>) (\*<a href="https://pkg.go.dev/github.com/anthropics/anthropic-sdk-go/v2">anthropic</a>.<a href="https://pkg.go.dev/github.com/anthropics/anthropic-sdk-go/v2#BetaUserProfile">BetaUserProfile</a>, <a href="https://pkg.go.dev/builtin#error">error</a>)</code>
- <code title="get /v1/user_profiles/{user_profile_id}">client.Beta.UserProfiles.<a href="https://pkg.go.dev/github.com/anthropics/anthropic-sdk-go/v2#BetaUserProfileService.Get">Get</a>(ctx <a href="https://pkg.go.dev/context">context</a>.<a href="https://pkg.go.dev/context#Context">Context</a>, userProfileID <a href="https://pkg.go.dev/builtin#string">string</a>, query <a href="https://pkg.go.dev/github.com/anthropics/anthropic-sdk-go/v2">anthropic</a>.<a href="https://pkg.go.dev/github.com/anthropics/anthropic-sdk-go/v2#BetaUserProfileGetParams">BetaUserProfileGetParams</a>) (\*<a href="https://pkg.go.dev/github.com/anthropics/anthropic-sdk-go/v2">anthropic</a>.<a href="https://pkg.go.dev/github.com/anthropics/anthropic-sdk-go/v2#BetaUserProfile">BetaUserProfile</a>, <a href="https://pkg.go.dev/builtin#error">error</a>)</code>
- <code title="post /v1/user_profiles/{user_profile_id}">client.Beta.UserProfiles.<a href="https://pkg.go.dev/github.com/anthropics/anthropic-sdk-go/v2#BetaUserProfileService.Update">Update</a>(ctx <a href="https://pkg.go.dev/context">context</a>.<a href="https://pkg.go.dev/context#Context">Context</a>, userProfileID <a href="https://pkg.go.dev/builtin#string">string</a>, params <a href="https://pkg.go.dev/github.com/anthropics/anthropic-sdk-go/v2">anthropic</a>.<a href="https://pkg.go.dev/github.com/anthropics/anthropic-sdk-go/v2#BetaUserProfileUpdateParams">BetaUserProfileUpdateParams</a>) (\*<a href="https://pkg.go.dev/github.com/anthropics/anthropic-sdk-go/v2">anthropic</a>.<a href="https://pkg.go.dev/github.com/anthropics/anthropic-sdk-go/v2#BetaUserProfile">BetaUserProfile</a>, <a href="https://pkg.go.dev/builtin#error">error</a>)</code>
- <code title="get /v1/user_profiles">client.Beta.UserProfiles.<a href="https://pkg.go.dev/github.com/anthropics/anthropic-sdk-go/v2#BetaUserProfileService.List">List</a>(ctx <a href="https://pkg.go.dev/context">context</a>.<a href="https://pkg.go.dev/context#Context">Context</a>, params <a href="https://pkg.go.dev/github.com/anthropics/anthropic-sdk-go/v2">anthropic</a>.<a href="https://pkg.go.dev/github.com/anthropics/anthropic-sdk-go/v2#BetaUserProfileListParams">BetaUserProfileListParams</a>) (\*<a href="https://pkg.go.dev/github.com/anthropics/anthropic-sdk-go/v2/packages/pagination">pagination</a>.<a href="https://pkg.go.dev/github.com/anthropics/anthropic-sdk-go/v2/packages/pagination#PageCursor">PageCursor</a>[<a href="https://pkg.go.dev/github.com/anthropics/anthropic-sdk-go/v2">anthropic</a>.<a href="https://pkg.go.dev/github.com/anthropics/anthropic-sdk-go/v2#BetaUserProfile">BetaUserProfile</a>], <a href="https://pkg.go.dev/builtin#error">error</a>)</code>
- <code title="delete /v1/user_profiles/{user_profile_id}">client.Beta.UserProfiles.<a href="https://pkg.go.dev/github.com/anthropics/anthropic-sdk-go/v2#BetaUserProfileService.Delete">Delete</a>(ctx <a href="https://pkg.go.dev/context">context</a>.<a href="https://pkg.go.dev/context#Context">Context</a>, userProfileID <a href="https://pkg.go.dev/builtin#string">string</a>, body <a href="https://pkg.go.dev/github.com/anthropics/anthropic-sdk-go/v2">anthropic</a>.<a href="https://pkg.go.dev/github.com/anthropics/anthropic-sdk-go/v2#BetaUserProfileDeleteParams">BetaUserProfileDeleteParams</a>) (\*<a href="https://pkg.go.dev/github.com/anthropics/anthropic-sdk-go/v2">anthropic</a>.<a href="https://pkg.go.dev/github.com/anthropics/anthropic-sdk-go/v2#BetaDeletedUserProfile">BetaDeletedUserProfile</a>, <a href="https://pkg.go.dev/builtin#error">error</a>)</code>
- <code title="post /v1/user_profiles/{user_profile_id}/enrollment_url">client.Beta.UserProfiles.<a href="https://pkg.go.dev/github.com/anthropics/anthropic-sdk-go/v2#BetaUserProfileService.NewEnrollmentURL">NewEnrollmentURL</a>(ctx <a href="https://pkg.go.dev/context">context</a>.<a href="https://pkg.go.dev/context#Context">Context</a>, userProfileID <a href="https://pkg.go.dev/builtin#string">string</a>, body <a href="https://pkg.go.dev/github.com/anthropics/anthropic-sdk-go/v2">anthropic</a>.<a href="https://pkg.go.dev/github.com/anthropics/anthropic-sdk-go/v2#BetaUserProfileNewEnrollmentURLParams">BetaUserProfileNewEnrollmentURLParams</a>) (\*<a href="https://pkg.go.dev/github.com/anthropics/anthropic-sdk-go/v2">anthropic</a>.<a href="https://pkg.go.dev/github.com/anthropics/anthropic-sdk-go/v2#BetaUserProfileEnrollmentURL">BetaUserProfileEnrollmentURL</a>, <a href="https://pkg.go.dev/builtin#error">error</a>)</code>

### ActionURLs

Params Types:

- <a href="https://pkg.go.dev/github.com/anthropics/anthropic-sdk-go/v2">anthropic</a>.<a href="https://pkg.go.dev/github.com/anthropics/anthropic-sdk-go/v2#BetaUserProfileActionUnionParam">BetaUserProfileActionUnionParam</a>
- <a href="https://pkg.go.dev/github.com/anthropics/anthropic-sdk-go/v2">anthropic</a>.<a href="https://pkg.go.dev/github.com/anthropics/anthropic-sdk-go/v2#BetaUserProfileEnrollEndUserActionParam">BetaUserProfileEnrollEndUserActionParam</a>

Response Types:

- <a href="https://pkg.go.dev/github.com/anthropics/anthropic-sdk-go/v2">anthropic</a>.<a href="https://pkg.go.dev/github.com/anthropics/anthropic-sdk-go/v2#BetaUserProfileActionURL">BetaUserProfileActionURL</a>

Methods:

- <code title="post /v1/user_profiles/{user_profile_id}/action_urls">client.Beta.UserProfiles.ActionURLs.<a href="https://pkg.go.dev/github.com/anthropics/anthropic-sdk-go/v2#BetaUserProfileActionURLService.New">New</a>(ctx <a href="https://pkg.go.dev/context">context</a>.<a href="https://pkg.go.dev/context#Context">Context</a>, userProfileID <a href="https://pkg.go.dev/builtin#string">string</a>, params <a href="https://pkg.go.dev/github.com/anthropics/anthropic-sdk-go/v2">anthropic</a>.<a href="https://pkg.go.dev/github.com/anthropics/anthropic-sdk-go/v2#BetaUserProfileActionURLNewParams">BetaUserProfileActionURLNewParams</a>) (\*<a href="https://pkg.go.dev/github.com/anthropics/anthropic-sdk-go/v2">anthropic</a>.<a href="https://pkg.go.dev/github.com/anthropics/anthropic-sdk-go/v2#BetaUserProfileActionURL">BetaUserProfileActionURL</a>, <a href="https://pkg.go.dev/builtin#error">error</a>)</code>

### EligibilityLists

Response Types:

- <a href="https://pkg.go.dev/github.com/anthropics/anthropic-sdk-go/v2">anthropic</a>.<a href="https://pkg.go.dev/github.com/anthropics/anthropic-sdk-go/v2#BetaEligibilityList">BetaEligibilityList</a>
- <a href="https://pkg.go.dev/github.com/anthropics/anthropic-sdk-go/v2">anthropic</a>.<a href="https://pkg.go.dev/github.com/anthropics/anthropic-sdk-go/v2#BetaEligibilityListFile">BetaEligibilityListFile</a>
- <a href="https://pkg.go.dev/github.com/anthropics/anthropic-sdk-go/v2">anthropic</a>.<a href="https://pkg.go.dev/github.com/anthropics/anthropic-sdk-go/v2#BetaEligibilityListFileRetiredErrorDetails">BetaEligibilityListFileRetiredErrorDetails</a>
- <a href="https://pkg.go.dev/github.com/anthropics/anthropic-sdk-go/v2">anthropic</a>.<a href="https://pkg.go.dev/github.com/anthropics/anthropic-sdk-go/v2#BetaEligibilityListNotFoundErrorDetails">BetaEligibilityListNotFoundErrorDetails</a>

Methods:

- <code title="get /v1/user_profiles/eligibility_lists/{eligibility_list_id}">client.Beta.UserProfiles.EligibilityLists.<a href="https://pkg.go.dev/github.com/anthropics/anthropic-sdk-go/v2#BetaUserProfileEligibilityListService.Get">Get</a>(ctx <a href="https://pkg.go.dev/context">context</a>.<a href="https://pkg.go.dev/context#Context">Context</a>, eligibilityListID <a href="https://pkg.go.dev/builtin#string">string</a>, query <a href="https://pkg.go.dev/github.com/anthropics/anthropic-sdk-go/v2">anthropic</a>.<a href="https://pkg.go.dev/github.com/anthropics/anthropic-sdk-go/v2#BetaUserProfileEligibilityListGetParams">BetaUserProfileEligibilityListGetParams</a>) (\*<a href="https://pkg.go.dev/github.com/anthropics/anthropic-sdk-go/v2">anthropic</a>.<a href="https://pkg.go.dev/github.com/anthropics/anthropic-sdk-go/v2#BetaEligibilityList">BetaEligibilityList</a>, <a href="https://pkg.go.dev/builtin#error">error</a>)</code>
- <code title="get /v1/user_profiles/eligibility_lists">client.Beta.UserProfiles.EligibilityLists.<a href="https://pkg.go.dev/github.com/anthropics/anthropic-sdk-go/v2#BetaUserProfileEligibilityListService.List">List</a>(ctx <a href="https://pkg.go.dev/context">context</a>.<a href="https://pkg.go.dev/context#Context">Context</a>, params <a href="https://pkg.go.dev/github.com/anthropics/anthropic-sdk-go/v2">anthropic</a>.<a href="https://pkg.go.dev/github.com/anthropics/anthropic-sdk-go/v2#BetaUserProfileEligibilityListListParams">BetaUserProfileEligibilityListListParams</a>) (\*<a href="https://pkg.go.dev/github.com/anthropics/anthropic-sdk-go/v2/packages/pagination">pagination</a>.<a href="https://pkg.go.dev/github.com/anthropics/anthropic-sdk-go/v2/packages/pagination#PageCursor">PageCursor</a>[<a href="https://pkg.go.dev/github.com/anthropics/anthropic-sdk-go/v2">anthropic</a>.<a href="https://pkg.go.dev/github.com/anthropics/anthropic-sdk-go/v2#BetaEligibilityList">BetaEligibilityList</a>], <a href="https://pkg.go.dev/builtin#error">error</a>)</code>
- <code title="get /v1/user_profiles/eligibility_lists/{eligibility_list_id}/content">client.Beta.UserProfiles.EligibilityLists.<a href="https://pkg.go.dev/github.com/anthropics/anthropic-sdk-go/v2#BetaUserProfileEligibilityListService.Download">Download</a>(ctx <a href="https://pkg.go.dev/context">context</a>.<a href="https://pkg.go.dev/context#Context">Context</a>, eligibilityListID <a href="https://pkg.go.dev/builtin#string">string</a>, query <a href="https://pkg.go.dev/github.com/anthropics/anthropic-sdk-go/v2">anthropic</a>.<a href="https://pkg.go.dev/github.com/anthropics/anthropic-sdk-go/v2#BetaUserProfileEligibilityListDownloadParams">BetaUserProfileEligibilityListDownloadParams</a>) (\*http.Response, <a href="https://pkg.go.dev/builtin#error">error</a>)</code>

### Providers

#### Google

##### DataControls

Params Types:

- <a href="https://pkg.go.dev/github.com/anthropics/anthropic-sdk-go/v2">anthropic</a>.<a href="https://pkg.go.dev/github.com/anthropics/anthropic-sdk-go/v2#BetaGoogleManagedBucketReferenceParam">BetaGoogleManagedBucketReferenceParam</a>
- <a href="https://pkg.go.dev/github.com/anthropics/anthropic-sdk-go/v2">anthropic</a>.<a href="https://pkg.go.dev/github.com/anthropics/anthropic-sdk-go/v2#BetaGoogleManagedCMEKControlParamsUnion">BetaGoogleManagedCMEKControlParamsUnion</a>
- <a href="https://pkg.go.dev/github.com/anthropics/anthropic-sdk-go/v2">anthropic</a>.<a href="https://pkg.go.dev/github.com/anthropics/anthropic-sdk-go/v2#BetaGoogleManagedCMEKDisabledParams">BetaGoogleManagedCMEKDisabledParams</a>
- <a href="https://pkg.go.dev/github.com/anthropics/anthropic-sdk-go/v2">anthropic</a>.<a href="https://pkg.go.dev/github.com/anthropics/anthropic-sdk-go/v2#BetaGoogleManagedCMEKEnabledParams">BetaGoogleManagedCMEKEnabledParams</a>
- <a href="https://pkg.go.dev/github.com/anthropics/anthropic-sdk-go/v2">anthropic</a>.<a href="https://pkg.go.dev/github.com/anthropics/anthropic-sdk-go/v2#BetaGoogleManagedStorageControlParamsUnion">BetaGoogleManagedStorageControlParamsUnion</a>
- <a href="https://pkg.go.dev/github.com/anthropics/anthropic-sdk-go/v2">anthropic</a>.<a href="https://pkg.go.dev/github.com/anthropics/anthropic-sdk-go/v2#BetaGoogleManagedStorageDisabledParams">BetaGoogleManagedStorageDisabledParams</a>
- <a href="https://pkg.go.dev/github.com/anthropics/anthropic-sdk-go/v2">anthropic</a>.<a href="https://pkg.go.dev/github.com/anthropics/anthropic-sdk-go/v2#BetaGoogleManagedStorageEnabledParams">BetaGoogleManagedStorageEnabledParams</a>

Response Types:

- <a href="https://pkg.go.dev/github.com/anthropics/anthropic-sdk-go/v2">anthropic</a>.<a href="https://pkg.go.dev/github.com/anthropics/anthropic-sdk-go/v2#BetaGoogleManagedBucketReference">BetaGoogleManagedBucketReference</a>
- <a href="https://pkg.go.dev/github.com/anthropics/anthropic-sdk-go/v2">anthropic</a>.<a href="https://pkg.go.dev/github.com/anthropics/anthropic-sdk-go/v2#BetaGoogleManagedCMEKControlUnion">BetaGoogleManagedCMEKControlUnion</a>
- <a href="https://pkg.go.dev/github.com/anthropics/anthropic-sdk-go/v2">anthropic</a>.<a href="https://pkg.go.dev/github.com/anthropics/anthropic-sdk-go/v2#BetaGoogleManagedCMEKDisabled">BetaGoogleManagedCMEKDisabled</a>
- <a href="https://pkg.go.dev/github.com/anthropics/anthropic-sdk-go/v2">anthropic</a>.<a href="https://pkg.go.dev/github.com/anthropics/anthropic-sdk-go/v2#BetaGoogleManagedCMEKEnabled">BetaGoogleManagedCMEKEnabled</a>
- <a href="https://pkg.go.dev/github.com/anthropics/anthropic-sdk-go/v2">anthropic</a>.<a href="https://pkg.go.dev/github.com/anthropics/anthropic-sdk-go/v2#BetaGoogleManagedCMEKRegionActive">BetaGoogleManagedCMEKRegionActive</a>
- <a href="https://pkg.go.dev/github.com/anthropics/anthropic-sdk-go/v2">anthropic</a>.<a href="https://pkg.go.dev/github.com/anthropics/anthropic-sdk-go/v2#BetaGoogleManagedCMEKRegionFailed">BetaGoogleManagedCMEKRegionFailed</a>
- <a href="https://pkg.go.dev/github.com/anthropics/anthropic-sdk-go/v2">anthropic</a>.<a href="https://pkg.go.dev/github.com/anthropics/anthropic-sdk-go/v2#BetaGoogleManagedCMEKRegionNotConfigured">BetaGoogleManagedCMEKRegionNotConfigured</a>
- <a href="https://pkg.go.dev/github.com/anthropics/anthropic-sdk-go/v2">anthropic</a>.<a href="https://pkg.go.dev/github.com/anthropics/anthropic-sdk-go/v2#BetaGoogleManagedCMEKRegionPending">BetaGoogleManagedCMEKRegionPending</a>
- <a href="https://pkg.go.dev/github.com/anthropics/anthropic-sdk-go/v2">anthropic</a>.<a href="https://pkg.go.dev/github.com/anthropics/anthropic-sdk-go/v2#BetaGoogleManagedCMEKRegionStatusUnion">BetaGoogleManagedCMEKRegionStatusUnion</a>
- <a href="https://pkg.go.dev/github.com/anthropics/anthropic-sdk-go/v2">anthropic</a>.<a href="https://pkg.go.dev/github.com/anthropics/anthropic-sdk-go/v2#BetaGoogleManagedCMEKRegionSuspended">BetaGoogleManagedCMEKRegionSuspended</a>
- <a href="https://pkg.go.dev/github.com/anthropics/anthropic-sdk-go/v2">anthropic</a>.<a href="https://pkg.go.dev/github.com/anthropics/anthropic-sdk-go/v2#BetaGoogleManagedDataControls">BetaGoogleManagedDataControls</a>
- <a href="https://pkg.go.dev/github.com/anthropics/anthropic-sdk-go/v2">anthropic</a>.<a href="https://pkg.go.dev/github.com/anthropics/anthropic-sdk-go/v2#BetaGoogleManagedRetiredBucket">BetaGoogleManagedRetiredBucket</a>
- <a href="https://pkg.go.dev/github.com/anthropics/anthropic-sdk-go/v2">anthropic</a>.<a href="https://pkg.go.dev/github.com/anthropics/anthropic-sdk-go/v2#BetaGoogleManagedRetiredKey">BetaGoogleManagedRetiredKey</a>
- <a href="https://pkg.go.dev/github.com/anthropics/anthropic-sdk-go/v2">anthropic</a>.<a href="https://pkg.go.dev/github.com/anthropics/anthropic-sdk-go/v2#BetaGoogleManagedStorageBucket">BetaGoogleManagedStorageBucket</a>
- <a href="https://pkg.go.dev/github.com/anthropics/anthropic-sdk-go/v2">anthropic</a>.<a href="https://pkg.go.dev/github.com/anthropics/anthropic-sdk-go/v2#BetaGoogleManagedStorageControlUnion">BetaGoogleManagedStorageControlUnion</a>
- <a href="https://pkg.go.dev/github.com/anthropics/anthropic-sdk-go/v2">anthropic</a>.<a href="https://pkg.go.dev/github.com/anthropics/anthropic-sdk-go/v2#BetaGoogleManagedStorageDisabled">BetaGoogleManagedStorageDisabled</a>
- <a href="https://pkg.go.dev/github.com/anthropics/anthropic-sdk-go/v2">anthropic</a>.<a href="https://pkg.go.dev/github.com/anthropics/anthropic-sdk-go/v2#BetaGoogleManagedStorageEnabled">BetaGoogleManagedStorageEnabled</a>
- <a href="https://pkg.go.dev/github.com/anthropics/anthropic-sdk-go/v2">anthropic</a>.<a href="https://pkg.go.dev/github.com/anthropics/anthropic-sdk-go/v2#BetaGoogleManagedStorageFailedCheck">BetaGoogleManagedStorageFailedCheck</a>
- <a href="https://pkg.go.dev/github.com/anthropics/anthropic-sdk-go/v2">anthropic</a>.<a href="https://pkg.go.dev/github.com/anthropics/anthropic-sdk-go/v2#BetaGoogleManagedStorageRegionActive">BetaGoogleManagedStorageRegionActive</a>
- <a href="https://pkg.go.dev/github.com/anthropics/anthropic-sdk-go/v2">anthropic</a>.<a href="https://pkg.go.dev/github.com/anthropics/anthropic-sdk-go/v2#BetaGoogleManagedStorageRegionFailed">BetaGoogleManagedStorageRegionFailed</a>
- <a href="https://pkg.go.dev/github.com/anthropics/anthropic-sdk-go/v2">anthropic</a>.<a href="https://pkg.go.dev/github.com/anthropics/anthropic-sdk-go/v2#BetaGoogleManagedStorageRegionNotConfigured">BetaGoogleManagedStorageRegionNotConfigured</a>
- <a href="https://pkg.go.dev/github.com/anthropics/anthropic-sdk-go/v2">anthropic</a>.<a href="https://pkg.go.dev/github.com/anthropics/anthropic-sdk-go/v2#BetaGoogleManagedStorageRegionPending">BetaGoogleManagedStorageRegionPending</a>
- <a href="https://pkg.go.dev/github.com/anthropics/anthropic-sdk-go/v2">anthropic</a>.<a href="https://pkg.go.dev/github.com/anthropics/anthropic-sdk-go/v2#BetaGoogleManagedStorageRegionStatusUnion">BetaGoogleManagedStorageRegionStatusUnion</a>
- <a href="https://pkg.go.dev/github.com/anthropics/anthropic-sdk-go/v2">anthropic</a>.<a href="https://pkg.go.dev/github.com/anthropics/anthropic-sdk-go/v2#BetaGoogleManagedStorageRegionSuspended">BetaGoogleManagedStorageRegionSuspended</a>

Methods:

- <code title="get /v1/user_profiles/{user_profile_id}/providers/google/data_controls">client.Beta.UserProfiles.Providers.Google.DataControls.<a href="https://pkg.go.dev/github.com/anthropics/anthropic-sdk-go/v2#BetaUserProfileProviderGoogleDataControlService.Get">Get</a>(ctx <a href="https://pkg.go.dev/context">context</a>.<a href="https://pkg.go.dev/context#Context">Context</a>, userProfileID <a href="https://pkg.go.dev/builtin#string">string</a>, query <a href="https://pkg.go.dev/github.com/anthropics/anthropic-sdk-go/v2">anthropic</a>.<a href="https://pkg.go.dev/github.com/anthropics/anthropic-sdk-go/v2#BetaUserProfileProviderGoogleDataControlGetParams">BetaUserProfileProviderGoogleDataControlGetParams</a>) (\*<a href="https://pkg.go.dev/github.com/anthropics/anthropic-sdk-go/v2">anthropic</a>.<a href="https://pkg.go.dev/github.com/anthropics/anthropic-sdk-go/v2#BetaGoogleManagedDataControls">BetaGoogleManagedDataControls</a>, <a href="https://pkg.go.dev/builtin#error">error</a>)</code>
- <code title="post /v1/user_profiles/{user_profile_id}/providers/google/data_controls">client.Beta.UserProfiles.Providers.Google.DataControls.<a href="https://pkg.go.dev/github.com/anthropics/anthropic-sdk-go/v2#BetaUserProfileProviderGoogleDataControlService.Update">Update</a>(ctx <a href="https://pkg.go.dev/context">context</a>.<a href="https://pkg.go.dev/context#Context">Context</a>, userProfileID <a href="https://pkg.go.dev/builtin#string">string</a>, params <a href="https://pkg.go.dev/github.com/anthropics/anthropic-sdk-go/v2">anthropic</a>.<a href="https://pkg.go.dev/github.com/anthropics/anthropic-sdk-go/v2#BetaUserProfileProviderGoogleDataControlUpdateParams">BetaUserProfileProviderGoogleDataControlUpdateParams</a>) (\*<a href="https://pkg.go.dev/github.com/anthropics/anthropic-sdk-go/v2">anthropic</a>.<a href="https://pkg.go.dev/github.com/anthropics/anthropic-sdk-go/v2#BetaGoogleManagedDataControls">BetaGoogleManagedDataControls</a>, <a href="https://pkg.go.dev/builtin#error">error</a>)</code>

## Dreams

Params Types:

- <a href="https://pkg.go.dev/github.com/anthropics/anthropic-sdk-go/v2">anthropic</a>.<a href="https://pkg.go.dev/github.com/anthropics/anthropic-sdk-go/v2#BetaDreamInputUnionParam">BetaDreamInputUnionParam</a>
- <a href="https://pkg.go.dev/github.com/anthropics/anthropic-sdk-go/v2">anthropic</a>.<a href="https://pkg.go.dev/github.com/anthropics/anthropic-sdk-go/v2#BetaDreamMemoryStoreInputParam">BetaDreamMemoryStoreInputParam</a>
- <a href="https://pkg.go.dev/github.com/anthropics/anthropic-sdk-go/v2">anthropic</a>.<a href="https://pkg.go.dev/github.com/anthropics/anthropic-sdk-go/v2#BetaDreamModelConfigParam">BetaDreamModelConfigParam</a>
- <a href="https://pkg.go.dev/github.com/anthropics/anthropic-sdk-go/v2">anthropic</a>.<a href="https://pkg.go.dev/github.com/anthropics/anthropic-sdk-go/v2#BetaDreamSessionsInputParam">BetaDreamSessionsInputParam</a>
- <a href="https://pkg.go.dev/github.com/anthropics/anthropic-sdk-go/v2">anthropic</a>.<a href="https://pkg.go.dev/github.com/anthropics/anthropic-sdk-go/v2#BetaDreamStatus">BetaDreamStatus</a>
- <a href="https://pkg.go.dev/github.com/anthropics/anthropic-sdk-go/v2">anthropic</a>.<a href="https://pkg.go.dev/github.com/anthropics/anthropic-sdk-go/v2#BetaOutputBehaviorUnionParam">BetaOutputBehaviorUnionParam</a>
- <a href="https://pkg.go.dev/github.com/anthropics/anthropic-sdk-go/v2">anthropic</a>.<a href="https://pkg.go.dev/github.com/anthropics/anthropic-sdk-go/v2#BetaOutputBehaviorCreateNewParam">BetaOutputBehaviorCreateNewParam</a>
- <a href="https://pkg.go.dev/github.com/anthropics/anthropic-sdk-go/v2">anthropic</a>.<a href="https://pkg.go.dev/github.com/anthropics/anthropic-sdk-go/v2#BetaOutputBehaviorUpdateExistingParam">BetaOutputBehaviorUpdateExistingParam</a>

Response Types:

- <a href="https://pkg.go.dev/github.com/anthropics/anthropic-sdk-go/v2">anthropic</a>.<a href="https://pkg.go.dev/github.com/anthropics/anthropic-sdk-go/v2#BetaDream">BetaDream</a>
- <a href="https://pkg.go.dev/github.com/anthropics/anthropic-sdk-go/v2">anthropic</a>.<a href="https://pkg.go.dev/github.com/anthropics/anthropic-sdk-go/v2#BetaDreamErrorObject">BetaDreamErrorObject</a>
- <a href="https://pkg.go.dev/github.com/anthropics/anthropic-sdk-go/v2">anthropic</a>.<a href="https://pkg.go.dev/github.com/anthropics/anthropic-sdk-go/v2#BetaDreamInputUnion">BetaDreamInputUnion</a>
- <a href="https://pkg.go.dev/github.com/anthropics/anthropic-sdk-go/v2">anthropic</a>.<a href="https://pkg.go.dev/github.com/anthropics/anthropic-sdk-go/v2#BetaDreamMemoryStoreInput">BetaDreamMemoryStoreInput</a>
- <a href="https://pkg.go.dev/github.com/anthropics/anthropic-sdk-go/v2">anthropic</a>.<a href="https://pkg.go.dev/github.com/anthropics/anthropic-sdk-go/v2#BetaDreamModelConfig">BetaDreamModelConfig</a>
- <a href="https://pkg.go.dev/github.com/anthropics/anthropic-sdk-go/v2">anthropic</a>.<a href="https://pkg.go.dev/github.com/anthropics/anthropic-sdk-go/v2#BetaDreamOutput">BetaDreamOutput</a>
- <a href="https://pkg.go.dev/github.com/anthropics/anthropic-sdk-go/v2">anthropic</a>.<a href="https://pkg.go.dev/github.com/anthropics/anthropic-sdk-go/v2#BetaDreamSessionsInput">BetaDreamSessionsInput</a>
- <a href="https://pkg.go.dev/github.com/anthropics/anthropic-sdk-go/v2">anthropic</a>.<a href="https://pkg.go.dev/github.com/anthropics/anthropic-sdk-go/v2#BetaDreamStatus">BetaDreamStatus</a>
- <a href="https://pkg.go.dev/github.com/anthropics/anthropic-sdk-go/v2">anthropic</a>.<a href="https://pkg.go.dev/github.com/anthropics/anthropic-sdk-go/v2#BetaDreamUsage">BetaDreamUsage</a>
- <a href="https://pkg.go.dev/github.com/anthropics/anthropic-sdk-go/v2">anthropic</a>.<a href="https://pkg.go.dev/github.com/anthropics/anthropic-sdk-go/v2#BetaOutputBehaviorUnion">BetaOutputBehaviorUnion</a>
- <a href="https://pkg.go.dev/github.com/anthropics/anthropic-sdk-go/v2">anthropic</a>.<a href="https://pkg.go.dev/github.com/anthropics/anthropic-sdk-go/v2#BetaOutputBehaviorCreateNew">BetaOutputBehaviorCreateNew</a>
- <a href="https://pkg.go.dev/github.com/anthropics/anthropic-sdk-go/v2">anthropic</a>.<a href="https://pkg.go.dev/github.com/anthropics/anthropic-sdk-go/v2#BetaOutputBehaviorUpdateExisting">BetaOutputBehaviorUpdateExisting</a>

Methods:

- <code title="post /v1/dreams">client.Beta.Dreams.<a href="https://pkg.go.dev/github.com/anthropics/anthropic-sdk-go/v2#BetaDreamService.New">New</a>(ctx <a href="https://pkg.go.dev/context">context</a>.<a href="https://pkg.go.dev/context#Context">Context</a>, params <a href="https://pkg.go.dev/github.com/anthropics/anthropic-sdk-go/v2">anthropic</a>.<a href="https://pkg.go.dev/github.com/anthropics/anthropic-sdk-go/v2#BetaDreamNewParams">BetaDreamNewParams</a>) (\*<a href="https://pkg.go.dev/github.com/anthropics/anthropic-sdk-go/v2">anthropic</a>.<a href="https://pkg.go.dev/github.com/anthropics/anthropic-sdk-go/v2#BetaDream">BetaDream</a>, <a href="https://pkg.go.dev/builtin#error">error</a>)</code>
- <code title="get /v1/dreams/{dream_id}">client.Beta.Dreams.<a href="https://pkg.go.dev/github.com/anthropics/anthropic-sdk-go/v2#BetaDreamService.Get">Get</a>(ctx <a href="https://pkg.go.dev/context">context</a>.<a href="https://pkg.go.dev/context#Context">Context</a>, dreamID <a href="https://pkg.go.dev/builtin#string">string</a>, query <a href="https://pkg.go.dev/github.com/anthropics/anthropic-sdk-go/v2">anthropic</a>.<a href="https://pkg.go.dev/github.com/anthropics/anthropic-sdk-go/v2#BetaDreamGetParams">BetaDreamGetParams</a>) (\*<a href="https://pkg.go.dev/github.com/anthropics/anthropic-sdk-go/v2">anthropic</a>.<a href="https://pkg.go.dev/github.com/anthropics/anthropic-sdk-go/v2#BetaDream">BetaDream</a>, <a href="https://pkg.go.dev/builtin#error">error</a>)</code>
- <code title="get /v1/dreams">client.Beta.Dreams.<a href="https://pkg.go.dev/github.com/anthropics/anthropic-sdk-go/v2#BetaDreamService.List">List</a>(ctx <a href="https://pkg.go.dev/context">context</a>.<a href="https://pkg.go.dev/context#Context">Context</a>, params <a href="https://pkg.go.dev/github.com/anthropics/anthropic-sdk-go/v2">anthropic</a>.<a href="https://pkg.go.dev/github.com/anthropics/anthropic-sdk-go/v2#BetaDreamListParams">BetaDreamListParams</a>) (\*<a href="https://pkg.go.dev/github.com/anthropics/anthropic-sdk-go/v2/packages/pagination">pagination</a>.<a href="https://pkg.go.dev/github.com/anthropics/anthropic-sdk-go/v2/packages/pagination#PageCursor">PageCursor</a>[<a href="https://pkg.go.dev/github.com/anthropics/anthropic-sdk-go/v2">anthropic</a>.<a href="https://pkg.go.dev/github.com/anthropics/anthropic-sdk-go/v2#BetaDream">BetaDream</a>], <a href="https://pkg.go.dev/builtin#error">error</a>)</code>
- <code title="post /v1/dreams/{dream_id}/archive">client.Beta.Dreams.<a href="https://pkg.go.dev/github.com/anthropics/anthropic-sdk-go/v2#BetaDreamService.Archive">Archive</a>(ctx <a href="https://pkg.go.dev/context">context</a>.<a href="https://pkg.go.dev/context#Context">Context</a>, dreamID <a href="https://pkg.go.dev/builtin#string">string</a>, body <a href="https://pkg.go.dev/github.com/anthropics/anthropic-sdk-go/v2">anthropic</a>.<a href="https://pkg.go.dev/github.com/anthropics/anthropic-sdk-go/v2#BetaDreamArchiveParams">BetaDreamArchiveParams</a>) (\*<a href="https://pkg.go.dev/github.com/anthropics/anthropic-sdk-go/v2">anthropic</a>.<a href="https://pkg.go.dev/github.com/anthropics/anthropic-sdk-go/v2#BetaDream">BetaDream</a>, <a href="https://pkg.go.dev/builtin#error">error</a>)</code>
- <code title="post /v1/dreams/{dream_id}/cancel">client.Beta.Dreams.<a href="https://pkg.go.dev/github.com/anthropics/anthropic-sdk-go/v2#BetaDreamService.Cancel">Cancel</a>(ctx <a href="https://pkg.go.dev/context">context</a>.<a href="https://pkg.go.dev/context#Context">Context</a>, dreamID <a href="https://pkg.go.dev/builtin#string">string</a>, body <a href="https://pkg.go.dev/github.com/anthropics/anthropic-sdk-go/v2">anthropic</a>.<a href="https://pkg.go.dev/github.com/anthropics/anthropic-sdk-go/v2#BetaDreamCancelParams">BetaDreamCancelParams</a>) (\*<a href="https://pkg.go.dev/github.com/anthropics/anthropic-sdk-go/v2">anthropic</a>.<a href="https://pkg.go.dev/github.com/anthropics/anthropic-sdk-go/v2#BetaDream">BetaDream</a>, <a href="https://pkg.go.dev/builtin#error">error</a>)</code>
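
A dream runs asynchronously after `New` returns: its status is `pending` or `running` until it becomes `completed`, `failed`, or `canceled`. The sketch below polls until a terminal status and cancels if the caller's deadline passes first. The `waitOrCancel` helper and the `dream` type are hypothetical.

```go
package main

import (
	"context"
	"fmt"
	"time"
)

// dream is a hypothetical stand-in for BetaDream.
type dream struct{ Status string }

// waitOrCancel (hypothetical helper) polls get until done reports true.
// If ctx ends first, it calls cancel once and returns the context error.
func waitOrCancel[T any](
	ctx context.Context,
	every time.Duration,
	get, cancel func(context.Context) (*T, error),
	done func(*T) bool,
) (*T, error) {
	ticker := time.NewTicker(every)
	defer ticker.Stop()
	for {
		v, err := get(ctx)
		if err == nil && done(v) {
			return v, nil
		}
		if err != nil && ctx.Err() == nil {
			return nil, err // a failure unrelated to the deadline
		}
		select {
		case <-ctx.Done():
			// ctx has ended, so the cancel request needs a fresh context.
			cctx, stop := context.WithTimeout(context.Background(), 10*time.Second)
			defer stop()
			if _, cerr := cancel(cctx); cerr != nil {
				return nil, fmt.Errorf("%w (cancel also failed: %v)", ctx.Err(), cerr)
			}
			return nil, ctx.Err()
		case <-ticker.C:
		}
	}
}

// run simulates a dream that finishes on poll number finishAt.
func run(finishAt, timeoutMs int) (status string, cancelled bool, err error) {
	ctx, stop := context.WithTimeout(context.Background(), time.Duration(timeoutMs)*time.Millisecond)
	defer stop()
	polls := 0
	get := func(context.Context) (*dream, error) {
		polls++
		if polls >= finishAt {
			return &dream{Status: "completed"}, nil
		}
		return &dream{Status: "running"}, nil
	}
	cancel := func(context.Context) (*dream, error) {
		cancelled = true
		return &dream{Status: "canceled"}, nil
	}
	d, err := waitOrCancel(ctx, time.Millisecond, get, cancel,
		func(d *dream) bool { return d.Status != "pending" && d.Status != "running" })
	if err != nil {
		return "", cancelled, err
	}
	return d.Status, cancelled, nil
}

func main() {
	fmt.Println(run(3, 5000)) // prints "completed false <nil>"
}
```

With the SDK, `get` would wrap `client.Beta.Dreams.Get(ctx, dreamID, anthropic.BetaDreamGetParams{})` and `cancel` would wrap `client.Beta.Dreams.Cancel(ctx, dreamID, anthropic.BetaDreamCancelParams{})`.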

## Tunnels

Response Types:

- <a href="https://pkg.go.dev/github.com/anthropics/anthropic-sdk-go/v2">anthropic</a>.<a href="https://pkg.go.dev/github.com/anthropics/anthropic-sdk-go/v2#BetaTunnel">BetaTunnel</a>
- <a href="https://pkg.go.dev/github.com/anthropics/anthropic-sdk-go/v2">anthropic</a>.<a href="https://pkg.go.dev/github.com/anthropics/anthropic-sdk-go/v2#BetaTunnelToken">BetaTunnelToken</a>

Methods:

- <code title="post /v1/tunnels">client.Beta.Tunnels.<a href="https://pkg.go.dev/github.com/anthropics/anthropic-sdk-go/v2#BetaTunnelService.New">New</a>(ctx <a href="https://pkg.go.dev/context">context</a>.<a href="https://pkg.go.dev/context#Context">Context</a>, params <a href="https://pkg.go.dev/github.com/anthropics/anthropic-sdk-go/v2">anthropic</a>.<a href="https://pkg.go.dev/github.com/anthropics/anthropic-sdk-go/v2#BetaTunnelNewParams">BetaTunnelNewParams</a>) (\*<a href="https://pkg.go.dev/github.com/anthropics/anthropic-sdk-go/v2">anthropic</a>.<a href="https://pkg.go.dev/github.com/anthropics/anthropic-sdk-go/v2#BetaTunnel">BetaTunnel</a>, <a href="https://pkg.go.dev/builtin#error">error</a>)</code>
- <code title="get /v1/tunnels/{tunnel_id}">client.Beta.Tunnels.<a href="https://pkg.go.dev/github.com/anthropics/anthropic-sdk-go/v2#BetaTunnelService.Get">Get</a>(ctx <a href="https://pkg.go.dev/context">context</a>.<a href="https://pkg.go.dev/context#Context">Context</a>, tunnelID <a href="https://pkg.go.dev/builtin#string">string</a>, query <a href="https://pkg.go.dev/github.com/anthropics/anthropic-sdk-go/v2">anthropic</a>.<a href="https://pkg.go.dev/github.com/anthropics/anthropic-sdk-go/v2#BetaTunnelGetParams">BetaTunnelGetParams</a>) (\*<a href="https://pkg.go.dev/github.com/anthropics/anthropic-sdk-go/v2">anthropic</a>.<a href="https://pkg.go.dev/github.com/anthropics/anthropic-sdk-go/v2#BetaTunnel">BetaTunnel</a>, <a href="https://pkg.go.dev/builtin#error">error</a>)</code>
- <code title="get /v1/tunnels">client.Beta.Tunnels.<a href="https://pkg.go.dev/github.com/anthropics/anthropic-sdk-go/v2#BetaTunnelService.List">List</a>(ctx <a href="https://pkg.go.dev/context">context</a>.<a href="https://pkg.go.dev/context#Context">Context</a>, params <a href="https://pkg.go.dev/github.com/anthropics/anthropic-sdk-go/v2">anthropic</a>.<a href="https://pkg.go.dev/github.com/anthropics/anthropic-sdk-go/v2#BetaTunnelListParams">BetaTunnelListParams</a>) (\*<a href="https://pkg.go.dev/github.com/anthropics/anthropic-sdk-go/v2/packages/pagination">pagination</a>.<a href="https://pkg.go.dev/github.com/anthropics/anthropic-sdk-go/v2/packages/pagination#PageCursor">PageCursor</a>[<a href="https://pkg.go.dev/github.com/anthropics/anthropic-sdk-go/v2">anthropic</a>.<a href="https://pkg.go.dev/github.com/anthropics/anthropic-sdk-go/v2#BetaTunnel">BetaTunnel</a>], <a href="https://pkg.go.dev/builtin#error">error</a>)</code>
- <code title="post /v1/tunnels/{tunnel_id}/archive">client.Beta.Tunnels.<a href="https://pkg.go.dev/github.com/anthropics/anthropic-sdk-go/v2#BetaTunnelService.Archive">Archive</a>(ctx <a href="https://pkg.go.dev/context">context</a>.<a href="https://pkg.go.dev/context#Context">Context</a>, tunnelID <a href="https://pkg.go.dev/builtin#string">string</a>, body <a href="https://pkg.go.dev/github.com/anthropics/anthropic-sdk-go/v2">anthropic</a>.<a href="https://pkg.go.dev/github.com/anthropics/anthropic-sdk-go/v2#BetaTunnelArchiveParams">BetaTunnelArchiveParams</a>) (\*<a href="https://pkg.go.dev/github.com/anthropics/anthropic-sdk-go/v2">anthropic</a>.<a href="https://pkg.go.dev/github.com/anthropics/anthropic-sdk-go/v2#BetaTunnel">BetaTunnel</a>, <a href="https://pkg.go.dev/builtin#error">error</a>)</code>
- <code title="post /v1/tunnels/{tunnel_id}/reveal_token">client.Beta.Tunnels.<a href="https://pkg.go.dev/github.com/anthropics/anthropic-sdk-go/v2#BetaTunnelService.RevealToken">RevealToken</a>(ctx <a href="https://pkg.go.dev/context">context</a>.<a href="https://pkg.go.dev/context#Context">Context</a>, tunnelID <a href="https://pkg.go.dev/builtin#string">string</a>, body <a href="https://pkg.go.dev/github.com/anthropics/anthropic-sdk-go/v2">anthropic</a>.<a href="https://pkg.go.dev/github.com/anthropics/anthropic-sdk-go/v2#BetaTunnelRevealTokenParams">BetaTunnelRevealTokenParams</a>) (\*<a href="https://pkg.go.dev/github.com/anthropics/anthropic-sdk-go/v2">anthropic</a>.<a href="https://pkg.go.dev/github.com/anthropics/anthropic-sdk-go/v2#BetaTunnelToken">BetaTunnelToken</a>, <a href="https://pkg.go.dev/builtin#error">error</a>)</code>
- <code title="post /v1/tunnels/{tunnel_id}/rotate_token">client.Beta.Tunnels.<a href="https://pkg.go.dev/github.com/anthropics/anthropic-sdk-go/v2#BetaTunnelService.RotateToken">RotateToken</a>(ctx <a href="https://pkg.go.dev/context">context</a>.<a href="https://pkg.go.dev/context#Context">Context</a>, tunnelID <a href="https://pkg.go.dev/builtin#string">string</a>, params <a href="https://pkg.go.dev/github.com/anthropics/anthropic-sdk-go/v2">anthropic</a>.<a href="https://pkg.go.dev/github.com/anthropics/anthropic-sdk-go/v2#BetaTunnelRotateTokenParams">BetaTunnelRotateTokenParams</a>) (\*<a href="https://pkg.go.dev/github.com/anthropics/anthropic-sdk-go/v2">anthropic</a>.<a href="https://pkg.go.dev/github.com/anthropics/anthropic-sdk-go/v2#BetaTunnelToken">BetaTunnelToken</a>, <a href="https://pkg.go.dev/builtin#error">error</a>)</code>
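
`RevealToken` and `RotateToken` both return a `BetaTunnelToken`, which is presumably a credential. This sketch rotates a token, hands it to a storage callback, and keeps the value out of formatted output. The `secret` type, the `rotateAndStore` helper, the IDs, and the token value are hypothetical.

```go
package main

import (
	"context"
	"fmt"
)

// secret is a hypothetical wrapper that hides its value from fmt verbs.
type secret string

func (secret) String() string   { return "[redacted]" }
func (secret) GoString() string { return "[redacted]" }

// rotateAndStore (hypothetical helper) rotates the token, then persists it.
// rotate would wrap client.Beta.Tunnels.RotateToken and extract the token value.
func rotateAndStore(
	ctx context.Context,
	tunnelID string,
	rotate func(context.Context, string) (secret, error),
	store func(string, secret) error,
) (secret, error) {
	tok, err := rotate(ctx, tunnelID)
	if err != nil {
		return "", fmt.Errorf("rotate token for %s: %w", tunnelID, err)
	}
	if err := store(tunnelID, tok); err != nil {
		return "", fmt.Errorf("store token for %s: %w", tunnelID, err)
	}
	return tok, nil
}

// run returns the log line and the value that was actually stored.
func run() (logged, stored string, err error) {
	vault := map[string]string{}
	rotate := func(context.Context, string) (secret, error) { return "example-token", nil }
	store := func(id string, s secret) error {
		vault[id] = string(s) // an explicit conversion exposes the raw value
		return nil
	}
	tok, err := rotateAndStore(context.Background(), "tunnel-example", rotate, store)
	if err != nil {
		return "", "", err
	}
	return fmt.Sprintf("rotated: %v", tok), vault["tunnel-example"], nil
}

func main() {
	logged, _, err := run()
	fmt.Println(logged, err) // prints "rotated: [redacted] <nil>"
}
```

If storing fails after a successful rotation, `RevealToken` may offer a way to fetch the current token again, assuming it returns the latest value.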

### Certificates

Response Types:

- <a href="https://pkg.go.dev/github.com/anthropics/anthropic-sdk-go/v2">anthropic</a>.<a href="https://pkg.go.dev/github.com/anthropics/anthropic-sdk-go/v2#BetaTunnelCertificate">BetaTunnelCertificate</a>

Methods:

- <code title="post /v1/tunnels/{tunnel_id}/certificates">client.Beta.Tunnels.Certificates.<a href="https://pkg.go.dev/github.com/anthropics/anthropic-sdk-go/v2#BetaTunnelCertificateService.New">New</a>(ctx <a href="https://pkg.go.dev/context">context</a>.<a href="https://pkg.go.dev/context#Context">Context</a>, tunnelID <a href="https://pkg.go.dev/builtin#string">string</a>, params <a href="https://pkg.go.dev/github.com/anthropics/anthropic-sdk-go/v2">anthropic</a>.<a href="https://pkg.go.dev/github.com/anthropics/anthropic-sdk-go/v2#BetaTunnelCertificateNewParams">BetaTunnelCertificateNewParams</a>) (\*<a href="https://pkg.go.dev/github.com/anthropics/anthropic-sdk-go/v2">anthropic</a>.<a href="https://pkg.go.dev/github.com/anthropics/anthropic-sdk-go/v2#BetaTunnelCertificate">BetaTunnelCertificate</a>, <a href="https://pkg.go.dev/builtin#error">error</a>)</code>
- <code title="get /v1/tunnels/{tunnel_id}/certificates/{certificate_id}">client.Beta.Tunnels.Certificates.<a href="https://pkg.go.dev/github.com/anthropics/anthropic-sdk-go/v2#BetaTunnelCertificateService.Get">Get</a>(ctx <a href="https://pkg.go.dev/context">context</a>.<a href="https://pkg.go.dev/context#Context">Context</a>, certificateID <a href="https://pkg.go.dev/builtin#string">string</a>, params <a href="https://pkg.go.dev/github.com/anthropics/anthropic-sdk-go/v2">anthropic</a>.<a href="https://pkg.go.dev/github.com/anthropics/anthropic-sdk-go/v2#BetaTunnelCertificateGetParams">BetaTunnelCertificateGetParams</a>) (\*<a href="https://pkg.go.dev/github.com/anthropics/anthropic-sdk-go/v2">anthropic</a>.<a href="https://pkg.go.dev/github.com/anthropics/anthropic-sdk-go/v2#BetaTunnelCertificate">BetaTunnelCertificate</a>, <a href="https://pkg.go.dev/builtin#error">error</a>)</code>
- <code title="get /v1/tunnels/{tunnel_id}/certificates">client.Beta.Tunnels.Certificates.<a href="https://pkg.go.dev/github.com/anthropics/anthropic-sdk-go/v2#BetaTunnelCertificateService.List">List</a>(ctx <a href="https://pkg.go.dev/context">context</a>.<a href="https://pkg.go.dev/context#Context">Context</a>, tunnelID <a href="https://pkg.go.dev/builtin#string">string</a>, params <a href="https://pkg.go.dev/github.com/anthropics/anthropic-sdk-go/v2">anthropic</a>.<a href="https://pkg.go.dev/github.com/anthropics/anthropic-sdk-go/v2#BetaTunnelCertificateListParams">BetaTunnelCertificateListParams</a>) (\*<a href="https://pkg.go.dev/github.com/anthropics/anthropic-sdk-go/v2/packages/pagination">pagination</a>.<a href="https://pkg.go.dev/github.com/anthropics/anthropic-sdk-go/v2/packages/pagination#PageCursor">PageCursor</a>[<a href="https://pkg.go.dev/github.com/anthropics/anthropic-sdk-go/v2">anthropic</a>.<a href="https://pkg.go.dev/github.com/anthropics/anthropic-sdk-go/v2#BetaTunnelCertificate">BetaTunnelCertificate</a>], <a href="https://pkg.go.dev/builtin#error">error</a>)</code>
- <code title="post /v1/tunnels/{tunnel_id}/certificates/{certificate_id}/archive">client.Beta.Tunnels.Certificates.<a href="https://pkg.go.dev/github.com/anthropics/anthropic-sdk-go/v2#BetaTunnelCertificateService.Archive">Archive</a>(ctx <a href="https://pkg.go.dev/context">context</a>.<a href="https://pkg.go.dev/context#Context">Context</a>, certificateID <a href="https://pkg.go.dev/builtin#string">string</a>, params <a href="https://pkg.go.dev/github.com/anthropics/anthropic-sdk-go/v2">anthropic</a>.<a href="https://pkg.go.dev/github.com/anthropics/anthropic-sdk-go/v2#BetaTunnelCertificateArchiveParams">BetaTunnelCertificateArchiveParams</a>) (\*<a href="https://pkg.go.dev/github.com/anthropics/anthropic-sdk-go/v2">anthropic</a>.<a href="https://pkg.go.dev/github.com/anthropics/anthropic-sdk-go/v2#BetaTunnelCertificate">BetaTunnelCertificate</a>, <a href="https://pkg.go.dev/builtin#error">error</a>)</code>
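
The routes for `Get` and `Archive` contain both `{tunnel_id}` and `{certificate_id}`, but only `certificateID` is a positional argument, so the tunnel ID presumably travels in `params`. A minimal sketch of that mapping follows; the `certParams` type, its `TunnelID` field, the `certificatePath` helper, and the IDs are assumptions rather than SDK definitions.

```go
package main

import (
	"errors"
	"fmt"
	"net/url"
)

// certParams is a hypothetical stand-in for the Get and Archive params types.
// The TunnelID field name is an assumption.
type certParams struct{ TunnelID string }

// certificatePath (hypothetical helper) builds the route for one certificate,
// appending "/archive" when archive is true.
func certificatePath(certificateID string, params certParams, archive bool) (string, error) {
	if params.TunnelID == "" || certificateID == "" {
		return "", errors.New("tunnel ID and certificate ID are both required")
	}
	path := fmt.Sprintf("/v1/tunnels/%s/certificates/%s",
		url.PathEscape(params.TunnelID), url.PathEscape(certificateID))
	if archive {
		path += "/archive"
	}
	return path, nil
}

func main() {
	path, err := certificatePath("cert-example", certParams{TunnelID: "tunnel-example"}, true)
	if err != nil {
		panic(err)
	}
	fmt.Println(path) // prints "/v1/tunnels/tunnel-example/certificates/cert-example/archive"
}
```

`New` and `List` address the collection instead, so they take `tunnelID` positionally.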

## Compliance

### Review

Params Types:

- <a href="https://pkg.go.dev/github.com/anthropics/anthropic-sdk-go/v2">anthropic</a>.<a href="https://pkg.go.dev/github.com/anthropics/anthropic-sdk-go/v2#BetaComplianceReviewOrder">BetaComplianceReviewOrder</a>

#### Cases

Params Types:

- <a href="https://pkg.go.dev/github.com/anthropics/anthropic-sdk-go/v2">anthropic</a>.<a href="https://pkg.go.dev/github.com/anthropics/anthropic-sdk-go/v2#BetaComplianceReviewCaseOrderBy">BetaComplianceReviewCaseOrderBy</a>
- <a href="https://pkg.go.dev/github.com/anthropics/anthropic-sdk-go/v2">anthropic</a>.<a href="https://pkg.go.dev/github.com/anthropics/anthropic-sdk-go/v2#BetaComplianceReviewCaseStatusFilter">BetaComplianceReviewCaseStatusFilter</a>
- <a href="https://pkg.go.dev/github.com/anthropics/anthropic-sdk-go/v2">anthropic</a>.<a href="https://pkg.go.dev/github.com/anthropics/anthropic-sdk-go/v2#BetaComplianceReviewDetermination">BetaComplianceReviewDetermination</a>
- <a href="https://pkg.go.dev/github.com/anthropics/anthropic-sdk-go/v2">anthropic</a>.<a href="https://pkg.go.dev/github.com/anthropics/anthropic-sdk-go/v2#BetaComplianceReviewVerdictParam">BetaComplianceReviewVerdictParam</a>
- <a href="https://pkg.go.dev/github.com/anthropics/anthropic-sdk-go/v2">anthropic</a>.<a href="https://pkg.go.dev/github.com/anthropics/anthropic-sdk-go/v2#BetaComplianceReviewViolatedPolicyCategory">BetaComplianceReviewViolatedPolicyCategory</a>

Response Types:

- <a href="https://pkg.go.dev/github.com/anthropics/anthropic-sdk-go/v2">anthropic</a>.<a href="https://pkg.go.dev/github.com/anthropics/anthropic-sdk-go/v2#BetaComplianceReviewCase">BetaComplianceReviewCase</a>
- <a href="https://pkg.go.dev/github.com/anthropics/anthropic-sdk-go/v2">anthropic</a>.<a href="https://pkg.go.dev/github.com/anthropics/anthropic-sdk-go/v2#BetaComplianceReviewCaseCloseReason">BetaComplianceReviewCaseCloseReason</a>
- <a href="https://pkg.go.dev/github.com/anthropics/anthropic-sdk-go/v2">anthropic</a>.<a href="https://pkg.go.dev/github.com/anthropics/anthropic-sdk-go/v2#BetaComplianceReviewCaseClosed">BetaComplianceReviewCaseClosed</a>
- <a href="https://pkg.go.dev/github.com/anthropics/anthropic-sdk-go/v2">anthropic</a>.<a href="https://pkg.go.dev/github.com/anthropics/anthropic-sdk-go/v2#BetaComplianceReviewCaseOpen">BetaComplianceReviewCaseOpen</a>
- <a href="https://pkg.go.dev/github.com/anthropics/anthropic-sdk-go/v2">anthropic</a>.<a href="https://pkg.go.dev/github.com/anthropics/anthropic-sdk-go/v2#BetaComplianceReviewCaseStatusUnion">BetaComplianceReviewCaseStatusUnion</a>
- <a href="https://pkg.go.dev/github.com/anthropics/anthropic-sdk-go/v2">anthropic</a>.<a href="https://pkg.go.dev/github.com/anthropics/anthropic-sdk-go/v2#BetaComplianceReviewEnforcementActionUnion">BetaComplianceReviewEnforcementActionUnion</a>
- <a href="https://pkg.go.dev/github.com/anthropics/anthropic-sdk-go/v2">anthropic</a>.<a href="https://pkg.go.dev/github.com/anthropics/anthropic-sdk-go/v2#BetaComplianceReviewPolicyCategory">BetaComplianceReviewPolicyCategory</a>
- <a href="https://pkg.go.dev/github.com/anthropics/anthropic-sdk-go/v2">anthropic</a>.<a href="https://pkg.go.dev/github.com/anthropics/anthropic-sdk-go/v2#BetaComplianceReviewRefusalAction">BetaComplianceReviewRefusalAction</a>
- <a href="https://pkg.go.dev/github.com/anthropics/anthropic-sdk-go/v2">anthropic</a>.<a href="https://pkg.go.dev/github.com/anthropics/anthropic-sdk-go/v2#BetaComplianceReviewTranscript">BetaComplianceReviewTranscript</a>

Methods:

- <code title="get /v1/compliance/review/cases/{case_id}">client.Beta.Compliance.Review.Cases.<a href="https://pkg.go.dev/github.com/anthropics/anthropic-sdk-go/v2#BetaComplianceReviewCaseService.Get">Get</a>(ctx <a href="https://pkg.go.dev/context">context</a>.<a href="https://pkg.go.dev/context#Context">Context</a>, caseID <a href="https://pkg.go.dev/builtin#string">string</a>, query <a href="https://pkg.go.dev/github.com/anthropics/anthropic-sdk-go/v2">anthropic</a>.<a href="https://pkg.go.dev/github.com/anthropics/anthropic-sdk-go/v2#BetaComplianceReviewCaseGetParams">BetaComplianceReviewCaseGetParams</a>) (\*<a href="https://pkg.go.dev/github.com/anthropics/anthropic-sdk-go/v2">anthropic</a>.<a href="https://pkg.go.dev/github.com/anthropics/anthropic-sdk-go/v2#BetaComplianceReviewCase">BetaComplianceReviewCase</a>, <a href="https://pkg.go.dev/builtin#error">error</a>)</code>
- <code title="get /v1/compliance/review/cases">client.Beta.Compliance.Review.Cases.<a href="https://pkg.go.dev/github.com/anthropics/anthropic-sdk-go/v2#BetaComplianceReviewCaseService.List">List</a>(ctx <a href="https://pkg.go.dev/context">context</a>.<a href="https://pkg.go.dev/context#Context">Context</a>, params <a href="https://pkg.go.dev/github.com/anthropics/anthropic-sdk-go/v2">anthropic</a>.<a href="https://pkg.go.dev/github.com/anthropics/anthropic-sdk-go/v2#BetaComplianceReviewCaseListParams">BetaComplianceReviewCaseListParams</a>) (\*<a href="https://pkg.go.dev/github.com/anthropics/anthropic-sdk-go/v2/packages/pagination">pagination</a>.<a href="https://pkg.go.dev/github.com/anthropics/anthropic-sdk-go/v2/packages/pagination#PageCursor">PageCursor</a>[<a href="https://pkg.go.dev/github.com/anthropics/anthropic-sdk-go/v2">anthropic</a>.<a href="https://pkg.go.dev/github.com/anthropics/anthropic-sdk-go/v2#BetaComplianceReviewCase">BetaComplianceReviewCase</a>], <a href="https://pkg.go.dev/builtin#error">error</a>)</code>
- <code title="post /v1/compliance/review/cases/{case_id}/respond">client.Beta.Compliance.Review.Cases.<a href="https://pkg.go.dev/github.com/anthropics/anthropic-sdk-go/v2#BetaComplianceReviewCaseService.Respond">Respond</a>(ctx <a href="https://pkg.go.dev/context">context</a>.<a href="https://pkg.go.dev/context#Context">Context</a>, caseID <a href="https://pkg.go.dev/builtin#string">string</a>, params <a href="https://pkg.go.dev/github.com/anthropics/anthropic-sdk-go/v2">anthropic</a>.<a href="https://pkg.go.dev/github.com/anthropics/anthropic-sdk-go/v2#BetaComplianceReviewCaseRespondParams">BetaComplianceReviewCaseRespondParams</a>) (\*<a href="https://pkg.go.dev/github.com/anthropics/anthropic-sdk-go/v2">anthropic</a>.<a href="https://pkg.go.dev/github.com/anthropics/anthropic-sdk-go/v2#BetaComplianceReviewCase">BetaComplianceReviewCase</a>, <a href="https://pkg.go.dev/builtin#error">error</a>)</code>

#### Notices

Response Types:

- <a href="https://pkg.go.dev/github.com/anthropics/anthropic-sdk-go/v2">anthropic</a>.<a href="https://pkg.go.dev/github.com/anthropics/anthropic-sdk-go/v2#BetaComplianceReviewNotice">BetaComplianceReviewNotice</a>
- <a href="https://pkg.go.dev/github.com/anthropics/anthropic-sdk-go/v2">anthropic</a>.<a href="https://pkg.go.dev/github.com/anthropics/anthropic-sdk-go/v2#BetaComplianceReviewNoticeKind">BetaComplianceReviewNoticeKind</a>

Methods:

- <code title="get /v1/compliance/review/notices">client.Beta.Compliance.Review.Notices.<a href="https://pkg.go.dev/github.com/anthropics/anthropic-sdk-go/v2#BetaComplianceReviewNoticeService.List">List</a>(ctx <a href="https://pkg.go.dev/context">context</a>.<a href="https://pkg.go.dev/context#Context">Context</a>, params <a href="https://pkg.go.dev/github.com/anthropics/anthropic-sdk-go/v2">anthropic</a>.<a href="https://pkg.go.dev/github.com/anthropics/anthropic-sdk-go/v2#BetaComplianceReviewNoticeListParams">BetaComplianceReviewNoticeListParams</a>) (\*<a href="https://pkg.go.dev/github.com/anthropics/anthropic-sdk-go/v2/packages/pagination">pagination</a>.<a href="https://pkg.go.dev/github.com/anthropics/anthropic-sdk-go/v2/packages/pagination#PageCursor">PageCursor</a>[<a href="https://pkg.go.dev/github.com/anthropics/anthropic-sdk-go/v2">anthropic</a>.<a href="https://pkg.go.dev/github.com/anthropics/anthropic-sdk-go/v2#BetaComplianceReviewNotice">BetaComplianceReviewNotice</a>], <a href="https://pkg.go.dev/builtin#error">error</a>)</code>
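
`List` returns one `pagination.PageCursor` page rather than the full result set. The sketch below walks every page, assuming a page exposes its items as `Data` and that `GetNextPage` returns a nil page after the last one. The local `page` type and `collect` helper are hypothetical stand-ins for that assumed behavior.

```go
package main

import "fmt"

// page is a hypothetical stand-in for pagination.PageCursor[T].
// The Data field and GetNextPage behavior are assumptions.
type page[T any] struct {
	Data []T
	next *page[T]
}

// GetNextPage returns the following page, or nil when none remain.
func (p *page[T]) GetNextPage() (*page[T], error) { return p.next, nil }

// collect (hypothetical helper) gathers the items from p and all later pages.
func collect[T any](p *page[T]) ([]T, error) {
	var all []T
	for p != nil {
		all = append(all, p.Data...)
		next, err := p.GetNextPage()
		if err != nil {
			return all, fmt.Errorf("fetch next page: %w", err)
		}
		p = next
	}
	return all, nil
}

func main() {
	first := &page[string]{
		Data: []string{"a", "b"},
		next: &page[string]{Data: []string{"c"}},
	}
	items, err := collect(first)
	fmt.Println(items, err) // prints "[a b c] <nil>"
}
```

The same loop would apply to the other `List` methods that return `PageCursor`. For large result sets, processing each page inside the loop avoids holding every item in memory.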

#### Items

Response Types:

- <a href="https://pkg.go.dev/github.com/anthropics/anthropic-sdk-go/v2">anthropic</a>.<a href="https://pkg.go.dev/github.com/anthropics/anthropic-sdk-go/v2#BetaComplianceReviewActorUnion">BetaComplianceReviewActorUnion</a>
- <a href="https://pkg.go.dev/github.com/anthropics/anthropic-sdk-go/v2">anthropic</a>.<a href="https://pkg.go.dev/github.com/anthropics/anthropic-sdk-go/v2#BetaComplianceReviewAPIActor">BetaComplianceReviewAPIActor</a>
- <a href="https://pkg.go.dev/github.com/anthropics/anthropic-sdk-go/v2">anthropic</a>.<a href="https://pkg.go.dev/github.com/anthropics/anthropic-sdk-go/v2#BetaComplianceReviewContentNotCaptured">BetaComplianceReviewContentNotCaptured</a>
- <a href="https://pkg.go.dev/github.com/anthropics/anthropic-sdk-go/v2">anthropic</a>.<a href="https://pkg.go.dev/github.com/anthropics/anthropic-sdk-go/v2#BetaComplianceReviewContentUnavailableReasonUnion">BetaComplianceReviewContentUnavailableReasonUnion</a>
- <a href="https://pkg.go.dev/github.com/anthropics/anthropic-sdk-go/v2">anthropic</a>.<a href="https://pkg.go.dev/github.com/anthropics/anthropic-sdk-go/v2#BetaComplianceReviewCreateMessageContent">BetaComplianceReviewCreateMessageContent</a>
- <a href="https://pkg.go.dev/github.com/anthropics/anthropic-sdk-go/v2">anthropic</a>.<a href="https://pkg.go.dev/github.com/anthropics/anthropic-sdk-go/v2#BetaComplianceReviewItem">BetaComplianceReviewItem</a>
- <a href="https://pkg.go.dev/github.com/anthropics/anthropic-sdk-go/v2">anthropic</a>.<a href="https://pkg.go.dev/github.com/anthropics/anthropic-sdk-go/v2#BetaComplianceReviewItemDetailsUnion">BetaComplianceReviewItemDetailsUnion</a>
- <a href="https://pkg.go.dev/github.com/anthropics/anthropic-sdk-go/v2">anthropic</a>.<a href="https://pkg.go.dev/github.com/anthropics/anthropic-sdk-go/v2#BetaComplianceReviewMessageContentUnion">BetaComplianceReviewMessageContentUnion</a>
- <a href="https://pkg.go.dev/github.com/anthropics/anthropic-sdk-go/v2">anthropic</a>.<a href="https://pkg.go.dev/github.com/anthropics/anthropic-sdk-go/v2#BetaComplianceReviewMessageDetails">BetaComplianceReviewMessageDetails</a>
- <a href="https://pkg.go.dev/github.com/anthropics/anthropic-sdk-go/v2">anthropic</a>.<a href="https://pkg.go.dev/github.com/anthropics/anthropic-sdk-go/v2#BetaComplianceReviewReadReasonUnion">BetaComplianceReviewReadReasonUnion</a>
- <a href="https://pkg.go.dev/github.com/anthropics/anthropic-sdk-go/v2">anthropic</a>.<a href="https://pkg.go.dev/github.com/anthropics/anthropic-sdk-go/v2#BetaComplianceReviewSafeguardsReason">BetaComplianceReviewSafeguardsReason</a>
- <a href="https://pkg.go.dev/github.com/anthropics/anthropic-sdk-go/v2">anthropic</a>.<a href="https://pkg.go.dev/github.com/anthropics/anthropic-sdk-go/v2#BetaComplianceReviewServiceAccountActor">BetaComplianceReviewServiceAccountActor</a>
- <a href="https://pkg.go.dev/github.com/anthropics/anthropic-sdk-go/v2">anthropic</a>.<a href="https://pkg.go.dev/github.com/anthropics/anthropic-sdk-go/v2#BetaComplianceReviewStoredCopyUnavailable">BetaComplianceReviewStoredCopyUnavailable</a>
- <a href="https://pkg.go.dev/github.com/anthropics/anthropic-sdk-go/v2">anthropic</a>.<a href="https://pkg.go.dev/github.com/anthropics/anthropic-sdk-go/v2#BetaComplianceReviewUserActor">BetaComplianceReviewUserActor</a>

Methods:

- <code title="get /v1/compliance/review/items/{item_id}">client.Beta.Compliance.Review.Items.<a href="https://pkg.go.dev/github.com/anthropics/anthropic-sdk-go/v2#BetaComplianceReviewItemService.Get">Get</a>(ctx <a href="https://pkg.go.dev/context">context</a>.<a href="https://pkg.go.dev/context#Context">Context</a>, itemID <a href="https://pkg.go.dev/builtin#string">string</a>, query <a href="https://pkg.go.dev/github.com/anthropics/anthropic-sdk-go/v2">anthropic</a>.<a href="https://pkg.go.dev/github.com/anthropics/anthropic-sdk-go/v2#BetaComplianceReviewItemGetParams">BetaComplianceReviewItemGetParams</a>) (\*<a href="https://pkg.go.dev/github.com/anthropics/anthropic-sdk-go/v2">anthropic</a>.<a href="https://pkg.go.dev/github.com/anthropics/anthropic-sdk-go/v2#BetaComplianceReviewItem">BetaComplianceReviewItem</a>, <a href="https://pkg.go.dev/builtin#error">error</a>)</code>

## Organization

Response Types:

- <a href="https://pkg.go.dev/github.com/anthropics/anthropic-sdk-go/v2">anthropic</a>.<a href="https://pkg.go.dev/github.com/anthropics/anthropic-sdk-go/v2#BetaApprovalRequiredErrorDetails">BetaApprovalRequiredErrorDetails</a>
- <a href="https://pkg.go.dev/github.com/anthropics/anthropic-sdk-go/v2">anthropic</a>.<a href="https://pkg.go.dev/github.com/anthropics/anthropic-sdk-go/v2#BetaAuthorizationCheckUnavailableErrorDetails">BetaAuthorizationCheckUnavailableErrorDetails</a>
- <a href="https://pkg.go.dev/github.com/anthropics/anthropic-sdk-go/v2">anthropic</a>.<a href="https://pkg.go.dev/github.com/anthropics/anthropic-sdk-go/v2#BetaHumanReviewNotAvailableErrorDetails">BetaHumanReviewNotAvailableErrorDetails</a>
- <a href="https://pkg.go.dev/github.com/anthropics/anthropic-sdk-go/v2">anthropic</a>.<a href="https://pkg.go.dev/github.com/anthropics/anthropic-sdk-go/v2#BetaInvalidTagValueErrorDetails">BetaInvalidTagValueErrorDetails</a>
- <a href="https://pkg.go.dev/github.com/anthropics/anthropic-sdk-go/v2">anthropic</a>.<a href="https://pkg.go.dev/github.com/anthropics/anthropic-sdk-go/v2#BetaLegalAttestationRequiredErrorDetails">BetaLegalAttestationRequiredErrorDetails</a>
- <a href="https://pkg.go.dev/github.com/anthropics/anthropic-sdk-go/v2">anthropic</a>.<a href="https://pkg.go.dev/github.com/anthropics/anthropic-sdk-go/v2#BetaOrganization">BetaOrganization</a>
- <a href="https://pkg.go.dev/github.com/anthropics/anthropic-sdk-go/v2">anthropic</a>.<a href="https://pkg.go.dev/github.com/anthropics/anthropic-sdk-go/v2#BetaOrganizationNotEligibleErrorDetails">BetaOrganizationNotEligibleErrorDetails</a>
- <a href="https://pkg.go.dev/github.com/anthropics/anthropic-sdk-go/v2">anthropic</a>.<a href="https://pkg.go.dev/github.com/anthropics/anthropic-sdk-go/v2#BetaOrganizationRole">BetaOrganizationRole</a>
- <a href="https://pkg.go.dev/github.com/anthropics/anthropic-sdk-go/v2">anthropic</a>.<a href="https://pkg.go.dev/github.com/anthropics/anthropic-sdk-go/v2#BetaReportPageTooLargeErrorDetails">BetaReportPageTooLargeErrorDetails</a>
- <a href="https://pkg.go.dev/github.com/anthropics/anthropic-sdk-go/v2">anthropic</a>.<a href="https://pkg.go.dev/github.com/anthropics/anthropic-sdk-go/v2#BetaTooManyReportGroupsErrorDetails">BetaTooManyReportGroupsErrorDetails</a>

Methods:

- <code title="get /v1/organizations/me">client.Beta.Organization.<a href="https://pkg.go.dev/github.com/anthropics/anthropic-sdk-go/v2#BetaOrganizationService.Get">Get</a>(ctx <a href="https://pkg.go.dev/context">context</a>.<a href="https://pkg.go.dev/context#Context">Context</a>) (\*<a href="https://pkg.go.dev/github.com/anthropics/anthropic-sdk-go/v2">anthropic</a>.<a href="https://pkg.go.dev/github.com/anthropics/anthropic-sdk-go/v2#BetaOrganization">BetaOrganization</a>, <a href="https://pkg.go.dev/builtin#error">error</a>)</code>
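
`Get` takes no ID or params, only a context, and the `/me` route suggests it returns the organization tied to the caller's credentials. A minimal sketch of bounding that call with a deadline follows. The `organization` type, its `Name` field, the `currentOrg` helper, and the simulated call are hypothetical.

```go
package main

import (
	"context"
	"fmt"
	"time"
)

// organization is a hypothetical stand-in for BetaOrganization; Name is an assumption.
type organization struct{ Name string }

// currentOrg (hypothetical helper) runs get with a deadline.
// get would wrap client.Beta.Organization.Get.
func currentOrg(
	parent context.Context,
	timeout time.Duration,
	get func(context.Context) (*organization, error),
) (*organization, error) {
	ctx, cancel := context.WithTimeout(parent, timeout)
	defer cancel()
	org, err := get(ctx)
	if err != nil {
		return nil, fmt.Errorf("get organization: %w", err)
	}
	return org, nil
}

// run simulates a call that takes delayMs and is allowed timeoutMs.
func run(delayMs, timeoutMs int) (string, error) {
	get := func(ctx context.Context) (*organization, error) {
		select {
		case <-time.After(time.Duration(delayMs) * time.Millisecond):
			return &organization{Name: "example-org"}, nil
		case <-ctx.Done():
			return nil, ctx.Err()
		}
	}
	org, err := currentOrg(context.Background(), time.Duration(timeoutMs)*time.Millisecond, get)
	if err != nil {
		return "", err
	}
	return org.Name, nil
}

func main() {
	fmt.Println(run(1, 5000)) // prints "example-org <nil>"
}
```

Wrapping with `%w` keeps the cause inspectable, so callers can test for `context.DeadlineExceeded` with `errors.Is`.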

### APIKeys

Params Types:

- <a href="https://pkg.go.dev/github.com/anthropics/anthropic-sdk-go/v2">anthropic</a>.<a href="https://pkg.go.dev/github.com/anthropics/anthropic-sdk-go/v2#BetaAPIKeyType">BetaAPIKeyType</a>

Response Types:

- <a href="https://pkg.go.dev/github.com/anthropics/anthropic-sdk-go/v2">anthropic</a>.<a href="https://pkg.go.dev/github.com/anthropics/anthropic-sdk-go/v2#BetaAPIKey">BetaAPIKey</a>
- <a href="https://pkg.go.dev/github.com/anthropics/anthropic-sdk-go/v2">anthropic</a>.<a href="https://pkg.go.dev/github.com/anthropics/anthropic-sdk-go/v2#BetaAPIKeyCreatedBy">BetaAPIKeyCreatedBy</a>
- <a href="https://pkg.go.dev/github.com/anthropics/anthropic-sdk-go/v2">anthropic</a>.<a href="https://pkg.go.dev/github.com/anthropics/anthropic-sdk-go/v2#BetaAPIKeyOrganizationScope">BetaAPIKeyOrganizationScope</a>
- <a href="https://pkg.go.dev/github.com/anthropics/anthropic-sdk-go/v2">anthropic</a>.<a href="https://pkg.go.dev/github.com/anthropics/anthropic-sdk-go/v2#BetaAPIKeyServiceAccountActor">BetaAPIKeyServiceAccountActor</a>
- <a href="https://pkg.go.dev/github.com/anthropics/anthropic-sdk-go/v2">anthropic</a>.<a href="https://pkg.go.dev/github.com/anthropics/anthropic-sdk-go/v2#BetaAPIKeyType">BetaAPIKeyType</a>
- <a href="https://pkg.go.dev/github.com/anthropics/anthropic-sdk-go/v2">anthropic</a>.<a href="https://pkg.go.dev/github.com/anthropics/anthropic-sdk-go/v2#BetaAPIKeyUserActor">BetaAPIKeyUserActor</a>
- <a href="https://pkg.go.dev/github.com/anthropics/anthropic-sdk-go/v2">anthropic</a>.<a href="https://pkg.go.dev/github.com/anthropics/anthropic-sdk-go/v2#BetaAPIKeyWorkspaceScope">BetaAPIKeyWorkspaceScope</a>

Methods:

- <code title="get /v1/organizations/api_keys/{api_key_id}">client.Beta.Organization.APIKeys.<a href="https://pkg.go.dev/github.com/anthropics/anthropic-sdk-go/v2#BetaOrganizationAPIKeyService.Get">Get</a>(ctx <a href="https://pkg.go.dev/context">context</a>.<a href="https://pkg.go.dev/context#Context">Context</a>, apiKeyID <a href="https://pkg.go.dev/builtin#string">string</a>) (\*<a href="https://pkg.go.dev/github.com/anthropics/anthropic-sdk-go/v2">anthropic</a>.<a href="https://pkg.go.dev/github.com/anthropics/anthropic-sdk-go/v2#BetaAPIKey">BetaAPIKey</a>, <a href="https://pkg.go.dev/builtin#error">error</a>)</code>
- <code title="post /v1/organizations/api_keys/{api_key_id}">client.Beta.Organization.APIKeys.<a href="https://pkg.go.dev/github.com/anthropics/anthropic-sdk-go/v2#BetaOrganizationAPIKeyService.Update">Update</a>(ctx <a href="https://pkg.go.dev/context">context</a>.<a href="https://pkg.go.dev/context#Context">Context</a>, apiKeyID <a href="https://pkg.go.dev/builtin#string">string</a>, body <a href="https://pkg.go.dev/github.com/anthropics/anthropic-sdk-go/v2">anthropic</a>.<a href="https://pkg.go.dev/github.com/anthropics/anthropic-sdk-go/v2#BetaOrganizationAPIKeyUpdateParams">BetaOrganizationAPIKeyUpdateParams</a>) (\*<a href="https://pkg.go.dev/github.com/anthropics/anthropic-sdk-go/v2">anthropic</a>.<a href="https://pkg.go.dev/github.com/anthropics/anthropic-sdk-go/v2#BetaAPIKey">BetaAPIKey</a>, <a href="https://pkg.go.dev/builtin#error">error</a>)</code>
- <code title="get /v1/organizations/api_keys">client.Beta.Organization.APIKeys.<a href="https://pkg.go.dev/github.com/anthropics/anthropic-sdk-go/v2#BetaOrganizationAPIKeyService.List">List</a>(ctx <a href="https://pkg.go.dev/context">context</a>.<a href="https://pkg.go.dev/context#Context">Context</a>, query <a href="https://pkg.go.dev/github.com/anthropics/anthropic-sdk-go/v2">anthropic</a>.<a href="https://pkg.go.dev/github.com/anthropics/anthropic-sdk-go/v2#BetaOrganizationAPIKeyListParams">BetaOrganizationAPIKeyListParams</a>) (\*<a href="https://pkg.go.dev/github.com/anthropics/anthropic-sdk-go/v2/packages/pagination">pagination</a>.<a href="https://pkg.go.dev/github.com/anthropics/anthropic-sdk-go/v2/packages/pagination#Page">Page</a>[<a href="https://pkg.go.dev/github.com/anthropics/anthropic-sdk-go/v2">anthropic</a>.<a href="https://pkg.go.dev/github.com/anthropics/anthropic-sdk-go/v2#BetaAPIKey">BetaAPIKey</a>], <a href="https://pkg.go.dev/builtin#error">error</a>)</code>
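
`List` returns one `pagination.Page` of keys, so reading every key can take several requests. The sketch below shows one way to walk such pages, assuming ID-based pagination in which each page reports whether more results exist and the ID of its last item. The types `apiKey` and `page`, their fields, and the `listAll` and `fakeFetch` functions are hypothetical stand-ins, not SDK definitions.

```go
package main

import "fmt"

// apiKey and page are hypothetical stand-ins for the SDK types.
type apiKey struct{ ID string }

type page struct {
	Data    []apiKey
	HasMore bool   // assumption: true when another page exists
	LastID  string // assumption: ID to resume after
}

// listAll fetches pages until no more are reported, passing the last ID
// of each page into the next call.
func listAll(fetch func(afterID string) (page, error)) ([]apiKey, error) {
	var all []apiKey
	afterID := ""
	for {
		p, err := fetch(afterID)
		if err != nil {
			return nil, err
		}
		all = append(all, p.Data...)
		// An empty LastID also ends the loop so it cannot restart from page one.
		if !p.HasMore || p.LastID == "" {
			return all, nil
		}
		afterID = p.LastID
	}
}

// fakeFetch serves two in-memory pages in place of a network call.
func fakeFetch(afterID string) (page, error) {
	if afterID == "" {
		return page{Data: []apiKey{{ID: "a"}, {ID: "b"}}, HasMore: true, LastID: "b"}, nil
	}
	return page{Data: []apiKey{{ID: "c"}}, LastID: "c"}, nil
}

func main() {
	keys, err := listAll(fakeFetch)
	if err != nil {
		panic(err)
	}
	fmt.Println(len(keys)) // 3
}
```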

### ExternalKeys

Params Types:

- <a href="https://pkg.go.dev/github.com/anthropics/anthropic-sdk-go/v2">anthropic</a>.<a href="https://pkg.go.dev/github.com/anthropics/anthropic-sdk-go/v2#BetaAWSExternalKeyConfigParam">BetaAWSExternalKeyConfigParam</a>
- <a href="https://pkg.go.dev/github.com/anthropics/anthropic-sdk-go/v2">anthropic</a>.<a href="https://pkg.go.dev/github.com/anthropics/anthropic-sdk-go/v2#BetaAzureExternalKeyConfigParam">BetaAzureExternalKeyConfigParam</a>
- <a href="https://pkg.go.dev/github.com/anthropics/anthropic-sdk-go/v2">anthropic</a>.<a href="https://pkg.go.dev/github.com/anthropics/anthropic-sdk-go/v2#BetaGCPExternalKeyConfigParam">BetaGCPExternalKeyConfigParam</a>

Response Types:

- <a href="https://pkg.go.dev/github.com/anthropics/anthropic-sdk-go/v2">anthropic</a>.<a href="https://pkg.go.dev/github.com/anthropics/anthropic-sdk-go/v2#BetaAWSExternalKeyConfig">BetaAWSExternalKeyConfig</a>
- <a href="https://pkg.go.dev/github.com/anthropics/anthropic-sdk-go/v2">anthropic</a>.<a href="https://pkg.go.dev/github.com/anthropics/anthropic-sdk-go/v2#BetaAzureExternalKeyConfig">BetaAzureExternalKeyConfig</a>
- <a href="https://pkg.go.dev/github.com/anthropics/anthropic-sdk-go/v2">anthropic</a>.<a href="https://pkg.go.dev/github.com/anthropics/anthropic-sdk-go/v2#BetaExternalKey">BetaExternalKey</a>
- <a href="https://pkg.go.dev/github.com/anthropics/anthropic-sdk-go/v2">anthropic</a>.<a href="https://pkg.go.dev/github.com/anthropics/anthropic-sdk-go/v2#BetaExternalKeyAttachedAttachment">BetaExternalKeyAttachedAttachment</a>
- <a href="https://pkg.go.dev/github.com/anthropics/anthropic-sdk-go/v2">anthropic</a>.<a href="https://pkg.go.dev/github.com/anthropics/anthropic-sdk-go/v2#BetaExternalKeyUnattachedAttachment">BetaExternalKeyUnattachedAttachment</a>
- <a href="https://pkg.go.dev/github.com/anthropics/anthropic-sdk-go/v2">anthropic</a>.<a href="https://pkg.go.dev/github.com/anthropics/anthropic-sdk-go/v2#BetaGCPExternalKeyConfig">BetaGCPExternalKeyConfig</a>
- <a href="https://pkg.go.dev/github.com/anthropics/anthropic-sdk-go/v2">anthropic</a>.<a href="https://pkg.go.dev/github.com/anthropics/anthropic-sdk-go/v2#BetaOrganizationExternalKeyDeleteResponse">BetaOrganizationExternalKeyDeleteResponse</a>
- <a href="https://pkg.go.dev/github.com/anthropics/anthropic-sdk-go/v2">anthropic</a>.<a href="https://pkg.go.dev/github.com/anthropics/anthropic-sdk-go/v2#BetaOrganizationExternalKeyValidateResponse">BetaOrganizationExternalKeyValidateResponse</a>

Methods:

- <code title="post /v1/organizations/external_keys">client.Beta.Organization.ExternalKeys.<a href="https://pkg.go.dev/github.com/anthropics/anthropic-sdk-go/v2#BetaOrganizationExternalKeyService.New">New</a>(ctx <a href="https://pkg.go.dev/context">context</a>.<a href="https://pkg.go.dev/context#Context">Context</a>, body <a href="https://pkg.go.dev/github.com/anthropics/anthropic-sdk-go/v2">anthropic</a>.<a href="https://pkg.go.dev/github.com/anthropics/anthropic-sdk-go/v2#BetaOrganizationExternalKeyNewParams">BetaOrganizationExternalKeyNewParams</a>) (\*<a href="https://pkg.go.dev/github.com/anthropics/anthropic-sdk-go/v2">anthropic</a>.<a href="https://pkg.go.dev/github.com/anthropics/anthropic-sdk-go/v2#BetaExternalKey">BetaExternalKey</a>, <a href="https://pkg.go.dev/builtin#error">error</a>)</code>
- <code title="get /v1/organizations/external_keys/{external_key_id}">client.Beta.Organization.ExternalKeys.<a href="https://pkg.go.dev/github.com/anthropics/anthropic-sdk-go/v2#BetaOrganizationExternalKeyService.Get">Get</a>(ctx <a href="https://pkg.go.dev/context">context</a>.<a href="https://pkg.go.dev/context#Context">Context</a>, externalKeyID <a href="https://pkg.go.dev/builtin#string">string</a>) (\*<a href="https://pkg.go.dev/github.com/anthropics/anthropic-sdk-go/v2">anthropic</a>.<a href="https://pkg.go.dev/github.com/anthropics/anthropic-sdk-go/v2#BetaExternalKey">BetaExternalKey</a>, <a href="https://pkg.go.dev/builtin#error">error</a>)</code>
- <code title="post /v1/organizations/external_keys/{external_key_id}">client.Beta.Organization.ExternalKeys.<a href="https://pkg.go.dev/github.com/anthropics/anthropic-sdk-go/v2#BetaOrganizationExternalKeyService.Update">Update</a>(ctx <a href="https://pkg.go.dev/context">context</a>.<a href="https://pkg.go.dev/context#Context">Context</a>, externalKeyID <a href="https://pkg.go.dev/builtin#string">string</a>, body <a href="https://pkg.go.dev/github.com/anthropics/anthropic-sdk-go/v2">anthropic</a>.<a href="https://pkg.go.dev/github.com/anthropics/anthropic-sdk-go/v2#BetaOrganizationExternalKeyUpdateParams">BetaOrganizationExternalKeyUpdateParams</a>) (\*<a href="https://pkg.go.dev/github.com/anthropics/anthropic-sdk-go/v2">anthropic</a>.<a href="https://pkg.go.dev/github.com/anthropics/anthropic-sdk-go/v2#BetaExternalKey">BetaExternalKey</a>, <a href="https://pkg.go.dev/builtin#error">error</a>)</code>
- <code title="get /v1/organizations/external_keys">client.Beta.Organization.ExternalKeys.<a href="https://pkg.go.dev/github.com/anthropics/anthropic-sdk-go/v2#BetaOrganizationExternalKeyService.List">List</a>(ctx <a href="https://pkg.go.dev/context">context</a>.<a href="https://pkg.go.dev/context#Context">Context</a>, query <a href="https://pkg.go.dev/github.com/anthropics/anthropic-sdk-go/v2">anthropic</a>.<a href="https://pkg.go.dev/github.com/anthropics/anthropic-sdk-go/v2#BetaOrganizationExternalKeyListParams">BetaOrganizationExternalKeyListParams</a>) (\*<a href="https://pkg.go.dev/github.com/anthropics/anthropic-sdk-go/v2/packages/pagination">pagination</a>.<a href="https://pkg.go.dev/github.com/anthropics/anthropic-sdk-go/v2/packages/pagination#PageCursor">PageCursor</a>[<a href="https://pkg.go.dev/github.com/anthropics/anthropic-sdk-go/v2">anthropic</a>.<a href="https://pkg.go.dev/github.com/anthropics/anthropic-sdk-go/v2#BetaExternalKey">BetaExternalKey</a>], <a href="https://pkg.go.dev/builtin#error">error</a>)</code>
- <code title="delete /v1/organizations/external_keys/{external_key_id}">client.Beta.Organization.ExternalKeys.<a href="https://pkg.go.dev/github.com/anthropics/anthropic-sdk-go/v2#BetaOrganizationExternalKeyService.Delete">Delete</a>(ctx <a href="https://pkg.go.dev/context">context</a>.<a href="https://pkg.go.dev/context#Context">Context</a>, externalKeyID <a href="https://pkg.go.dev/builtin#string">string</a>) (\*<a href="https://pkg.go.dev/github.com/anthropics/anthropic-sdk-go/v2">anthropic</a>.<a href="https://pkg.go.dev/github.com/anthropics/anthropic-sdk-go/v2#BetaOrganizationExternalKeyDeleteResponse">BetaOrganizationExternalKeyDeleteResponse</a>, <a href="https://pkg.go.dev/builtin#error">error</a>)</code>
- <code title="post /v1/organizations/external_keys/{external_key_id}/validate">client.Beta.Organization.ExternalKeys.<a href="https://pkg.go.dev/github.com/anthropics/anthropic-sdk-go/v2#BetaOrganizationExternalKeyService.Validate">Validate</a>(ctx <a href="https://pkg.go.dev/context">context</a>.<a href="https://pkg.go.dev/context#Context">Context</a>, externalKeyID <a href="https://pkg.go.dev/builtin#string">string</a>) (\*<a href="https://pkg.go.dev/github.com/anthropics/anthropic-sdk-go/v2">anthropic</a>.<a href="https://pkg.go.dev/github.com/anthropics/anthropic-sdk-go/v2#BetaOrganizationExternalKeyValidateResponse">BetaOrganizationExternalKeyValidateResponse</a>, <a href="https://pkg.go.dev/builtin#error">error</a>)</code>
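
`Validate` is a `POST` whose only argument besides the context is `externalKeyID`, which fills the `{external_key_id}` path segment. A minimal sketch of building that request with the standard library follows. The helper `newValidateRequest`, the base URL, and the key ID are hypothetical, the empty body is inferred from the signature, and authentication headers are omitted.

```go
package main

import (
	"context"
	"errors"
	"fmt"
	"net/http"
	"net/url"
)

// newValidateRequest is a hypothetical helper that builds (but does not send)
// POST /v1/organizations/external_keys/{external_key_id}/validate.
func newValidateRequest(ctx context.Context, baseURL, externalKeyID string) (*http.Request, error) {
	if externalKeyID == "" {
		return nil, errors.New("externalKeyID is required")
	}
	// PathEscape keeps the ID inside a single path segment.
	path := "/v1/organizations/external_keys/" + url.PathEscape(externalKeyID) + "/validate"
	// Assumption: no request body, since the method takes no params struct.
	return http.NewRequestWithContext(ctx, http.MethodPost, baseURL+path, nil)
}

func main() {
	// Hypothetical base URL and key ID.
	req, err := newValidateRequest(context.Background(), "https://api.example.com", "key123")
	if err != nil {
		panic(err)
	}
	fmt.Println(req.Method, req.URL.EscapedPath())
	// POST /v1/organizations/external_keys/key123/validate
}
```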

### Federation

#### Issuers

Params Types:

- <a href="https://pkg.go.dev/github.com/anthropics/anthropic-sdk-go/v2">anthropic</a>.<a href="https://pkg.go.dev/github.com/anthropics/anthropic-sdk-go/v2#BetaJWKSDiscoveryParam">BetaJWKSDiscoveryParam</a>
- <a href="https://pkg.go.dev/github.com/anthropics/anthropic-sdk-go/v2">anthropic</a>.<a href="https://pkg.go.dev/github.com/anthropics/anthropic-sdk-go/v2#BetaJWKSExplicitURLParam">BetaJWKSExplicitURLParam</a>
- <a href="https://pkg.go.dev/github.com/anthropics/anthropic-sdk-go/v2">anthropic</a>.<a href="https://pkg.go.dev/github.com/anthropics/anthropic-sdk-go/v2#BetaJWKSInlineParam">BetaJWKSInlineParam</a>

Response Types:

- <a href="https://pkg.go.dev/github.com/anthropics/anthropic-sdk-go/v2">anthropic</a>.<a href="https://pkg.go.dev/github.com/anthropics/anthropic-sdk-go/v2#BetaFederationIssuer">BetaFederationIssuer</a>
- <a href="https://pkg.go.dev/github.com/anthropics/anthropic-sdk-go/v2">anthropic</a>.<a href="https://pkg.go.dev/github.com/anthropics/anthropic-sdk-go/v2#BetaFederationIssuerPollStatus">BetaFederationIssuerPollStatus</a>
- <a href="https://pkg.go.dev/github.com/anthropics/anthropic-sdk-go/v2">anthropic</a>.<a href="https://pkg.go.dev/github.com/anthropics/anthropic-sdk-go/v2#BetaJWKSDiscovery">BetaJWKSDiscovery</a>
- <a href="https://pkg.go.dev/github.com/anthropics/anthropic-sdk-go/v2">anthropic</a>.<a href="https://pkg.go.dev/github.com/anthropics/anthropic-sdk-go/v2#BetaJWKSExplicitURL">BetaJWKSExplicitURL</a>
- <a href="https://pkg.go.dev/github.com/anthropics/anthropic-sdk-go/v2">anthropic</a>.<a href="https://pkg.go.dev/github.com/anthropics/anthropic-sdk-go/v2#BetaJWKSInline">BetaJWKSInline</a>

Methods:

- <code title="post /v1/organizations/federation_issuers">client.Beta.Organization.Federation.Issuers.<a href="https://pkg.go.dev/github.com/anthropics/anthropic-sdk-go/v2#BetaOrganizationFederationIssuerService.New">New</a>(ctx <a href="https://pkg.go.dev/context">context</a>.<a href="https://pkg.go.dev/context#Context">Context</a>, params <a href="https://pkg.go.dev/github.com/anthropics/anthropic-sdk-go/v2">anthropic</a>.<a href="https://pkg.go.dev/github.com/anthropics/anthropic-sdk-go/v2#BetaOrganizationFederationIssuerNewParams">BetaOrganizationFederationIssuerNewParams</a>) (\*<a href="https://pkg.go.dev/github.com/anthropics/anthropic-sdk-go/v2">anthropic</a>.<a href="https://pkg.go.dev/github.com/anthropics/anthropic-sdk-go/v2#BetaFederationIssuer">BetaFederationIssuer</a>, <a href="https://pkg.go.dev/builtin#error">error</a>)</code>
- <code title="get /v1/organizations/federation_issuers/{federation_issuer_id}">client.Beta.Organization.Federation.Issuers.<a href="https://pkg.go.dev/github.com/anthropics/anthropic-sdk-go/v2#BetaOrganizationFederationIssuerService.Get">Get</a>(ctx <a href="https://pkg.go.dev/context">context</a>.<a href="https://pkg.go.dev/context#Context">Context</a>, federationIssuerID <a href="https://pkg.go.dev/builtin#string">string</a>, query <a href="https://pkg.go.dev/github.com/anthropics/anthropic-sdk-go/v2">anthropic</a>.<a href="https://pkg.go.dev/github.com/anthropics/anthropic-sdk-go/v2#BetaOrganizationFederationIssuerGetParams">BetaOrganizationFederationIssuerGetParams</a>) (\*<a href="https://pkg.go.dev/github.com/anthropics/anthropic-sdk-go/v2">anthropic</a>.<a href="https://pkg.go.dev/github.com/anthropics/anthropic-sdk-go/v2#BetaFederationIssuer">BetaFederationIssuer</a>, <a href="https://pkg.go.dev/builtin#error">error</a>)</code>
- <code title="post /v1/organizations/federation_issuers/{federation_issuer_id}">client.Beta.Organization.Federation.Issuers.<a href="https://pkg.go.dev/github.com/anthropics/anthropic-sdk-go/v2#BetaOrganizationFederationIssuerService.Update">Update</a>(ctx <a href="https://pkg.go.dev/context">context</a>.<a href="https://pkg.go.dev/context#Context">Context</a>, federationIssuerID <a href="https://pkg.go.dev/builtin#string">string</a>, params <a href="https://pkg.go.dev/github.com/anthropics/anthropic-sdk-go/v2">anthropic</a>.<a href="https://pkg.go.dev/github.com/anthropics/anthropic-sdk-go/v2#BetaOrganizationFederationIssuerUpdateParams">BetaOrganizationFederationIssuerUpdateParams</a>) (\*<a href="https://pkg.go.dev/github.com/anthropics/anthropic-sdk-go/v2">anthropic</a>.<a href="https://pkg.go.dev/github.com/anthropics/anthropic-sdk-go/v2#BetaFederationIssuer">BetaFederationIssuer</a>, <a href="https://pkg.go.dev/builtin#error">error</a>)</code>
- <code title="get /v1/organizations/federation_issuers">client.Beta.Organization.Federation.Issuers.<a href="https://pkg.go.dev/github.com/anthropics/anthropic-sdk-go/v2#BetaOrganizationFederationIssuerService.List">List</a>(ctx <a href="https://pkg.go.dev/context">context</a>.<a href="https://pkg.go.dev/context#Context">Context</a>, params <a href="https://pkg.go.dev/github.com/anthropics/anthropic-sdk-go/v2">anthropic</a>.<a href="https://pkg.go.dev/github.com/anthropics/anthropic-sdk-go/v2#BetaOrganizationFederationIssuerListParams">BetaOrganizationFederationIssuerListParams</a>) (\*<a href="https://pkg.go.dev/github.com/anthropics/anthropic-sdk-go/v2/packages/pagination">pagination</a>.<a href="https://pkg.go.dev/github.com/anthropics/anthropic-sdk-go/v2/packages/pagination#PageCursor">PageCursor</a>[<a href="https://pkg.go.dev/github.com/anthropics/anthropic-sdk-go/v2">anthropic</a>.<a href="https://pkg.go.dev/github.com/anthropics/anthropic-sdk-go/v2#BetaFederationIssuer">BetaFederationIssuer</a>], <a href="https://pkg.go.dev/builtin#error">error</a>)</code>
- <code title="post /v1/organizations/federation_issuers/{federation_issuer_id}/archive">client.Beta.Organization.Federation.Issuers.<a href="https://pkg.go.dev/github.com/anthropics/anthropic-sdk-go/v2#BetaOrganizationFederationIssuerService.Archive">Archive</a>(ctx <a href="https://pkg.go.dev/context">context</a>.<a href="https://pkg.go.dev/context#Context">Context</a>, federationIssuerID <a href="https://pkg.go.dev/builtin#string">string</a>, body <a href="https://pkg.go.dev/github.com/anthropics/anthropic-sdk-go/v2">anthropic</a>.<a href="https://pkg.go.dev/github.com/anthropics/anthropic-sdk-go/v2#BetaOrganizationFederationIssuerArchiveParams">BetaOrganizationFederationIssuerArchiveParams</a>) (\*<a href="https://pkg.go.dev/github.com/anthropics/anthropic-sdk-go/v2">anthropic</a>.<a href="https://pkg.go.dev/github.com/anthropics/anthropic-sdk-go/v2#BetaFederationIssuer">BetaFederationIssuer</a>, <a href="https://pkg.go.dev/builtin#error">error</a>)</code>
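
`List` for issuers returns a generic `pagination.PageCursor`. A minimal sketch of draining a cursor-paginated list follows, assuming each page carries an opaque token for the next page and an empty token marks the end. The type `cursorPage`, its fields, and the `collect` and `fakeIssuers` functions are hypothetical and do not describe the SDK's own pagination helpers.

```go
package main

import (
	"context"
	"fmt"
)

// cursorPage is a hypothetical stand-in for a cursor-based page.
type cursorPage[T any] struct {
	Data []T
	Next string // assumption: opaque token, empty on the last page
}

// collect follows cursors until the last page or until ctx is done.
func collect[T any](ctx context.Context, fetch func(context.Context, string) (cursorPage[T], error)) ([]T, error) {
	var all []T
	cursor := ""
	for {
		if err := ctx.Err(); err != nil {
			return nil, err
		}
		p, err := fetch(ctx, cursor)
		if err != nil {
			return nil, err
		}
		all = append(all, p.Data...)
		if p.Next == "" {
			return all, nil
		}
		cursor = p.Next // passed back unchanged, never parsed
	}
}

// fakeIssuers serves two in-memory pages of hypothetical issuer IDs.
func fakeIssuers(_ context.Context, cursor string) (cursorPage[string], error) {
	if cursor == "" {
		return cursorPage[string]{Data: []string{"i1", "i2"}, Next: "tok"}, nil
	}
	return cursorPage[string]{Data: []string{"i3"}}, nil
}

func main() {
	ids, err := collect(context.Background(), fakeIssuers)
	if err != nil {
		panic(err)
	}
	fmt.Println(ids) // [i1 i2 i3]
}
```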

#### Rules

Params Types:

- <a href="https://pkg.go.dev/github.com/anthropics/anthropic-sdk-go/v2">anthropic</a>.<a href="https://pkg.go.dev/github.com/anthropics/anthropic-sdk-go/v2#BetaFederationRuleMatchParam">BetaFederationRuleMatchParam</a>
- <a href="https://pkg.go.dev/github.com/anthropics/anthropic-sdk-go/v2">anthropic</a>.<a href="https://pkg.go.dev/github.com/anthropics/anthropic-sdk-go/v2#BetaServiceAccountTargetParam">BetaServiceAccountTargetParam</a>

Response Types:

- <a href="https://pkg.go.dev/github.com/anthropics/anthropic-sdk-go/v2">anthropic</a>.<a href="https://pkg.go.dev/github.com/anthropics/anthropic-sdk-go/v2#BetaFederationRule">BetaFederationRule</a>
- <a href="https://pkg.go.dev/github.com/anthropics/anthropic-sdk-go/v2">anthropic</a>.<a href="https://pkg.go.dev/github.com/anthropics/anthropic-sdk-go/v2#BetaFederationRuleMatch">BetaFederationRuleMatch</a>
- <a href="https://pkg.go.dev/github.com/anthropics/anthropic-sdk-go/v2">anthropic</a>.<a href="https://pkg.go.dev/github.com/anthropics/anthropic-sdk-go/v2#BetaFederationRuleWorkspace">BetaFederationRuleWorkspace</a>
- <a href="https://pkg.go.dev/github.com/anthropics/anthropic-sdk-go/v2">anthropic</a>.<a href="https://pkg.go.dev/github.com/anthropics/anthropic-sdk-go/v2#BetaServiceAccountTarget">BetaServiceAccountTarget</a>

Methods:

- <code title="post /v1/organizations/federation_rules">client.Beta.Organization.Federation.Rules.<a href="https://pkg.go.dev/github.com/anthropics/anthropic-sdk-go/v2#BetaOrganizationFederationRuleService.New">New</a>(ctx <a href="https://pkg.go.dev/context">context</a>.<a href="https://pkg.go.dev/context#Context">Context</a>, params <a href="https://pkg.go.dev/github.com/anthropics/anthropic-sdk-go/v2">anthropic</a>.<a href="https://pkg.go.dev/github.com/anthropics/anthropic-sdk-go/v2#BetaOrganizationFederationRuleNewParams">BetaOrganizationFederationRuleNewParams</a>) (\*<a href="https://pkg.go.dev/github.com/anthropics/anthropic-sdk-go/v2">anthropic</a>.<a href="https://pkg.go.dev/github.com/anthropics/anthropic-sdk-go/v2#BetaFederationRule">BetaFederationRule</a>, <a href="https://pkg.go.dev/builtin#error">error</a>)</code>
- <code title="get /v1/organizations/federation_rules/{federation_rule_id}">client.Beta.Organization.Federation.Rules.<a href="https://pkg.go.dev/github.com/anthropics/anthropic-sdk-go/v2#BetaOrganizationFederationRuleService.Get">Get</a>(ctx <a href="https://pkg.go.dev/context">context</a>.<a href="https://pkg.go.dev/context#Context">Context</a>, federationRuleID <a href="https://pkg.go.dev/builtin#string">string</a>, query <a href="https://pkg.go.dev/github.com/anthropics/anthropic-sdk-go/v2">anthropic</a>.<a href="https://pkg.go.dev/github.com/anthropics/anthropic-sdk-go/v2#BetaOrganizationFederationRuleGetParams">BetaOrganizationFederationRuleGetParams</a>) (\*<a href="https://pkg.go.dev/github.com/anthropics/anthropic-sdk-go/v2">anthropic</a>.<a href="https://pkg.go.dev/github.com/anthropics/anthropic-sdk-go/v2#BetaFederationRule">BetaFederationRule</a>, <a href="https://pkg.go.dev/builtin#error">error</a>)</code>
- <code title="post /v1/organizations/federation_rules/{federation_rule_id}">client.Beta.Organization.Federation.Rules.<a href="https://pkg.go.dev/github.com/anthropics/anthropic-sdk-go/v2#BetaOrganizationFederationRuleService.Update">Update</a>(ctx <a href="https://pkg.go.dev/context">context</a>.<a href="https://pkg.go.dev/context#Context">Context</a>, federationRuleID <a href="https://pkg.go.dev/builtin#string">string</a>, params <a href="https://pkg.go.dev/github.com/anthropics/anthropic-sdk-go/v2">anthropic</a>.<a href="https://pkg.go.dev/github.com/anthropics/anthropic-sdk-go/v2#BetaOrganizationFederationRuleUpdateParams">BetaOrganizationFederationRuleUpdateParams</a>) (\*<a href="https://pkg.go.dev/github.com/anthropics/anthropic-sdk-go/v2">anthropic</a>.<a href="https://pkg.go.dev/github.com/anthropics/anthropic-sdk-go/v2#BetaFederationRule">BetaFederationRule</a>, <a href="https://pkg.go.dev/builtin#error">error</a>)</code>
- <code title="get /v1/organizations/federation_rules">client.Beta.Organization.Federation.Rules.<a href="https://pkg.go.dev/github.com/anthropics/anthropic-sdk-go/v2#BetaOrganizationFederationRuleService.List">List</a>(ctx <a href="https://pkg.go.dev/context">context</a>.<a href="https://pkg.go.dev/context#Context">Context</a>, params <a href="https://pkg.go.dev/github.com/anthropics/anthropic-sdk-go/v2">anthropic</a>.<a href="https://pkg.go.dev/github.com/anthropics/anthropic-sdk-go/v2#BetaOrganizationFederationRuleListParams">BetaOrganizationFederationRuleListParams</a>) (\*<a href="https://pkg.go.dev/github.com/anthropics/anthropic-sdk-go/v2/packages/pagination">pagination</a>.<a href="https://pkg.go.dev/github.com/anthropics/anthropic-sdk-go/v2/packages/pagination#PageCursor">PageCursor</a>[<a href="https://pkg.go.dev/github.com/anthropics/anthropic-sdk-go/v2">anthropic</a>.<a href="https://pkg.go.dev/github.com/anthropics/anthropic-sdk-go/v2#BetaFederationRule">BetaFederationRule</a>], <a href="https://pkg.go.dev/builtin#error">error</a>)</code>
- <code title="post /v1/organizations/federation_rules/{federation_rule_id}/archive">client.Beta.Organization.Federation.Rules.<a href="https://pkg.go.dev/github.com/anthropics/anthropic-sdk-go/v2#BetaOrganizationFederationRuleService.Archive">Archive</a>(ctx <a href="https://pkg.go.dev/context">context</a>.<a href="https://pkg.go.dev/context#Context">Context</a>, federationRuleID <a href="https://pkg.go.dev/builtin#string">string</a>, body <a href="https://pkg.go.dev/github.com/anthropics/anthropic-sdk-go/v2">anthropic</a>.<a href="https://pkg.go.dev/github.com/anthropics/anthropic-sdk-go/v2#BetaOrganizationFederationRuleArchiveParams">BetaOrganizationFederationRuleArchiveParams</a>) (\*<a href="https://pkg.go.dev/github.com/anthropics/anthropic-sdk-go/v2">anthropic</a>.<a href="https://pkg.go.dev/github.com/anthropics/anthropic-sdk-go/v2#BetaFederationRule">BetaFederationRule</a>, <a href="https://pkg.go.dev/builtin#error">error</a>)</code>
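
The five rule methods use only `GET` and `POST`: `Update` posts to the rule itself, and `Archive` posts to an `/archive` sub-path (no `Delete` method is listed). The sketch below restates those routes as a lookup. The function `ruleRoute` and the sample ID are hypothetical; the verbs and paths come from the method list.

```go
package main

import (
	"fmt"
	"net/http"
	"net/url"
)

// ruleRoute is a hypothetical helper mapping a method name to its HTTP verb
// and path. The id argument is ignored for New and List.
func ruleRoute(op, id string) (method, path string, err error) {
	const base = "/v1/organizations/federation_rules"
	item := base + "/" + url.PathEscape(id)
	switch op {
	case "New":
		return http.MethodPost, base, nil
	case "List":
		return http.MethodGet, base, nil
	case "Get":
		return http.MethodGet, item, nil
	case "Update":
		return http.MethodPost, item, nil
	case "Archive":
		return http.MethodPost, item + "/archive", nil
	default:
		return "", "", fmt.Errorf("unknown operation %q", op)
	}
}

func main() {
	method, path, err := ruleRoute("Archive", "rule123") // hypothetical ID
	if err != nil {
		panic(err)
	}
	fmt.Println(method, path)
	// POST /v1/organizations/federation_rules/rule123/archive
}
```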

##### Workspaces

Response Types:

- <a href="https://pkg.go.dev/github.com/anthropics/anthropic-sdk-go/v2">anthropic</a>.<a href="https://pkg.go.dev/github.com/anthropics/anthropic-sdk-go/v2#BetaOrganizationFederationRuleWorkspaceRemoveResponse">BetaOrganizationFederationRuleWorkspaceRemoveResponse</a>

Methods:

- <code title="get /v1/organizations/federation_rules/{federation_rule_id}/workspaces">client.Beta.Organization.Federation.Rules.Workspaces.<a href="https://pkg.go.dev/github.com/anthropics/anthropic-sdk-go/v2#BetaOrganizationFederationRuleWorkspaceService.List">List</a>(ctx <a href="https://pkg.go.dev/context">context</a>.<a href="https://pkg.go.dev/context#Context">Context</a>, federationRuleID <a href="https://pkg.go.dev/builtin#string">string</a>, params <a href="https://pkg.go.dev/github.com/anthropics/anthropic-sdk-go/v2">anthropic</a>.<a href="https://pkg.go.dev/github.com/anthropics/anthropic-sdk-go/v2#BetaOrganizationFederationRuleWorkspaceListParams">BetaOrganizationFederationRuleWorkspaceListParams</a>) (\*<a href="https://pkg.go.dev/github.com/anthropics/anthropic-sdk-go/v2/packages/pagination">pagination</a>.<a href="https://pkg.go.dev/github.com/anthropics/anthropic-sdk-go/v2/packages/pagination#PageCursor">PageCursor</a>[<a href="https://pkg.go.dev/github.com/anthropics/anthropic-sdk-go/v2">anthropic</a>.<a href="https://pkg.go.dev/github.com/anthropics/anthropic-sdk-go/v2#BetaFederationRuleWorkspace">BetaFederationRuleWorkspace</a>], <a href="https://pkg.go.dev/builtin#error">error</a>)</code>
- <code title="post /v1/organizations/federation_rules/{federation_rule_id}/workspaces">client.Beta.Organization.Federation.Rules.Workspaces.<a href="https://pkg.go.dev/github.com/anthropics/anthropic-sdk-go/v2#BetaOrganizationFederationRuleWorkspaceService.Add">Add</a>(ctx <a href="https://pkg.go.dev/context">context</a>.<a href="https://pkg.go.dev/context#Context">Context</a>, federationRuleID <a href="https://pkg.go.dev/builtin#string">string</a>, params <a href="https://pkg.go.dev/github.com/anthropics/anthropic-sdk-go/v2">anthropic</a>.<a href="https://pkg.go.dev/github.com/anthropics/anthropic-sdk-go/v2#BetaOrganizationFederationRuleWorkspaceAddParams">BetaOrganizationFederationRuleWorkspaceAddParams</a>) (\*<a href="https://pkg.go.dev/github.com/anthropics/anthropic-sdk-go/v2">anthropic</a>.<a href="https://pkg.go.dev/github.com/anthropics/anthropic-sdk-go/v2#BetaFederationRuleWorkspace">BetaFederationRuleWorkspace</a>, <a href="https://pkg.go.dev/builtin#error">error</a>)</code>
- <code title="delete /v1/organizations/federation_rules/{federation_rule_id}/workspaces/{workspace_id}">client.Beta.Organization.Federation.Rules.Workspaces.<a href="https://pkg.go.dev/github.com/anthropics/anthropic-sdk-go/v2#BetaOrganizationFederationRuleWorkspaceService.Remove">Remove</a>(ctx <a href="https://pkg.go.dev/context">context</a>.<a href="https://pkg.go.dev/context#Context">Context</a>, workspaceID <a href="https://pkg.go.dev/builtin#string">string</a>, params <a href="https://pkg.go.dev/github.com/anthropics/anthropic-sdk-go/v2">anthropic</a>.<a href="https://pkg.go.dev/github.com/anthropics/anthropic-sdk-go/v2#BetaOrganizationFederationRuleWorkspaceRemoveParams">BetaOrganizationFederationRuleWorkspaceRemoveParams</a>) (\*<a href="https://pkg.go.dev/github.com/anthropics/anthropic-sdk-go/v2">anthropic</a>.<a href="https://pkg.go.dev/github.com/anthropics/anthropic-sdk-go/v2#BetaOrganizationFederationRuleWorkspaceRemoveResponse">BetaOrganizationFederationRuleWorkspaceRemoveResponse</a>, <a href="https://pkg.go.dev/builtin#error">error</a>)</code>
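
The `Remove` route has two path parameters, but the method takes only `workspaceID` as a positional ID, so the rule ID presumably travels in the params struct. A minimal sketch of that split follows. The struct `removeParams`, its `FederationRuleID` field, the helper `removePath`, and the sample IDs are hypothetical; see `BetaOrganizationFederationRuleWorkspaceRemoveParams` for the actual fields.

```go
package main

import (
	"errors"
	"fmt"
	"net/url"
)

// removeParams is a hypothetical stand-in for the SDK params struct.
type removeParams struct {
	FederationRuleID string // assumption: the parent rule ID is carried here
}

// removePath is a hypothetical helper that fills both path parameters of
// DELETE /v1/organizations/federation_rules/{federation_rule_id}/workspaces/{workspace_id}.
func removePath(workspaceID string, params removeParams) (string, error) {
	if workspaceID == "" || params.FederationRuleID == "" {
		return "", errors.New("both the rule ID and the workspace ID are required")
	}
	return fmt.Sprintf("/v1/organizations/federation_rules/%s/workspaces/%s",
		url.PathEscape(params.FederationRuleID), url.PathEscape(workspaceID)), nil
}

func main() {
	path, err := removePath("ws1", removeParams{FederationRuleID: "rule1"}) // hypothetical IDs
	if err != nil {
		panic(err)
	}
	fmt.Println(path) // /v1/organizations/federation_rules/rule1/workspaces/ws1
}
```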

### Invites

Response Types:

- <a href="https://pkg.go.dev/github.com/anthropics/anthropic-sdk-go/v2">anthropic</a>.<a href="https://pkg.go.dev/github.com/anthropics/anthropic-sdk-go/v2#BetaOrganizationInvite">BetaOrganizationInvite</a>
- <a href="https://pkg.go.dev/github.com/anthropics/anthropic-sdk-go/v2">anthropic</a>.<a href="https://pkg.go.dev/github.com/anthropics/anthropic-sdk-go/v2#BetaOrganizationInviteDeleteResponse">BetaOrganizationInviteDeleteResponse</a>

Methods:

- <code title="post /v1/organizations/invites">client.Beta.Organization.Invites.<a href="https://pkg.go.dev/github.com/anthropics/anthropic-sdk-go/v2#BetaOrganizationInviteService.New">New</a>(ctx <a href="https://pkg.go.dev/context">context</a>.<a href="https://pkg.go.dev/context#Context">Context</a>, body <a href="https://pkg.go.dev/github.com/anthropics/anthropic-sdk-go/v2">anthropic</a>.<a href="https://pkg.go.dev/github.com/anthropics/anthropic-sdk-go/v2#BetaOrganizationInviteNewParams">BetaOrganizationInviteNewParams</a>) (\*<a href="https://pkg.go.dev/github.com/anthropics/anthropic-sdk-go/v2">anthropic</a>.<a href="https://pkg.go.dev/github.com/anthropics/anthropic-sdk-go/v2#BetaOrganizationInvite">BetaOrganizationInvite</a>, <a href="https://pkg.go.dev/builtin#error">error</a>)</code>
- <code title="get /v1/organizations/invites/{invite_id}">client.Beta.Organization.Invites.<a href="https://pkg.go.dev/github.com/anthropics/anthropic-sdk-go/v2#BetaOrganizationInviteService.Get">Get</a>(ctx <a href="https://pkg.go.dev/context">context</a>.<a href="https://pkg.go.dev/context#Context">Context</a>, inviteID <a href="https://pkg.go.dev/builtin#string">string</a>) (\*<a href="https://pkg.go.dev/github.com/anthropics/anthropic-sdk-go/v2">anthropic</a>.<a href="https://pkg.go.dev/github.com/anthropics/anthropic-sdk-go/v2#BetaOrganizationInvite">BetaOrganizationInvite</a>, <a href="https://pkg.go.dev/builtin#error">error</a>)</code>
- <code title="get /v1/organizations/invites">client.Beta.Organization.Invites.<a href="https://pkg.go.dev/github.com/anthropics/anthropic-sdk-go/v2#BetaOrganizationInviteService.List">List</a>(ctx <a href="https://pkg.go.dev/context">context</a>.<a href="https://pkg.go.dev/context#Context">Context</a>, query <a href="https://pkg.go.dev/github.com/anthropics/anthropic-sdk-go/v2">anthropic</a>.<a href="https://pkg.go.dev/github.com/anthropics/anthropic-sdk-go/v2#BetaOrganizationInviteListParams">BetaOrganizationInviteListParams</a>) (\*<a href="https://pkg.go.dev/github.com/anthropics/anthropic-sdk-go/v2/packages/pagination">pagination</a>.<a href="https://pkg.go.dev/github.com/anthropics/anthropic-sdk-go/v2/packages/pagination#Page">Page</a>[<a href="https://pkg.go.dev/github.com/anthropics/anthropic-sdk-go/v2">anthropic</a>.<a href="https://pkg.go.dev/github.com/anthropics/anthropic-sdk-go/v2#BetaOrganizationInvite">BetaOrganizationInvite</a>], <a href="https://pkg.go.dev/builtin#error">error</a>)</code>
- <code title="delete /v1/organizations/invites/{invite_id}">client.Beta.Organization.Invites.<a href="https://pkg.go.dev/github.com/anthropics/anthropic-sdk-go/v2#BetaOrganizationInviteService.Delete">Delete</a>(ctx <a href="https://pkg.go.dev/context">context</a>.<a href="https://pkg.go.dev/context#Context">Context</a>, inviteID <a href="https://pkg.go.dev/builtin#string">string</a>) (\*<a href="https://pkg.go.dev/github.com/anthropics/anthropic-sdk-go/v2">anthropic</a>.<a href="https://pkg.go.dev/github.com/anthropics/anthropic-sdk-go/v2#BetaOrganizationInviteDeleteResponse">BetaOrganizationInviteDeleteResponse</a>, <a href="https://pkg.go.dev/builtin#error">error</a>)</code>
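
`Delete` maps to `DELETE /v1/organizations/invites/{invite_id}` and reports failure through its `error` result. Below is a minimal sketch of that call at the HTTP level, assuming any non-2xx status counts as a failure. The helpers `deleteInvite` and `stubClient`, the base URL, and the invite ID are hypothetical; authentication headers and response decoding are omitted, and a stub transport replaces the network.

```go
package main

import (
	"context"
	"fmt"
	"net/http"
	"net/url"
)

// deleteInvite is a hypothetical helper that sends the DELETE request.
func deleteInvite(ctx context.Context, c *http.Client, baseURL, inviteID string) error {
	target := baseURL + "/v1/organizations/invites/" + url.PathEscape(inviteID)
	req, err := http.NewRequestWithContext(ctx, http.MethodDelete, target, nil)
	if err != nil {
		return err
	}
	resp, err := c.Do(req)
	if err != nil {
		return err
	}
	defer resp.Body.Close()
	// Assumption: any status outside 200-299 is treated as an error.
	if resp.StatusCode < 200 || resp.StatusCode > 299 {
		return fmt.Errorf("delete invite: status %d", resp.StatusCode)
	}
	return nil
}

// roundTripFunc adapts a function to http.RoundTripper.
type roundTripFunc func(*http.Request) (*http.Response, error)

func (f roundTripFunc) RoundTrip(r *http.Request) (*http.Response, error) { return f(r) }

// stubClient returns a client that answers every request with status.
func stubClient(status int) *http.Client {
	return &http.Client{Transport: roundTripFunc(func(r *http.Request) (*http.Response, error) {
		return &http.Response{StatusCode: status, Header: make(http.Header), Body: http.NoBody, Request: r}, nil
	})}
}

func main() {
	// Hypothetical base URL and invite ID.
	err := deleteInvite(context.Background(), stubClient(404), "https://api.example.com", "inv1")
	fmt.Println(err) // delete invite: status 404
}
```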

### ServiceAccounts

Response Types:

- <a href="https://pkg.go.dev/github.com/anthropics/anthropic-sdk-go/v2">anthropic</a>.<a href="https://pkg.go.dev/github.com/anthropics/anthropic-sdk-go/v2#BetaServiceAccount">BetaServiceAccount</a>
- <a href="https://pkg.go.dev/github.com/anthropics/anthropic-sdk-go/v2">anthropic</a>.<a href="https://pkg.go.dev/github.com/anthropics/anthropic-sdk-go/v2#BetaServiceAccountWorkspaceMember">BetaServiceAccountWorkspaceMember</a>

Methods:

- <code title="post /v1/organizations/service_accounts">client.Beta.Organization.ServiceAccounts.<a href="https://pkg.go.dev/github.com/anthropics/anthropic-sdk-go/v2#BetaOrganizationServiceAccountService.New">New</a>(ctx <a href="https://pkg.go.dev/context">context</a>.<a href="https://pkg.go.dev/context#Context">Context</a>, params <a href="https://pkg.go.dev/github.com/anthropics/anthropic-sdk-go/v2">anthropic</a>.<a href="https://pkg.go.dev/github.com/anthropics/anthropic-sdk-go/v2#BetaOrganizationServiceAccountNewParams">BetaOrganizationServiceAccountNewParams</a>) (\*<a href="https://pkg.go.dev/github.com/anthropics/anthropic-sdk-go/v2">anthropic</a>.<a href="https://pkg.go.dev/github.com/anthropics/anthropic-sdk-go/v2#BetaServiceAccount">BetaServiceAccount</a>, <a href="https://pkg.go.dev/builtin#error">error</a>)</code>
- <code title="get /v1/organizations/service_accounts/{service_account_id}">client.Beta.Organization.ServiceAccounts.<a href="https://pkg.go.dev/github.com/anthropics/anthropic-sdk-go/v2#BetaOrganizationServiceAccountService.Get">Get</a>(ctx <a href="https://pkg.go.dev/context">context</a>.<a href="https://pkg.go.dev/context#Context">Context</a>, serviceAccountID <a href="https://pkg.go.dev/builtin#string">string</a>, query <a href="https://pkg.go.dev/github.com/anthropics/anthropic-sdk-go/v2">anthropic</a>.<a href="https://pkg.go.dev/github.com/anthropics/anthropic-sdk-go/v2#BetaOrganizationServiceAccountGetParams">BetaOrganizationServiceAccountGetParams</a>) (\*<a href="https://pkg.go.dev/github.com/anthropics/anthropic-sdk-go/v2">anthropic</a>.<a href="https://pkg.go.dev/github.com/anthropics/anthropic-sdk-go/v2#BetaServiceAccount">BetaServiceAccount</a>, <a href="https://pkg.go.dev/builtin#error">error</a>)</code>
- <code title="post /v1/organizations/service_accounts/{service_account_id}">client.Beta.Organization.ServiceAccounts.<a href="https://pkg.go.dev/github.com/anthropics/anthropic-sdk-go/v2#BetaOrganizationServiceAccountService.Update">Update</a>(ctx <a href="https://pkg.go.dev/context">context</a>.<a href="https://pkg.go.dev/context#Context">Context</a>, serviceAccountID <a href="https://pkg.go.dev/builtin#string">string</a>, params <a href="https://pkg.go.dev/github.com/anthropics/anthropic-sdk-go/v2">anthropic</a>.<a href="https://pkg.go.dev/github.com/anthropics/anthropic-sdk-go/v2#BetaOrganizationServiceAccountUpdateParams">BetaOrganizationServiceAccountUpdateParams</a>) (\*<a href="https://pkg.go.dev/github.com/anthropics/anthropic-sdk-go/v2">anthropic</a>.<a href="https://pkg.go.dev/github.com/anthropics/anthropic-sdk-go/v2#BetaServiceAccount">BetaServiceAccount</a>, <a href="https://pkg.go.dev/builtin#error">error</a>)</code>
- <code title="get /v1/organizations/service_accounts">client.Beta.Organization.ServiceAccounts.<a href="https://pkg.go.dev/github.com/anthropics/anthropic-sdk-go/v2#BetaOrganizationServiceAccountService.List">List</a>(ctx <a href="https://pkg.go.dev/context">context</a>.<a href="https://pkg.go.dev/context#Context">Context</a>, params <a href="https://pkg.go.dev/github.com/anthropics/anthropic-sdk-go/v2">anthropic</a>.<a href="https://pkg.go.dev/github.com/anthropics/anthropic-sdk-go/v2#BetaOrganizationServiceAccountListParams">BetaOrganizationServiceAccountListParams</a>) (\*<a href="https://pkg.go.dev/github.com/anthropics/anthropic-sdk-go/v2/packages/pagination">pagination</a>.<a href="https://pkg.go.dev/github.com/anthropics/anthropic-sdk-go/v2/packages/pagination#PageCursor">PageCursor</a>[<a href="https://pkg.go.dev/github.com/anthropics/anthropic-sdk-go/v2">anthropic</a>.<a href="https://pkg.go.dev/github.com/anthropics/anthropic-sdk-go/v2#BetaServiceAccount">BetaServiceAccount</a>], <a href="https://pkg.go.dev/builtin#error">error</a>)</code>
- <code title="post /v1/organizations/service_accounts/{service_account_id}/archive">client.Beta.Organization.ServiceAccounts.<a href="https://pkg.go.dev/github.com/anthropics/anthropic-sdk-go/v2#BetaOrganizationServiceAccountService.Archive">Archive</a>(ctx <a href="https://pkg.go.dev/context">context</a>.<a href="https://pkg.go.dev/context#Context">Context</a>, serviceAccountID <a href="https://pkg.go.dev/builtin#string">string</a>, body <a href="https://pkg.go.dev/github.com/anthropics/anthropic-sdk-go/v2">anthropic</a>.<a href="https://pkg.go.dev/github.com/anthropics/anthropic-sdk-go/v2#BetaOrganizationServiceAccountArchiveParams">BetaOrganizationServiceAccountArchiveParams</a>) (\*<a href="https://pkg.go.dev/github.com/anthropics/anthropic-sdk-go/v2">anthropic</a>.<a href="https://pkg.go.dev/github.com/anthropics/anthropic-sdk-go/v2#BetaServiceAccount">BetaServiceAccount</a>, <a href="https://pkg.go.dev/builtin#error">error</a>)</code>

#### Workspaces

Response Types:

- <a href="https://pkg.go.dev/github.com/anthropics/anthropic-sdk-go/v2">anthropic</a>.<a href="https://pkg.go.dev/github.com/anthropics/anthropic-sdk-go/v2#BetaOrganizationServiceAccountWorkspaceRemoveResponse">BetaOrganizationServiceAccountWorkspaceRemoveResponse</a>

Methods:

- <code title="get /v1/organizations/service_accounts/{service_account_id}/workspaces">client.Beta.Organization.ServiceAccounts.Workspaces.<a href="https://pkg.go.dev/github.com/anthropics/anthropic-sdk-go/v2#BetaOrganizationServiceAccountWorkspaceService.List">List</a>(ctx <a href="https://pkg.go.dev/context">context</a>.<a href="https://pkg.go.dev/context#Context">Context</a>, serviceAccountID <a href="https://pkg.go.dev/builtin#string">string</a>, params <a href="https://pkg.go.dev/github.com/anthropics/anthropic-sdk-go/v2">anthropic</a>.<a href="https://pkg.go.dev/github.com/anthropics/anthropic-sdk-go/v2#BetaOrganizationServiceAccountWorkspaceListParams">BetaOrganizationServiceAccountWorkspaceListParams</a>) (\*<a href="https://pkg.go.dev/github.com/anthropics/anthropic-sdk-go/v2/packages/pagination">pagination</a>.<a href="https://pkg.go.dev/github.com/anthropics/anthropic-sdk-go/v2/packages/pagination#PageCursor">PageCursor</a>[<a href="https://pkg.go.dev/github.com/anthropics/anthropic-sdk-go/v2">anthropic</a>.<a href="https://pkg.go.dev/github.com/anthropics/anthropic-sdk-go/v2#BetaServiceAccountWorkspaceMember">BetaServiceAccountWorkspaceMember</a>], <a href="https://pkg.go.dev/builtin#error">error</a>)</code>
- <code title="post /v1/organizations/service_accounts/{service_account_id}/workspaces">client.Beta.Organization.ServiceAccounts.Workspaces.<a href="https://pkg.go.dev/github.com/anthropics/anthropic-sdk-go/v2#BetaOrganizationServiceAccountWorkspaceService.Add">Add</a>(ctx <a href="https://pkg.go.dev/context">context</a>.<a href="https://pkg.go.dev/context#Context">Context</a>, serviceAccountID <a href="https://pkg.go.dev/builtin#string">string</a>, params <a href="https://pkg.go.dev/github.com/anthropics/anthropic-sdk-go/v2">anthropic</a>.<a href="https://pkg.go.dev/github.com/anthropics/anthropic-sdk-go/v2#BetaOrganizationServiceAccountWorkspaceAddParams">BetaOrganizationServiceAccountWorkspaceAddParams</a>) (\*<a href="https://pkg.go.dev/github.com/anthropics/anthropic-sdk-go/v2">anthropic</a>.<a href="https://pkg.go.dev/github.com/anthropics/anthropic-sdk-go/v2#BetaServiceAccountWorkspaceMember">BetaServiceAccountWorkspaceMember</a>, <a href="https://pkg.go.dev/builtin#error">error</a>)</code>
- <code title="delete /v1/organizations/service_accounts/{service_account_id}/workspaces/{workspace_id}">client.Beta.Organization.ServiceAccounts.Workspaces.<a href="https://pkg.go.dev/github.com/anthropics/anthropic-sdk-go/v2#BetaOrganizationServiceAccountWorkspaceService.Remove">Remove</a>(ctx <a href="https://pkg.go.dev/context">context</a>.<a href="https://pkg.go.dev/context#Context">Context</a>, workspaceID <a href="https://pkg.go.dev/builtin#string">string</a>, params <a href="https://pkg.go.dev/github.com/anthropics/anthropic-sdk-go/v2">anthropic</a>.<a href="https://pkg.go.dev/github.com/anthropics/anthropic-sdk-go/v2#BetaOrganizationServiceAccountWorkspaceRemoveParams">BetaOrganizationServiceAccountWorkspaceRemoveParams</a>) (\*<a href="https://pkg.go.dev/github.com/anthropics/anthropic-sdk-go/v2">anthropic</a>.<a href="https://pkg.go.dev/github.com/anthropics/anthropic-sdk-go/v2#BetaOrganizationServiceAccountWorkspaceRemoveResponse">BetaOrganizationServiceAccountWorkspaceRemoveResponse</a>, <a href="https://pkg.go.dev/builtin#error">error</a>)</code>
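
`List` and `Add` take `serviceAccountID` positionally, but `Remove` takes `workspaceID` even though its route needs both IDs. A sketch of how that route could be assembled, assuming the service account ID travels in the params struct. `removeParams`, its `ServiceAccountID` field, and `newRemoveRequest` are hypothetical, and authentication headers are omitted.

```go
package main

import (
	"context"
	"errors"
	"net/http"
	"net/url"
)

// removeParams is a hypothetical stand-in for
// BetaOrganizationServiceAccountWorkspaceRemoveParams; the field name is assumed.
type removeParams struct {
	ServiceAccountID string
}

// newRemoveRequest (hypothetical helper) builds, but does not send, the
// DELETE request for the Remove route. No headers are set.
func newRemoveRequest(ctx context.Context, baseURL, workspaceID string, params removeParams) (*http.Request, error) {
	if workspaceID == "" || params.ServiceAccountID == "" {
		return nil, errors.New("both workspace and service account IDs are required")
	}
	// Escape each ID so it stays a single path segment.
	target := baseURL + "/v1/organizations/service_accounts/" +
		url.PathEscape(params.ServiceAccountID) + "/workspaces/" + url.PathEscape(workspaceID)
	return http.NewRequestWithContext(ctx, http.MethodDelete, target, nil)
}
```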

### ExternalStorage

Params Types:

- <a href="https://pkg.go.dev/github.com/anthropics/anthropic-sdk-go/v2">anthropic</a>.<a href="https://pkg.go.dev/github.com/anthropics/anthropic-sdk-go/v2#BetaAWSExternalStorageConfigParam">BetaAWSExternalStorageConfigParam</a>
- <a href="https://pkg.go.dev/github.com/anthropics/anthropic-sdk-go/v2">anthropic</a>.<a href="https://pkg.go.dev/github.com/anthropics/anthropic-sdk-go/v2#BetaGCPExternalStorageConfigParam">BetaGCPExternalStorageConfigParam</a>

Response Types:

- <a href="https://pkg.go.dev/github.com/anthropics/anthropic-sdk-go/v2">anthropic</a>.<a href="https://pkg.go.dev/github.com/anthropics/anthropic-sdk-go/v2#BetaActiveExternalStorageStatus">BetaActiveExternalStorageStatus</a>
- <a href="https://pkg.go.dev/github.com/anthropics/anthropic-sdk-go/v2">anthropic</a>.<a href="https://pkg.go.dev/github.com/anthropics/anthropic-sdk-go/v2#BetaAvailableExternalStorageStatus">BetaAvailableExternalStorageStatus</a>
- <a href="https://pkg.go.dev/github.com/anthropics/anthropic-sdk-go/v2">anthropic</a>.<a href="https://pkg.go.dev/github.com/anthropics/anthropic-sdk-go/v2#BetaAWSExternalStorageConfig">BetaAWSExternalStorageConfig</a>
- <a href="https://pkg.go.dev/github.com/anthropics/anthropic-sdk-go/v2">anthropic</a>.<a href="https://pkg.go.dev/github.com/anthropics/anthropic-sdk-go/v2#BetaDeletedExternalStorage">BetaDeletedExternalStorage</a>
- <a href="https://pkg.go.dev/github.com/anthropics/anthropic-sdk-go/v2">anthropic</a>.<a href="https://pkg.go.dev/github.com/anthropics/anthropic-sdk-go/v2#BetaDrainingExternalStorageStatus">BetaDrainingExternalStorageStatus</a>
- <a href="https://pkg.go.dev/github.com/anthropics/anthropic-sdk-go/v2">anthropic</a>.<a href="https://pkg.go.dev/github.com/anthropics/anthropic-sdk-go/v2#BetaExternalStorage">BetaExternalStorage</a>
- <a href="https://pkg.go.dev/github.com/anthropics/anthropic-sdk-go/v2">anthropic</a>.<a href="https://pkg.go.dev/github.com/anthropics/anthropic-sdk-go/v2#BetaExternalStorageFailedCheck">BetaExternalStorageFailedCheck</a>
- <a href="https://pkg.go.dev/github.com/anthropics/anthropic-sdk-go/v2">anthropic</a>.<a href="https://pkg.go.dev/github.com/anthropics/anthropic-sdk-go/v2#BetaExternalStorageInUseErrorDetails">BetaExternalStorageInUseErrorDetails</a>
- <a href="https://pkg.go.dev/github.com/anthropics/anthropic-sdk-go/v2">anthropic</a>.<a href="https://pkg.go.dev/github.com/anthropics/anthropic-sdk-go/v2#BetaExternalStorageInWorkspacePolicyErrorDetails">BetaExternalStorageInWorkspacePolicyErrorDetails</a>
- <a href="https://pkg.go.dev/github.com/anthropics/anthropic-sdk-go/v2">anthropic</a>.<a href="https://pkg.go.dev/github.com/anthropics/anthropic-sdk-go/v2#BetaExternalStorageNotAvailableErrorDetails">BetaExternalStorageNotAvailableErrorDetails</a>
- <a href="https://pkg.go.dev/github.com/anthropics/anthropic-sdk-go/v2">anthropic</a>.<a href="https://pkg.go.dev/github.com/anthropics/anthropic-sdk-go/v2#BetaGCPExternalStorageConfig">BetaGCPExternalStorageConfig</a>
- <a href="https://pkg.go.dev/github.com/anthropics/anthropic-sdk-go/v2">anthropic</a>.<a href="https://pkg.go.dev/github.com/anthropics/anthropic-sdk-go/v2#BetaGrantRequiredErrorDetails">BetaGrantRequiredErrorDetails</a>
- <a href="https://pkg.go.dev/github.com/anthropics/anthropic-sdk-go/v2">anthropic</a>.<a href="https://pkg.go.dev/github.com/anthropics/anthropic-sdk-go/v2#BetaInvalidStorageARNErrorDetails">BetaInvalidStorageARNErrorDetails</a>
- <a href="https://pkg.go.dev/github.com/anthropics/anthropic-sdk-go/v2">anthropic</a>.<a href="https://pkg.go.dev/github.com/anthropics/anthropic-sdk-go/v2#BetaPendingConfigurationExternalStorageStatus">BetaPendingConfigurationExternalStorageStatus</a>
- <a href="https://pkg.go.dev/github.com/anthropics/anthropic-sdk-go/v2">anthropic</a>.<a href="https://pkg.go.dev/github.com/anthropics/anthropic-sdk-go/v2#BetaProviderNotAllowedErrorDetails">BetaProviderNotAllowedErrorDetails</a>
- <a href="https://pkg.go.dev/github.com/anthropics/anthropic-sdk-go/v2">anthropic</a>.<a href="https://pkg.go.dev/github.com/anthropics/anthropic-sdk-go/v2#BetaStorageAlreadyRegisteredErrorDetails">BetaStorageAlreadyRegisteredErrorDetails</a>
- <a href="https://pkg.go.dev/github.com/anthropics/anthropic-sdk-go/v2">anthropic</a>.<a href="https://pkg.go.dev/github.com/anthropics/anthropic-sdk-go/v2#BetaStorageAttachLimitReachedErrorDetails">BetaStorageAttachLimitReachedErrorDetails</a>
- <a href="https://pkg.go.dev/github.com/anthropics/anthropic-sdk-go/v2">anthropic</a>.<a href="https://pkg.go.dev/github.com/anthropics/anthropic-sdk-go/v2#BetaStorageCapacityReachedErrorDetails">BetaStorageCapacityReachedErrorDetails</a>
- <a href="https://pkg.go.dev/github.com/anthropics/anthropic-sdk-go/v2">anthropic</a>.<a href="https://pkg.go.dev/github.com/anthropics/anthropic-sdk-go/v2#BetaStorageChangedConcurrentlyErrorDetails">BetaStorageChangedConcurrentlyErrorDetails</a>
- <a href="https://pkg.go.dev/github.com/anthropics/anthropic-sdk-go/v2">anthropic</a>.<a href="https://pkg.go.dev/github.com/anthropics/anthropic-sdk-go/v2#BetaStorageNotAttachableErrorDetails">BetaStorageNotAttachableErrorDetails</a>
- <a href="https://pkg.go.dev/github.com/anthropics/anthropic-sdk-go/v2">anthropic</a>.<a href="https://pkg.go.dev/github.com/anthropics/anthropic-sdk-go/v2#BetaStorageProfileStillRequiredErrorDetails">BetaStorageProfileStillRequiredErrorDetails</a>
- <a href="https://pkg.go.dev/github.com/anthropics/anthropic-sdk-go/v2">anthropic</a>.<a href="https://pkg.go.dev/github.com/anthropics/anthropic-sdk-go/v2#BetaStorageVerificationFailedErrorDetails">BetaStorageVerificationFailedErrorDetails</a>
- <a href="https://pkg.go.dev/github.com/anthropics/anthropic-sdk-go/v2">anthropic</a>.<a href="https://pkg.go.dev/github.com/anthropics/anthropic-sdk-go/v2#BetaUnsupportedRegionErrorDetails">BetaUnsupportedRegionErrorDetails</a>

Methods:

- <code title="post /v1/organizations/external_storage">client.Beta.Organization.ExternalStorage.<a href="https://pkg.go.dev/github.com/anthropics/anthropic-sdk-go/v2#BetaOrganizationExternalStorageService.New">New</a>(ctx <a href="https://pkg.go.dev/context">context</a>.<a href="https://pkg.go.dev/context#Context">Context</a>, params <a href="https://pkg.go.dev/github.com/anthropics/anthropic-sdk-go/v2">anthropic</a>.<a href="https://pkg.go.dev/github.com/anthropics/anthropic-sdk-go/v2#BetaOrganizationExternalStorageNewParams">BetaOrganizationExternalStorageNewParams</a>) (\*<a href="https://pkg.go.dev/github.com/anthropics/anthropic-sdk-go/v2">anthropic</a>.<a href="https://pkg.go.dev/github.com/anthropics/anthropic-sdk-go/v2#BetaExternalStorage">BetaExternalStorage</a>, <a href="https://pkg.go.dev/builtin#error">error</a>)</code>
- <code title="get /v1/organizations/external_storage/{external_storage_id}">client.Beta.Organization.ExternalStorage.<a href="https://pkg.go.dev/github.com/anthropics/anthropic-sdk-go/v2#BetaOrganizationExternalStorageService.Get">Get</a>(ctx <a href="https://pkg.go.dev/context">context</a>.<a href="https://pkg.go.dev/context#Context">Context</a>, externalStorageID <a href="https://pkg.go.dev/builtin#string">string</a>, query <a href="https://pkg.go.dev/github.com/anthropics/anthropic-sdk-go/v2">anthropic</a>.<a href="https://pkg.go.dev/github.com/anthropics/anthropic-sdk-go/v2#BetaOrganizationExternalStorageGetParams">BetaOrganizationExternalStorageGetParams</a>) (\*<a href="https://pkg.go.dev/github.com/anthropics/anthropic-sdk-go/v2">anthropic</a>.<a href="https://pkg.go.dev/github.com/anthropics/anthropic-sdk-go/v2#BetaExternalStorage">BetaExternalStorage</a>, <a href="https://pkg.go.dev/builtin#error">error</a>)</code>
- <code title="post /v1/organizations/external_storage/{external_storage_id}">client.Beta.Organization.ExternalStorage.<a href="https://pkg.go.dev/github.com/anthropics/anthropic-sdk-go/v2#BetaOrganizationExternalStorageService.Update">Update</a>(ctx <a href="https://pkg.go.dev/context">context</a>.<a href="https://pkg.go.dev/context#Context">Context</a>, externalStorageID <a href="https://pkg.go.dev/builtin#string">string</a>, params <a href="https://pkg.go.dev/github.com/anthropics/anthropic-sdk-go/v2">anthropic</a>.<a href="https://pkg.go.dev/github.com/anthropics/anthropic-sdk-go/v2#BetaOrganizationExternalStorageUpdateParams">BetaOrganizationExternalStorageUpdateParams</a>) (\*<a href="https://pkg.go.dev/github.com/anthropics/anthropic-sdk-go/v2">anthropic</a>.<a href="https://pkg.go.dev/github.com/anthropics/anthropic-sdk-go/v2#BetaExternalStorage">BetaExternalStorage</a>, <a href="https://pkg.go.dev/builtin#error">error</a>)</code>
- <code title="get /v1/organizations/external_storage">client.Beta.Organization.ExternalStorage.<a href="https://pkg.go.dev/github.com/anthropics/anthropic-sdk-go/v2#BetaOrganizationExternalStorageService.List">List</a>(ctx <a href="https://pkg.go.dev/context">context</a>.<a href="https://pkg.go.dev/context#Context">Context</a>, params <a href="https://pkg.go.dev/github.com/anthropics/anthropic-sdk-go/v2">anthropic</a>.<a href="https://pkg.go.dev/github.com/anthropics/anthropic-sdk-go/v2#BetaOrganizationExternalStorageListParams">BetaOrganizationExternalStorageListParams</a>) (\*<a href="https://pkg.go.dev/github.com/anthropics/anthropic-sdk-go/v2/packages/pagination">pagination</a>.<a href="https://pkg.go.dev/github.com/anthropics/anthropic-sdk-go/v2/packages/pagination#PageCursor">PageCursor</a>[<a href="https://pkg.go.dev/github.com/anthropics/anthropic-sdk-go/v2">anthropic</a>.<a href="https://pkg.go.dev/github.com/anthropics/anthropic-sdk-go/v2#BetaExternalStorage">BetaExternalStorage</a>], <a href="https://pkg.go.dev/builtin#error">error</a>)</code>
- <code title="delete /v1/organizations/external_storage/{external_storage_id}">client.Beta.Organization.ExternalStorage.<a href="https://pkg.go.dev/github.com/anthropics/anthropic-sdk-go/v2#BetaOrganizationExternalStorageService.Delete">Delete</a>(ctx <a href="https://pkg.go.dev/context">context</a>.<a href="https://pkg.go.dev/context#Context">Context</a>, externalStorageID <a href="https://pkg.go.dev/builtin#string">string</a>, body <a href="https://pkg.go.dev/github.com/anthropics/anthropic-sdk-go/v2">anthropic</a>.<a href="https://pkg.go.dev/github.com/anthropics/anthropic-sdk-go/v2#BetaOrganizationExternalStorageDeleteParams">BetaOrganizationExternalStorageDeleteParams</a>) (\*<a href="https://pkg.go.dev/github.com/anthropics/anthropic-sdk-go/v2">anthropic</a>.<a href="https://pkg.go.dev/github.com/anthropics/anthropic-sdk-go/v2#BetaDeletedExternalStorage">BetaDeletedExternalStorage</a>, <a href="https://pkg.go.dev/builtin#error">error</a>)</code>
- <code title="post /v1/organizations/external_storage/{external_storage_id}/activate">client.Beta.Organization.ExternalStorage.<a href="https://pkg.go.dev/github.com/anthropics/anthropic-sdk-go/v2#BetaOrganizationExternalStorageService.Activate">Activate</a>(ctx <a href="https://pkg.go.dev/context">context</a>.<a href="https://pkg.go.dev/context#Context">Context</a>, externalStorageID <a href="https://pkg.go.dev/builtin#string">string</a>, body <a href="https://pkg.go.dev/github.com/anthropics/anthropic-sdk-go/v2">anthropic</a>.<a href="https://pkg.go.dev/github.com/anthropics/anthropic-sdk-go/v2#BetaOrganizationExternalStorageActivateParams">BetaOrganizationExternalStorageActivateParams</a>) (\*<a href="https://pkg.go.dev/github.com/anthropics/anthropic-sdk-go/v2">anthropic</a>.<a href="https://pkg.go.dev/github.com/anthropics/anthropic-sdk-go/v2#BetaExternalStorage">BetaExternalStorage</a>, <a href="https://pkg.go.dev/builtin#error">error</a>)</code>

### Providers

#### Google

##### Projects

###### DataControls

Params Types:

- <a href="https://pkg.go.dev/github.com/anthropics/anthropic-sdk-go/v2">anthropic</a>.<a href="https://pkg.go.dev/github.com/anthropics/anthropic-sdk-go/v2#BetaGoogleManagedProjectBucketReferenceParam">BetaGoogleManagedProjectBucketReferenceParam</a>
- <a href="https://pkg.go.dev/github.com/anthropics/anthropic-sdk-go/v2">anthropic</a>.<a href="https://pkg.go.dev/github.com/anthropics/anthropic-sdk-go/v2#BetaGoogleManagedProjectCMEKControlParamsUnion">BetaGoogleManagedProjectCMEKControlParamsUnion</a>
- <a href="https://pkg.go.dev/github.com/anthropics/anthropic-sdk-go/v2">anthropic</a>.<a href="https://pkg.go.dev/github.com/anthropics/anthropic-sdk-go/v2#BetaGoogleManagedProjectCMEKDisabledParams">BetaGoogleManagedProjectCMEKDisabledParams</a>
- <a href="https://pkg.go.dev/github.com/anthropics/anthropic-sdk-go/v2">anthropic</a>.<a href="https://pkg.go.dev/github.com/anthropics/anthropic-sdk-go/v2#BetaGoogleManagedProjectCMEKEnabledParams">BetaGoogleManagedProjectCMEKEnabledParams</a>
- <a href="https://pkg.go.dev/github.com/anthropics/anthropic-sdk-go/v2">anthropic</a>.<a href="https://pkg.go.dev/github.com/anthropics/anthropic-sdk-go/v2#BetaGoogleManagedProjectStorageControlParamsUnion">BetaGoogleManagedProjectStorageControlParamsUnion</a>
- <a href="https://pkg.go.dev/github.com/anthropics/anthropic-sdk-go/v2">anthropic</a>.<a href="https://pkg.go.dev/github.com/anthropics/anthropic-sdk-go/v2#BetaGoogleManagedProjectStorageDisabledParams">BetaGoogleManagedProjectStorageDisabledParams</a>
- <a href="https://pkg.go.dev/github.com/anthropics/anthropic-sdk-go/v2">anthropic</a>.<a href="https://pkg.go.dev/github.com/anthropics/anthropic-sdk-go/v2#BetaGoogleManagedProjectStorageEnabledParams">BetaGoogleManagedProjectStorageEnabledParams</a>

Response Types:

- <a href="https://pkg.go.dev/github.com/anthropics/anthropic-sdk-go/v2">anthropic</a>.<a href="https://pkg.go.dev/github.com/anthropics/anthropic-sdk-go/v2#BetaGoogleManagedProjectCMEKControlUnion">BetaGoogleManagedProjectCMEKControlUnion</a>
- <a href="https://pkg.go.dev/github.com/anthropics/anthropic-sdk-go/v2">anthropic</a>.<a href="https://pkg.go.dev/github.com/anthropics/anthropic-sdk-go/v2#BetaGoogleManagedProjectCMEKDisabled">BetaGoogleManagedProjectCMEKDisabled</a>
- <a href="https://pkg.go.dev/github.com/anthropics/anthropic-sdk-go/v2">anthropic</a>.<a href="https://pkg.go.dev/github.com/anthropics/anthropic-sdk-go/v2#BetaGoogleManagedProjectCMEKEnabled">BetaGoogleManagedProjectCMEKEnabled</a>
- <a href="https://pkg.go.dev/github.com/anthropics/anthropic-sdk-go/v2">anthropic</a>.<a href="https://pkg.go.dev/github.com/anthropics/anthropic-sdk-go/v2#BetaGoogleManagedProjectCMEKRegionActive">BetaGoogleManagedProjectCMEKRegionActive</a>
- <a href="https://pkg.go.dev/github.com/anthropics/anthropic-sdk-go/v2">anthropic</a>.<a href="https://pkg.go.dev/github.com/anthropics/anthropic-sdk-go/v2#BetaGoogleManagedProjectCMEKRegionFailed">BetaGoogleManagedProjectCMEKRegionFailed</a>
- <a href="https://pkg.go.dev/github.com/anthropics/anthropic-sdk-go/v2">anthropic</a>.<a href="https://pkg.go.dev/github.com/anthropics/anthropic-sdk-go/v2#BetaGoogleManagedProjectCMEKRegionNotConfigured">BetaGoogleManagedProjectCMEKRegionNotConfigured</a>
- <a href="https://pkg.go.dev/github.com/anthropics/anthropic-sdk-go/v2">anthropic</a>.<a href="https://pkg.go.dev/github.com/anthropics/anthropic-sdk-go/v2#BetaGoogleManagedProjectCMEKRegionPending">BetaGoogleManagedProjectCMEKRegionPending</a>
- <a href="https://pkg.go.dev/github.com/anthropics/anthropic-sdk-go/v2">anthropic</a>.<a href="https://pkg.go.dev/github.com/anthropics/anthropic-sdk-go/v2#BetaGoogleManagedProjectCMEKRegionStatusUnion">BetaGoogleManagedProjectCMEKRegionStatusUnion</a>
- <a href="https://pkg.go.dev/github.com/anthropics/anthropic-sdk-go/v2">anthropic</a>.<a href="https://pkg.go.dev/github.com/anthropics/anthropic-sdk-go/v2#BetaGoogleManagedProjectCMEKRegionSuspended">BetaGoogleManagedProjectCMEKRegionSuspended</a>
- <a href="https://pkg.go.dev/github.com/anthropics/anthropic-sdk-go/v2">anthropic</a>.<a href="https://pkg.go.dev/github.com/anthropics/anthropic-sdk-go/v2#BetaGoogleManagedProjectDataControls">BetaGoogleManagedProjectDataControls</a>
- <a href="https://pkg.go.dev/github.com/anthropics/anthropic-sdk-go/v2">anthropic</a>.<a href="https://pkg.go.dev/github.com/anthropics/anthropic-sdk-go/v2#BetaGoogleManagedProjectEffectiveBucket">BetaGoogleManagedProjectEffectiveBucket</a>
- <a href="https://pkg.go.dev/github.com/anthropics/anthropic-sdk-go/v2">anthropic</a>.<a href="https://pkg.go.dev/github.com/anthropics/anthropic-sdk-go/v2#BetaGoogleManagedProjectRetiredBucket">BetaGoogleManagedProjectRetiredBucket</a>
- <a href="https://pkg.go.dev/github.com/anthropics/anthropic-sdk-go/v2">anthropic</a>.<a href="https://pkg.go.dev/github.com/anthropics/anthropic-sdk-go/v2#BetaGoogleManagedProjectRetiredKey">BetaGoogleManagedProjectRetiredKey</a>
- <a href="https://pkg.go.dev/github.com/anthropics/anthropic-sdk-go/v2">anthropic</a>.<a href="https://pkg.go.dev/github.com/anthropics/anthropic-sdk-go/v2#BetaGoogleManagedProjectStorageBucket">BetaGoogleManagedProjectStorageBucket</a>
- <a href="https://pkg.go.dev/github.com/anthropics/anthropic-sdk-go/v2">anthropic</a>.<a href="https://pkg.go.dev/github.com/anthropics/anthropic-sdk-go/v2#BetaGoogleManagedProjectStorageControlUnion">BetaGoogleManagedProjectStorageControlUnion</a>
- <a href="https://pkg.go.dev/github.com/anthropics/anthropic-sdk-go/v2">anthropic</a>.<a href="https://pkg.go.dev/github.com/anthropics/anthropic-sdk-go/v2#BetaGoogleManagedProjectStorageDisabled">BetaGoogleManagedProjectStorageDisabled</a>
- <a href="https://pkg.go.dev/github.com/anthropics/anthropic-sdk-go/v2">anthropic</a>.<a href="https://pkg.go.dev/github.com/anthropics/anthropic-sdk-go/v2#BetaGoogleManagedProjectStorageEnabled">BetaGoogleManagedProjectStorageEnabled</a>
- <a href="https://pkg.go.dev/github.com/anthropics/anthropic-sdk-go/v2">anthropic</a>.<a href="https://pkg.go.dev/github.com/anthropics/anthropic-sdk-go/v2#BetaGoogleManagedProjectStorageFailedCheck">BetaGoogleManagedProjectStorageFailedCheck</a>
- <a href="https://pkg.go.dev/github.com/anthropics/anthropic-sdk-go/v2">anthropic</a>.<a href="https://pkg.go.dev/github.com/anthropics/anthropic-sdk-go/v2#BetaGoogleManagedProjectStorageRegionActive">BetaGoogleManagedProjectStorageRegionActive</a>
- <a href="https://pkg.go.dev/github.com/anthropics/anthropic-sdk-go/v2">anthropic</a>.<a href="https://pkg.go.dev/github.com/anthropics/anthropic-sdk-go/v2#BetaGoogleManagedProjectStorageRegionFailed">BetaGoogleManagedProjectStorageRegionFailed</a>
- <a href="https://pkg.go.dev/github.com/anthropics/anthropic-sdk-go/v2">anthropic</a>.<a href="https://pkg.go.dev/github.com/anthropics/anthropic-sdk-go/v2#BetaGoogleManagedProjectStorageRegionNotConfigured">BetaGoogleManagedProjectStorageRegionNotConfigured</a>
- <a href="https://pkg.go.dev/github.com/anthropics/anthropic-sdk-go/v2">anthropic</a>.<a href="https://pkg.go.dev/github.com/anthropics/anthropic-sdk-go/v2#BetaGoogleManagedProjectStorageRegionPending">BetaGoogleManagedProjectStorageRegionPending</a>
- <a href="https://pkg.go.dev/github.com/anthropics/anthropic-sdk-go/v2">anthropic</a>.<a href="https://pkg.go.dev/github.com/anthropics/anthropic-sdk-go/v2#BetaGoogleManagedProjectStorageRegionStatusUnion">BetaGoogleManagedProjectStorageRegionStatusUnion</a>
- <a href="https://pkg.go.dev/github.com/anthropics/anthropic-sdk-go/v2">anthropic</a>.<a href="https://pkg.go.dev/github.com/anthropics/anthropic-sdk-go/v2#BetaGoogleManagedProjectStorageRegionSuspended">BetaGoogleManagedProjectStorageRegionSuspended</a>

Methods:

- <code title="get /v1/organizations/providers/google/projects/{project_number}/data_controls">client.Beta.Organization.Providers.Google.Projects.DataControls.<a href="https://pkg.go.dev/github.com/anthropics/anthropic-sdk-go/v2#BetaOrganizationProviderGoogleProjectDataControlService.Get">Get</a>(ctx <a href="https://pkg.go.dev/context">context</a>.<a href="https://pkg.go.dev/context#Context">Context</a>, projectNumber <a href="https://pkg.go.dev/builtin#string">string</a>, query <a href="https://pkg.go.dev/github.com/anthropics/anthropic-sdk-go/v2">anthropic</a>.<a href="https://pkg.go.dev/github.com/anthropics/anthropic-sdk-go/v2#BetaOrganizationProviderGoogleProjectDataControlGetParams">BetaOrganizationProviderGoogleProjectDataControlGetParams</a>) (\*<a href="https://pkg.go.dev/github.com/anthropics/anthropic-sdk-go/v2">anthropic</a>.<a href="https://pkg.go.dev/github.com/anthropics/anthropic-sdk-go/v2#BetaGoogleManagedProjectDataControls">BetaGoogleManagedProjectDataControls</a>, <a href="https://pkg.go.dev/builtin#error">error</a>)</code>
- <code title="post /v1/organizations/providers/google/projects/{project_number}/data_controls">client.Beta.Organization.Providers.Google.Projects.DataControls.<a href="https://pkg.go.dev/github.com/anthropics/anthropic-sdk-go/v2#BetaOrganizationProviderGoogleProjectDataControlService.Update">Update</a>(ctx <a href="https://pkg.go.dev/context">context</a>.<a href="https://pkg.go.dev/context#Context">Context</a>, projectNumber <a href="https://pkg.go.dev/builtin#string">string</a>, params <a href="https://pkg.go.dev/github.com/anthropics/anthropic-sdk-go/v2">anthropic</a>.<a href="https://pkg.go.dev/github.com/anthropics/anthropic-sdk-go/v2#BetaOrganizationProviderGoogleProjectDataControlUpdateParams">BetaOrganizationProviderGoogleProjectDataControlUpdateParams</a>) (\*<a href="https://pkg.go.dev/github.com/anthropics/anthropic-sdk-go/v2">anthropic</a>.<a href="https://pkg.go.dev/github.com/anthropics/anthropic-sdk-go/v2#BetaGoogleManagedProjectDataControls">BetaGoogleManagedProjectDataControls</a>, <a href="https://pkg.go.dev/builtin#error">error</a>)</code>
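
Judging by the type names, `BetaGoogleManagedProjectCMEKRegionStatusUnion` appears to resolve to one of five variants: active, failed, not configured, pending, or suspended. A sketch of branching on the variant with a type switch, assuming that membership and assuming the variant is available as an `any` value. The empty structs and `needsAttention` are hypothetical stand-ins.

```go
package main

import "fmt"

// Hypothetical stand-ins for the BetaGoogleManagedProjectCMEKRegion* types.
type (
	regionActive        struct{}
	regionFailed        struct{}
	regionNotConfigured struct{}
	regionPending       struct{}
	regionSuspended     struct{}
)

// needsAttention (hypothetical helper) flags failed and suspended regions.
// Which variants count as a problem is an illustrative policy choice.
func needsAttention(variant any) (bool, error) {
	switch variant.(type) {
	case regionFailed, regionSuspended:
		return true, nil
	case regionActive, regionPending, regionNotConfigured:
		return false, nil
	default:
		// Report unrecognized variants rather than guessing.
		return false, fmt.Errorf("unknown region status %T", variant)
	}
}
```

The `BetaGoogleManagedProjectStorageRegion*` types use the same five suffixes, so the same shape should carry over.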

### Users

Response Types:

- <a href="https://pkg.go.dev/github.com/anthropics/anthropic-sdk-go/v2">anthropic</a>.<a href="https://pkg.go.dev/github.com/anthropics/anthropic-sdk-go/v2#BetaCannotSignOutManagedMemberErrorDetails">BetaCannotSignOutManagedMemberErrorDetails</a>
- <a href="https://pkg.go.dev/github.com/anthropics/anthropic-sdk-go/v2">anthropic</a>.<a href="https://pkg.go.dev/github.com/anthropics/anthropic-sdk-go/v2#BetaCannotSignOutMembershipAdminErrorDetails">BetaCannotSignOutMembershipAdminErrorDetails</a>
- <a href="https://pkg.go.dev/github.com/anthropics/anthropic-sdk-go/v2">anthropic</a>.<a href="https://pkg.go.dev/github.com/anthropics/anthropic-sdk-go/v2#BetaCannotSignOutOwnerErrorDetails">BetaCannotSignOutOwnerErrorDetails</a>
- <a href="https://pkg.go.dev/github.com/anthropics/anthropic-sdk-go/v2">anthropic</a>.<a href="https://pkg.go.dev/github.com/anthropics/anthropic-sdk-go/v2#BetaCannotSignOutPrimaryOwnerErrorDetails">BetaCannotSignOutPrimaryOwnerErrorDetails</a>
- <a href="https://pkg.go.dev/github.com/anthropics/anthropic-sdk-go/v2">anthropic</a>.<a href="https://pkg.go.dev/github.com/anthropics/anthropic-sdk-go/v2#BetaCannotSignOutPrivilegedMemberErrorDetails">BetaCannotSignOutPrivilegedMemberErrorDetails</a>
- <a href="https://pkg.go.dev/github.com/anthropics/anthropic-sdk-go/v2">anthropic</a>.<a href="https://pkg.go.dev/github.com/anthropics/anthropic-sdk-go/v2#BetaCannotSignOutSelfErrorDetails">BetaCannotSignOutSelfErrorDetails</a>
- <a href="https://pkg.go.dev/github.com/anthropics/anthropic-sdk-go/v2">anthropic</a>.<a href="https://pkg.go.dev/github.com/anthropics/anthropic-sdk-go/v2#BetaOrganizationUser">BetaOrganizationUser</a>
- <a href="https://pkg.go.dev/github.com/anthropics/anthropic-sdk-go/v2">anthropic</a>.<a href="https://pkg.go.dev/github.com/anthropics/anthropic-sdk-go/v2#BetaOrganizationUserRemoveResponse">BetaOrganizationUserRemoveResponse</a>

Methods:

- <code title="get /v1/organizations/users/{user_id}">client.Beta.Organization.Users.<a href="https://pkg.go.dev/github.com/anthropics/anthropic-sdk-go/v2#BetaOrganizationUserService.Get">Get</a>(ctx <a href="https://pkg.go.dev/context">context</a>.<a href="https://pkg.go.dev/context#Context">Context</a>, userID <a href="https://pkg.go.dev/builtin#string">string</a>) (\*<a href="https://pkg.go.dev/github.com/anthropics/anthropic-sdk-go/v2">anthropic</a>.<a href="https://pkg.go.dev/github.com/anthropics/anthropic-sdk-go/v2#BetaOrganizationUser">BetaOrganizationUser</a>, <a href="https://pkg.go.dev/builtin#error">error</a>)</code>
- <code title="post /v1/organizations/users/{user_id}">client.Beta.Organization.Users.<a href="https://pkg.go.dev/github.com/anthropics/anthropic-sdk-go/v2#BetaOrganizationUserService.Update">Update</a>(ctx <a href="https://pkg.go.dev/context">context</a>.<a href="https://pkg.go.dev/context#Context">Context</a>, userID <a href="https://pkg.go.dev/builtin#string">string</a>, body <a href="https://pkg.go.dev/github.com/anthropics/anthropic-sdk-go/v2">anthropic</a>.<a href="https://pkg.go.dev/github.com/anthropics/anthropic-sdk-go/v2#BetaOrganizationUserUpdateParams">BetaOrganizationUserUpdateParams</a>) (\*<a href="https://pkg.go.dev/github.com/anthropics/anthropic-sdk-go/v2">anthropic</a>.<a href="https://pkg.go.dev/github.com/anthropics/anthropic-sdk-go/v2#BetaOrganizationUser">BetaOrganizationUser</a>, <a href="https://pkg.go.dev/builtin#error">error</a>)</code>
- <code title="get /v1/organizations/users">client.Beta.Organization.Users.<a href="https://pkg.go.dev/github.com/anthropics/anthropic-sdk-go/v2#BetaOrganizationUserService.List">List</a>(ctx <a href="https://pkg.go.dev/context">context</a>.<a href="https://pkg.go.dev/context#Context">Context</a>, query <a href="https://pkg.go.dev/github.com/anthropics/anthropic-sdk-go/v2">anthropic</a>.<a href="https://pkg.go.dev/github.com/anthropics/anthropic-sdk-go/v2#BetaOrganizationUserListParams">BetaOrganizationUserListParams</a>) (\*<a href="https://pkg.go.dev/github.com/anthropics/anthropic-sdk-go/v2/packages/pagination">pagination</a>.<a href="https://pkg.go.dev/github.com/anthropics/anthropic-sdk-go/v2/packages/pagination#Page">Page</a>[<a href="https://pkg.go.dev/github.com/anthropics/anthropic-sdk-go/v2">anthropic</a>.<a href="https://pkg.go.dev/github.com/anthropics/anthropic-sdk-go/v2#BetaOrganizationUser">BetaOrganizationUser</a>], <a href="https://pkg.go.dev/builtin#error">error</a>)</code>
- <code title="delete /v1/organizations/users/{user_id}">client.Beta.Organization.Users.<a href="https://pkg.go.dev/github.com/anthropics/anthropic-sdk-go/v2#BetaOrganizationUserService.Remove">Remove</a>(ctx <a href="https://pkg.go.dev/context">context</a>.<a href="https://pkg.go.dev/context#Context">Context</a>, userID <a href="https://pkg.go.dev/builtin#string">string</a>) (\*<a href="https://pkg.go.dev/github.com/anthropics/anthropic-sdk-go/v2">anthropic</a>.<a href="https://pkg.go.dev/github.com/anthropics/anthropic-sdk-go/v2#BetaOrganizationUserRemoveResponse">BetaOrganizationUserRemoveResponse</a>, <a href="https://pkg.go.dev/builtin#error">error</a>)</code>
- <code title="post /v1/organizations/users/{user_id}/sign_out">client.Beta.Organization.Users.<a href="https://pkg.go.dev/github.com/anthropics/anthropic-sdk-go/v2#BetaOrganizationUserService.SignOut">SignOut</a>(ctx <a href="https://pkg.go.dev/context">context</a>.<a href="https://pkg.go.dev/context#Context">Context</a>, userID <a href="https://pkg.go.dev/builtin#string">string</a>, body <a href="https://pkg.go.dev/github.com/anthropics/anthropic-sdk-go/v2">anthropic</a>.<a href="https://pkg.go.dev/github.com/anthropics/anthropic-sdk-go/v2#BetaOrganizationUserSignOutParams">BetaOrganizationUserSignOutParams</a>) (\*<a href="https://pkg.go.dev/github.com/anthropics/anthropic-sdk-go/v2">anthropic</a>.<a href="https://pkg.go.dev/github.com/anthropics/anthropic-sdk-go/v2#BetaOrganizationUser">BetaOrganizationUser</a>, <a href="https://pkg.go.dev/builtin#error">error</a>)</code>

### Workspaces

Params Types:

- <a href="https://pkg.go.dev/github.com/anthropics/anthropic-sdk-go/v2">anthropic</a>.<a href="https://pkg.go.dev/github.com/anthropics/anthropic-sdk-go/v2#BetaAllowedInferenceGeo">BetaAllowedInferenceGeo</a>
- <a href="https://pkg.go.dev/github.com/anthropics/anthropic-sdk-go/v2">anthropic</a>.<a href="https://pkg.go.dev/github.com/anthropics/anthropic-sdk-go/v2#BetaAnthropicHumanReviewParam">BetaAnthropicHumanReviewParam</a>
- <a href="https://pkg.go.dev/github.com/anthropics/anthropic-sdk-go/v2">anthropic</a>.<a href="https://pkg.go.dev/github.com/anthropics/anthropic-sdk-go/v2#BetaDataResidencyCreateConfigParam">BetaDataResidencyCreateConfigParam</a>
- <a href="https://pkg.go.dev/github.com/anthropics/anthropic-sdk-go/v2">anthropic</a>.<a href="https://pkg.go.dev/github.com/anthropics/anthropic-sdk-go/v2#BetaDataResidencyUpdateConfigParam">BetaDataResidencyUpdateConfigParam</a>
- <a href="https://pkg.go.dev/github.com/anthropics/anthropic-sdk-go/v2">anthropic</a>.<a href="https://pkg.go.dev/github.com/anthropics/anthropic-sdk-go/v2#BetaExternalStorageMemberParam">BetaExternalStorageMemberParam</a>
- <a href="https://pkg.go.dev/github.com/anthropics/anthropic-sdk-go/v2">anthropic</a>.<a href="https://pkg.go.dev/github.com/anthropics/anthropic-sdk-go/v2#BetaInferenceDataPrivacyCreateParam">BetaInferenceDataPrivacyCreateParam</a>
- <a href="https://pkg.go.dev/github.com/anthropics/anthropic-sdk-go/v2">anthropic</a>.<a href="https://pkg.go.dev/github.com/anthropics/anthropic-sdk-go/v2#BetaInferenceDataPrivacyUpdateParam">BetaInferenceDataPrivacyUpdateParam</a>
- <a href="https://pkg.go.dev/github.com/anthropics/anthropic-sdk-go/v2">anthropic</a>.<a href="https://pkg.go.dev/github.com/anthropics/anthropic-sdk-go/v2#BetaInternalStorageParam">BetaInternalStorageParam</a>
- <a href="https://pkg.go.dev/github.com/anthropics/anthropic-sdk-go/v2">anthropic</a>.<a href="https://pkg.go.dev/github.com/anthropics/anthropic-sdk-go/v2#BetaNoBillingWorkspaceRole">BetaNoBillingWorkspaceRole</a>
- <a href="https://pkg.go.dev/github.com/anthropics/anthropic-sdk-go/v2">anthropic</a>.<a href="https://pkg.go.dev/github.com/anthropics/anthropic-sdk-go/v2#BetaNoStorageParam">BetaNoStorageParam</a>
- <a href="https://pkg.go.dev/github.com/anthropics/anthropic-sdk-go/v2">anthropic</a>.<a href="https://pkg.go.dev/github.com/anthropics/anthropic-sdk-go/v2#BetaStorageMemberParamUnion">BetaStorageMemberParamUnion</a>
- <a href="https://pkg.go.dev/github.com/anthropics/anthropic-sdk-go/v2">anthropic</a>.<a href="https://pkg.go.dev/github.com/anthropics/anthropic-sdk-go/v2#BetaWorkspaceRole">BetaWorkspaceRole</a>

Response Types:

- <a href="https://pkg.go.dev/github.com/anthropics/anthropic-sdk-go/v2">anthropic</a>.<a href="https://pkg.go.dev/github.com/anthropics/anthropic-sdk-go/v2#BetaAllowedInferenceGeo">BetaAllowedInferenceGeo</a>
- <a href="https://pkg.go.dev/github.com/anthropics/anthropic-sdk-go/v2">anthropic</a>.<a href="https://pkg.go.dev/github.com/anthropics/anthropic-sdk-go/v2#BetaAnthropicHumanReview">BetaAnthropicHumanReview</a>
- <a href="https://pkg.go.dev/github.com/anthropics/anthropic-sdk-go/v2">anthropic</a>.<a href="https://pkg.go.dev/github.com/anthropics/anthropic-sdk-go/v2#BetaDataResidency">BetaDataResidency</a>
- <a href="https://pkg.go.dev/github.com/anthropics/anthropic-sdk-go/v2">anthropic</a>.<a href="https://pkg.go.dev/github.com/anthropics/anthropic-sdk-go/v2#BetaExternalStorageMember">BetaExternalStorageMember</a>
- <a href="https://pkg.go.dev/github.com/anthropics/anthropic-sdk-go/v2">anthropic</a>.<a href="https://pkg.go.dev/github.com/anthropics/anthropic-sdk-go/v2#BetaHumanReviewOnWithExternalStorageErrorDetails">BetaHumanReviewOnWithExternalStorageErrorDetails</a>
- <a href="https://pkg.go.dev/github.com/anthropics/anthropic-sdk-go/v2">anthropic</a>.<a href="https://pkg.go.dev/github.com/anthropics/anthropic-sdk-go/v2#BetaInferenceDataPrivacy">BetaInferenceDataPrivacy</a>
- <a href="https://pkg.go.dev/github.com/anthropics/anthropic-sdk-go/v2">anthropic</a>.<a href="https://pkg.go.dev/github.com/anthropics/anthropic-sdk-go/v2#BetaInternalStorage">BetaInternalStorage</a>
- <a href="https://pkg.go.dev/github.com/anthropics/anthropic-sdk-go/v2">anthropic</a>.<a href="https://pkg.go.dev/github.com/anthropics/anthropic-sdk-go/v2#BetaNoStorage">BetaNoStorage</a>
- <a href="https://pkg.go.dev/github.com/anthropics/anthropic-sdk-go/v2">anthropic</a>.<a href="https://pkg.go.dev/github.com/anthropics/anthropic-sdk-go/v2#BetaStorageMemberUnion">BetaStorageMemberUnion</a>
- <a href="https://pkg.go.dev/github.com/anthropics/anthropic-sdk-go/v2">anthropic</a>.<a href="https://pkg.go.dev/github.com/anthropics/anthropic-sdk-go/v2#BetaTranscriptsStorageRequiredErrorDetails">BetaTranscriptsStorageRequiredErrorDetails</a>
- <a href="https://pkg.go.dev/github.com/anthropics/anthropic-sdk-go/v2">anthropic</a>.<a href="https://pkg.go.dev/github.com/anthropics/anthropic-sdk-go/v2#BetaWorkspace">BetaWorkspace</a>
- <a href="https://pkg.go.dev/github.com/anthropics/anthropic-sdk-go/v2">anthropic</a>.<a href="https://pkg.go.dev/github.com/anthropics/anthropic-sdk-go/v2#BetaWorkspaceChangedConcurrentlyErrorDetails">BetaWorkspaceChangedConcurrentlyErrorDetails</a>
- <a href="https://pkg.go.dev/github.com/anthropics/anthropic-sdk-go/v2">anthropic</a>.<a href="https://pkg.go.dev/github.com/anthropics/anthropic-sdk-go/v2#BetaWorkspaceChangedConcurrentlyField">BetaWorkspaceChangedConcurrentlyField</a>
- <a href="https://pkg.go.dev/github.com/anthropics/anthropic-sdk-go/v2">anthropic</a>.<a href="https://pkg.go.dev/github.com/anthropics/anthropic-sdk-go/v2#BetaWorkspaceMember">BetaWorkspaceMember</a>
- <a href="https://pkg.go.dev/github.com/anthropics/anthropic-sdk-go/v2">anthropic</a>.<a href="https://pkg.go.dev/github.com/anthropics/anthropic-sdk-go/v2#BetaWorkspaceRole">BetaWorkspaceRole</a>

Methods:

- <code title="post /v1/organizations/workspaces">client.Beta.Organization.Workspaces.<a href="https://pkg.go.dev/github.com/anthropics/anthropic-sdk-go/v2#BetaOrganizationWorkspaceService.New">New</a>(ctx <a href="https://pkg.go.dev/context">context</a>.<a href="https://pkg.go.dev/context#Context">Context</a>, params <a href="https://pkg.go.dev/github.com/anthropics/anthropic-sdk-go/v2">anthropic</a>.<a href="https://pkg.go.dev/github.com/anthropics/anthropic-sdk-go/v2#BetaOrganizationWorkspaceNewParams">BetaOrganizationWorkspaceNewParams</a>) (\*<a href="https://pkg.go.dev/github.com/anthropics/anthropic-sdk-go/v2">anthropic</a>.<a href="https://pkg.go.dev/github.com/anthropics/anthropic-sdk-go/v2#BetaWorkspace">BetaWorkspace</a>, <a href="https://pkg.go.dev/builtin#error">error</a>)</code>
- <code title="get /v1/organizations/workspaces/{workspace_id}">client.Beta.Organization.Workspaces.<a href="https://pkg.go.dev/github.com/anthropics/anthropic-sdk-go/v2#BetaOrganizationWorkspaceService.Get">Get</a>(ctx <a href="https://pkg.go.dev/context">context</a>.<a href="https://pkg.go.dev/context#Context">Context</a>, workspaceID <a href="https://pkg.go.dev/builtin#string">string</a>, query <a href="https://pkg.go.dev/github.com/anthropics/anthropic-sdk-go/v2">anthropic</a>.<a href="https://pkg.go.dev/github.com/anthropics/anthropic-sdk-go/v2#BetaOrganizationWorkspaceGetParams">BetaOrganizationWorkspaceGetParams</a>) (\*<a href="https://pkg.go.dev/github.com/anthropics/anthropic-sdk-go/v2">anthropic</a>.<a href="https://pkg.go.dev/github.com/anthropics/anthropic-sdk-go/v2#BetaWorkspace">BetaWorkspace</a>, <a href="https://pkg.go.dev/builtin#error">error</a>)</code>
- <code title="post /v1/organizations/workspaces/{workspace_id}">client.Beta.Organization.Workspaces.<a href="https://pkg.go.dev/github.com/anthropics/anthropic-sdk-go/v2#BetaOrganizationWorkspaceService.Update">Update</a>(ctx <a href="https://pkg.go.dev/context">context</a>.<a href="https://pkg.go.dev/context#Context">Context</a>, workspaceID <a href="https://pkg.go.dev/builtin#string">string</a>, params <a href="https://pkg.go.dev/github.com/anthropics/anthropic-sdk-go/v2">anthropic</a>.<a href="https://pkg.go.dev/github.com/anthropics/anthropic-sdk-go/v2#BetaOrganizationWorkspaceUpdateParams">BetaOrganizationWorkspaceUpdateParams</a>) (\*<a href="https://pkg.go.dev/github.com/anthropics/anthropic-sdk-go/v2">anthropic</a>.<a href="https://pkg.go.dev/github.com/anthropics/anthropic-sdk-go/v2#BetaWorkspace">BetaWorkspace</a>, <a href="https://pkg.go.dev/builtin#error">error</a>)</code>
- <code title="get /v1/organizations/workspaces">client.Beta.Organization.Workspaces.<a href="https://pkg.go.dev/github.com/anthropics/anthropic-sdk-go/v2#BetaOrganizationWorkspaceService.List">List</a>(ctx <a href="https://pkg.go.dev/context">context</a>.<a href="https://pkg.go.dev/context#Context">Context</a>, params <a href="https://pkg.go.dev/github.com/anthropics/anthropic-sdk-go/v2">anthropic</a>.<a href="https://pkg.go.dev/github.com/anthropics/anthropic-sdk-go/v2#BetaOrganizationWorkspaceListParams">BetaOrganizationWorkspaceListParams</a>) (\*<a href="https://pkg.go.dev/github.com/anthropics/anthropic-sdk-go/v2/packages/pagination">pagination</a>.<a href="https://pkg.go.dev/github.com/anthropics/anthropic-sdk-go/v2/packages/pagination#Page">Page</a>[<a href="https://pkg.go.dev/github.com/anthropics/anthropic-sdk-go/v2">anthropic</a>.<a href="https://pkg.go.dev/github.com/anthropics/anthropic-sdk-go/v2#BetaWorkspace">BetaWorkspace</a>], <a href="https://pkg.go.dev/builtin#error">error</a>)</code>
- <code title="post /v1/organizations/workspaces/{workspace_id}/archive">client.Beta.Organization.Workspaces.<a href="https://pkg.go.dev/github.com/anthropics/anthropic-sdk-go/v2#BetaOrganizationWorkspaceService.Archive">Archive</a>(ctx <a href="https://pkg.go.dev/context">context</a>.<a href="https://pkg.go.dev/context#Context">Context</a>, workspaceID <a href="https://pkg.go.dev/builtin#string">string</a>, body <a href="https://pkg.go.dev/github.com/anthropics/anthropic-sdk-go/v2">anthropic</a>.<a href="https://pkg.go.dev/github.com/anthropics/anthropic-sdk-go/v2#BetaOrganizationWorkspaceArchiveParams">BetaOrganizationWorkspaceArchiveParams</a>) (\*<a href="https://pkg.go.dev/github.com/anthropics/anthropic-sdk-go/v2">anthropic</a>.<a href="https://pkg.go.dev/github.com/anthropics/anthropic-sdk-go/v2#BetaWorkspace">BetaWorkspace</a>, <a href="https://pkg.go.dev/builtin#error">error</a>)</code>

#### RateLimits

Params Types:

- <a href="https://pkg.go.dev/github.com/anthropics/anthropic-sdk-go/v2">anthropic</a>.<a href="https://pkg.go.dev/github.com/anthropics/anthropic-sdk-go/v2#BetaWorkspaceRateLimitType">BetaWorkspaceRateLimitType</a>
- <a href="https://pkg.go.dev/github.com/anthropics/anthropic-sdk-go/v2">anthropic</a>.<a href="https://pkg.go.dev/github.com/anthropics/anthropic-sdk-go/v2#BetaWorkspaceRateLimitUpdateValueParam">BetaWorkspaceRateLimitUpdateValueParam</a>

Response Types:

- <a href="https://pkg.go.dev/github.com/anthropics/anthropic-sdk-go/v2">anthropic</a>.<a href="https://pkg.go.dev/github.com/anthropics/anthropic-sdk-go/v2#BetaWorkspaceRateLimit">BetaWorkspaceRateLimit</a>
- <a href="https://pkg.go.dev/github.com/anthropics/anthropic-sdk-go/v2">anthropic</a>.<a href="https://pkg.go.dev/github.com/anthropics/anthropic-sdk-go/v2#BetaWorkspaceRateLimitOrganizationSource">BetaWorkspaceRateLimitOrganizationSource</a>
- <a href="https://pkg.go.dev/github.com/anthropics/anthropic-sdk-go/v2">anthropic</a>.<a href="https://pkg.go.dev/github.com/anthropics/anthropic-sdk-go/v2#BetaWorkspaceRateLimitValue">BetaWorkspaceRateLimitValue</a>
- <a href="https://pkg.go.dev/github.com/anthropics/anthropic-sdk-go/v2">anthropic</a>.<a href="https://pkg.go.dev/github.com/anthropics/anthropic-sdk-go/v2#BetaWorkspaceRateLimitWorkspaceSource">BetaWorkspaceRateLimitWorkspaceSource</a>

Methods:

- <code title="post /v1/organizations/workspaces/{workspace_id}/rate_limits/{rate_limit_id}">client.Beta.Organization.Workspaces.RateLimits.<a href="https://pkg.go.dev/github.com/anthropics/anthropic-sdk-go/v2#BetaOrganizationWorkspaceRateLimitService.Update">Update</a>(ctx <a href="https://pkg.go.dev/context">context</a>.<a href="https://pkg.go.dev/context#Context">Context</a>, rateLimitID <a href="https://pkg.go.dev/builtin#string">string</a>, params <a href="https://pkg.go.dev/github.com/anthropics/anthropic-sdk-go/v2">anthropic</a>.<a href="https://pkg.go.dev/github.com/anthropics/anthropic-sdk-go/v2#BetaOrganizationWorkspaceRateLimitUpdateParams">BetaOrganizationWorkspaceRateLimitUpdateParams</a>) (\*<a href="https://pkg.go.dev/github.com/anthropics/anthropic-sdk-go/v2">anthropic</a>.<a href="https://pkg.go.dev/github.com/anthropics/anthropic-sdk-go/v2#BetaWorkspaceRateLimit">BetaWorkspaceRateLimit</a>, <a href="https://pkg.go.dev/builtin#error">error</a>)</code>
- <code title="get /v1/organizations/workspaces/{workspace_id}/rate_limits">client.Beta.Organization.Workspaces.RateLimits.<a href="https://pkg.go.dev/github.com/anthropics/anthropic-sdk-go/v2#BetaOrganizationWorkspaceRateLimitService.List">List</a>(ctx <a href="https://pkg.go.dev/context">context</a>.<a href="https://pkg.go.dev/context#Context">Context</a>, workspaceID <a href="https://pkg.go.dev/builtin#string">string</a>, query <a href="https://pkg.go.dev/github.com/anthropics/anthropic-sdk-go/v2">anthropic</a>.<a href="https://pkg.go.dev/github.com/anthropics/anthropic-sdk-go/v2#BetaOrganizationWorkspaceRateLimitListParams">BetaOrganizationWorkspaceRateLimitListParams</a>) (\*<a href="https://pkg.go.dev/github.com/anthropics/anthropic-sdk-go/v2/packages/pagination">pagination</a>.<a href="https://pkg.go.dev/github.com/anthropics/anthropic-sdk-go/v2/packages/pagination#PageCursor">PageCursor</a>[<a href="https://pkg.go.dev/github.com/anthropics/anthropic-sdk-go/v2">anthropic</a>.<a href="https://pkg.go.dev/github.com/anthropics/anthropic-sdk-go/v2#BetaWorkspaceRateLimit">BetaWorkspaceRateLimit</a>], <a href="https://pkg.go.dev/builtin#error">error</a>)</code>
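
The `Update` route has two path parameters, but its signature takes only `rateLimitID` positionally, so the workspace ID presumably travels in the params struct. The sketch below illustrates that split. `updateParams`, its `WorkspaceID` field, and both path helpers are hypothetical.

```go
package main

import (
	"errors"
	"fmt"
	"net/url"
)

// updateParams is a hypothetical stand-in for
// BetaOrganizationWorkspaceRateLimitUpdateParams; WorkspaceID is an assumed field.
type updateParams struct {
	WorkspaceID string
}

// listPath mirrors List, where the workspace ID is the positional argument.
func listPath(workspaceID string) string {
	return fmt.Sprintf("/v1/organizations/workspaces/%s/rate_limits", url.PathEscape(workspaceID))
}

// updatePath mirrors Update, where only the last path parameter is positional
// and the parent workspace ID is read from the params struct.
func updatePath(rateLimitID string, params updateParams) (string, error) {
	if params.WorkspaceID == "" || rateLimitID == "" {
		return "", errors.New("workspace ID and rate limit ID are both required")
	}
	return listPath(params.WorkspaceID) + "/" + url.PathEscape(rateLimitID), nil
}
```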

#### Members

Response Types:

- <a href="https://pkg.go.dev/github.com/anthropics/anthropic-sdk-go/v2">anthropic</a>.<a href="https://pkg.go.dev/github.com/anthropics/anthropic-sdk-go/v2#BetaOrganizationWorkspaceMemberRemoveResponse">BetaOrganizationWorkspaceMemberRemoveResponse</a>

Methods:

- <code title="get /v1/organizations/workspaces/{workspace_id}/members/{user_id}">client.Beta.Organization.Workspaces.Members.<a href="https://pkg.go.dev/github.com/anthropics/anthropic-sdk-go/v2#BetaOrganizationWorkspaceMemberService.Get">Get</a>(ctx <a href="https://pkg.go.dev/context">context</a>.<a href="https://pkg.go.dev/context#Context">Context</a>, userID <a href="https://pkg.go.dev/builtin#string">string</a>, query <a href="https://pkg.go.dev/github.com/anthropics/anthropic-sdk-go/v2">anthropic</a>.<a href="https://pkg.go.dev/github.com/anthropics/anthropic-sdk-go/v2#BetaOrganizationWorkspaceMemberGetParams">BetaOrganizationWorkspaceMemberGetParams</a>) (\*<a href="https://pkg.go.dev/github.com/anthropics/anthropic-sdk-go/v2">anthropic</a>.<a href="https://pkg.go.dev/github.com/anthropics/anthropic-sdk-go/v2#BetaWorkspaceMember">BetaWorkspaceMember</a>, <a href="https://pkg.go.dev/builtin#error">error</a>)</code>
- <code title="post /v1/organizations/workspaces/{workspace_id}/members/{user_id}">client.Beta.Organization.Workspaces.Members.<a href="https://pkg.go.dev/github.com/anthropics/anthropic-sdk-go/v2#BetaOrganizationWorkspaceMemberService.Update">Update</a>(ctx <a href="https://pkg.go.dev/context">context</a>.<a href="https://pkg.go.dev/context#Context">Context</a>, userID <a href="https://pkg.go.dev/builtin#string">string</a>, params <a href="https://pkg.go.dev/github.com/anthropics/anthropic-sdk-go/v2">anthropic</a>.<a href="https://pkg.go.dev/github.com/anthropics/anthropic-sdk-go/v2#BetaOrganizationWorkspaceMemberUpdateParams">BetaOrganizationWorkspaceMemberUpdateParams</a>) (\*<a href="https://pkg.go.dev/github.com/anthropics/anthropic-sdk-go/v2">anthropic</a>.<a href="https://pkg.go.dev/github.com/anthropics/anthropic-sdk-go/v2#BetaWorkspaceMember">BetaWorkspaceMember</a>, <a href="https://pkg.go.dev/builtin#error">error</a>)</code>
- <code title="get /v1/organizations/workspaces/{workspace_id}/members">client.Beta.Organization.Workspaces.Members.<a href="https://pkg.go.dev/github.com/anthropics/anthropic-sdk-go/v2#BetaOrganizationWorkspaceMemberService.List">List</a>(ctx <a href="https://pkg.go.dev/context">context</a>.<a href="https://pkg.go.dev/context#Context">Context</a>, workspaceID <a href="https://pkg.go.dev/builtin#string">string</a>, query <a href="https://pkg.go.dev/github.com/anthropics/anthropic-sdk-go/v2">anthropic</a>.<a href="https://pkg.go.dev/github.com/anthropics/anthropic-sdk-go/v2#BetaOrganizationWorkspaceMemberListParams">BetaOrganizationWorkspaceMemberListParams</a>) (\*<a href="https://pkg.go.dev/github.com/anthropics/anthropic-sdk-go/v2/packages/pagination">pagination</a>.<a href="https://pkg.go.dev/github.com/anthropics/anthropic-sdk-go/v2/packages/pagination#Page">Page</a>[<a href="https://pkg.go.dev/github.com/anthropics/anthropic-sdk-go/v2">anthropic</a>.<a href="https://pkg.go.dev/github.com/anthropics/anthropic-sdk-go/v2#BetaWorkspaceMember">BetaWorkspaceMember</a>], <a href="https://pkg.go.dev/builtin#error">error</a>)</code>
- <code title="post /v1/organizations/workspaces/{workspace_id}/members">client.Beta.Organization.Workspaces.Members.<a href="https://pkg.go.dev/github.com/anthropics/anthropic-sdk-go/v2#BetaOrganizationWorkspaceMemberService.Add">Add</a>(ctx <a href="https://pkg.go.dev/context">context</a>.<a href="https://pkg.go.dev/context#Context">Context</a>, workspaceID <a href="https://pkg.go.dev/builtin#string">string</a>, body <a href="https://pkg.go.dev/github.com/anthropics/anthropic-sdk-go/v2">anthropic</a>.<a href="https://pkg.go.dev/github.com/anthropics/anthropic-sdk-go/v2#BetaOrganizationWorkspaceMemberAddParams">BetaOrganizationWorkspaceMemberAddParams</a>) (\*<a href="https://pkg.go.dev/github.com/anthropics/anthropic-sdk-go/v2">anthropic</a>.<a href="https://pkg.go.dev/github.com/anthropics/anthropic-sdk-go/v2#BetaWorkspaceMember">BetaWorkspaceMember</a>, <a href="https://pkg.go.dev/builtin#error">error</a>)</code>
- <code title="delete /v1/organizations/workspaces/{workspace_id}/members/{user_id}">client.Beta.Organization.Workspaces.Members.<a href="https://pkg.go.dev/github.com/anthropics/anthropic-sdk-go/v2#BetaOrganizationWorkspaceMemberService.Remove">Remove</a>(ctx <a href="https://pkg.go.dev/context">context</a>.<a href="https://pkg.go.dev/context#Context">Context</a>, userID <a href="https://pkg.go.dev/builtin#string">string</a>, body <a href="https://pkg.go.dev/github.com/anthropics/anthropic-sdk-go/v2">anthropic</a>.<a href="https://pkg.go.dev/github.com/anthropics/anthropic-sdk-go/v2#BetaOrganizationWorkspaceMemberRemoveParams">BetaOrganizationWorkspaceMemberRemoveParams</a>) (\*<a href="https://pkg.go.dev/github.com/anthropics/anthropic-sdk-go/v2">anthropic</a>.<a href="https://pkg.go.dev/github.com/anthropics/anthropic-sdk-go/v2#BetaOrganizationWorkspaceMemberRemoveResponse">BetaOrganizationWorkspaceMemberRemoveResponse</a>, <a href="https://pkg.go.dev/builtin#error">error</a>)</code>

#### ServiceAccounts

Response Types:

- <a href="https://pkg.go.dev/github.com/anthropics/anthropic-sdk-go/v2">anthropic</a>.<a href="https://pkg.go.dev/github.com/anthropics/anthropic-sdk-go/v2#BetaOrganizationWorkspaceServiceAccountRemoveResponse">BetaOrganizationWorkspaceServiceAccountRemoveResponse</a>

Methods:

- <code title="get /v1/organizations/workspaces/{workspace_id}/service_accounts/{service_account_id}">client.Beta.Organization.Workspaces.ServiceAccounts.<a href="https://pkg.go.dev/github.com/anthropics/anthropic-sdk-go/v2#BetaOrganizationWorkspaceServiceAccountService.Get">Get</a>(ctx <a href="https://pkg.go.dev/context">context</a>.<a href="https://pkg.go.dev/context#Context">Context</a>, serviceAccountID <a href="https://pkg.go.dev/builtin#string">string</a>, params <a href="https://pkg.go.dev/github.com/anthropics/anthropic-sdk-go/v2">anthropic</a>.<a href="https://pkg.go.dev/github.com/anthropics/anthropic-sdk-go/v2#BetaOrganizationWorkspaceServiceAccountGetParams">BetaOrganizationWorkspaceServiceAccountGetParams</a>) (\*<a href="https://pkg.go.dev/github.com/anthropics/anthropic-sdk-go/v2">anthropic</a>.<a href="https://pkg.go.dev/github.com/anthropics/anthropic-sdk-go/v2#BetaServiceAccountWorkspaceMember">BetaServiceAccountWorkspaceMember</a>, <a href="https://pkg.go.dev/builtin#error">error</a>)</code>
- <code title="post /v1/organizations/workspaces/{workspace_id}/service_accounts/{service_account_id}">client.Beta.Organization.Workspaces.ServiceAccounts.<a href="https://pkg.go.dev/github.com/anthropics/anthropic-sdk-go/v2#BetaOrganizationWorkspaceServiceAccountService.Update">Update</a>(ctx <a href="https://pkg.go.dev/context">context</a>.<a href="https://pkg.go.dev/context#Context">Context</a>, serviceAccountID <a href="https://pkg.go.dev/builtin#string">string</a>, params <a href="https://pkg.go.dev/github.com/anthropics/anthropic-sdk-go/v2">anthropic</a>.<a href="https://pkg.go.dev/github.com/anthropics/anthropic-sdk-go/v2#BetaOrganizationWorkspaceServiceAccountUpdateParams">BetaOrganizationWorkspaceServiceAccountUpdateParams</a>) (\*<a href="https://pkg.go.dev/github.com/anthropics/anthropic-sdk-go/v2">anthropic</a>.<a href="https://pkg.go.dev/github.com/anthropics/anthropic-sdk-go/v2#BetaServiceAccountWorkspaceMember">BetaServiceAccountWorkspaceMember</a>, <a href="https://pkg.go.dev/builtin#error">error</a>)</code>
- <code title="get /v1/organizations/workspaces/{workspace_id}/service_accounts">client.Beta.Organization.Workspaces.ServiceAccounts.<a href="https://pkg.go.dev/github.com/anthropics/anthropic-sdk-go/v2#BetaOrganizationWorkspaceServiceAccountService.List">List</a>(ctx <a href="https://pkg.go.dev/context">context</a>.<a href="https://pkg.go.dev/context#Context">Context</a>, workspaceID <a href="https://pkg.go.dev/builtin#string">string</a>, params <a href="https://pkg.go.dev/github.com/anthropics/anthropic-sdk-go/v2">anthropic</a>.<a href="https://pkg.go.dev/github.com/anthropics/anthropic-sdk-go/v2#BetaOrganizationWorkspaceServiceAccountListParams">BetaOrganizationWorkspaceServiceAccountListParams</a>) (\*<a href="https://pkg.go.dev/github.com/anthropics/anthropic-sdk-go/v2/packages/pagination">pagination</a>.<a href="https://pkg.go.dev/github.com/anthropics/anthropic-sdk-go/v2/packages/pagination#PageCursor">PageCursor</a>[<a href="https://pkg.go.dev/github.com/anthropics/anthropic-sdk-go/v2">anthropic</a>.<a href="https://pkg.go.dev/github.com/anthropics/anthropic-sdk-go/v2#BetaServiceAccountWorkspaceMember">BetaServiceAccountWorkspaceMember</a>], <a href="https://pkg.go.dev/builtin#error">error</a>)</code>
- <code title="post /v1/organizations/workspaces/{workspace_id}/service_accounts">client.Beta.Organization.Workspaces.ServiceAccounts.<a href="https://pkg.go.dev/github.com/anthropics/anthropic-sdk-go/v2#BetaOrganizationWorkspaceServiceAccountService.Add">Add</a>(ctx <a href="https://pkg.go.dev/context">context</a>.<a href="https://pkg.go.dev/context#Context">Context</a>, workspaceID <a href="https://pkg.go.dev/builtin#string">string</a>, params <a href="https://pkg.go.dev/github.com/anthropics/anthropic-sdk-go/v2">anthropic</a>.<a href="https://pkg.go.dev/github.com/anthropics/anthropic-sdk-go/v2#BetaOrganizationWorkspaceServiceAccountAddParams">BetaOrganizationWorkspaceServiceAccountAddParams</a>) (\*<a href="https://pkg.go.dev/github.com/anthropics/anthropic-sdk-go/v2">anthropic</a>.<a href="https://pkg.go.dev/github.com/anthropics/anthropic-sdk-go/v2#BetaServiceAccountWorkspaceMember">BetaServiceAccountWorkspaceMember</a>, <a href="https://pkg.go.dev/builtin#error">error</a>)</code>
- <code title="delete /v1/organizations/workspaces/{workspace_id}/service_accounts/{service_account_id}">client.Beta.Organization.Workspaces.ServiceAccounts.<a href="https://pkg.go.dev/github.com/anthropics/anthropic-sdk-go/v2#BetaOrganizationWorkspaceServiceAccountService.Remove">Remove</a>(ctx <a href="https://pkg.go.dev/context">context</a>.<a href="https://pkg.go.dev/context#Context">Context</a>, serviceAccountID <a href="https://pkg.go.dev/builtin#string">string</a>, params <a href="https://pkg.go.dev/github.com/anthropics/anthropic-sdk-go/v2">anthropic</a>.<a href="https://pkg.go.dev/github.com/anthropics/anthropic-sdk-go/v2#BetaOrganizationWorkspaceServiceAccountRemoveParams">BetaOrganizationWorkspaceServiceAccountRemoveParams</a>) (\*<a href="https://pkg.go.dev/github.com/anthropics/anthropic-sdk-go/v2">anthropic</a>.<a href="https://pkg.go.dev/github.com/anthropics/anthropic-sdk-go/v2#BetaOrganizationWorkspaceServiceAccountRemoveResponse">BetaOrganizationWorkspaceServiceAccountRemoveResponse</a>, <a href="https://pkg.go.dev/builtin#error">error</a>)</code>
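
`List`, `Add`, and `Remove` are enough to reconcile a workspace against a desired set of service accounts. The sketch below covers only the planning step, assuming the service account IDs have already been extracted from the `List` results. `planSync` is a hypothetical helper, not an SDK function.

```go
package main

// planSync (hypothetical helper) compares the service account IDs currently
// in a workspace with the desired IDs. It returns the IDs to pass to Add and
// to Remove, preserving input order.
func planSync(current, desired []string) (toAdd, toRemove []string) {
	have := make(map[string]bool, len(current))
	for _, id := range current {
		have[id] = true
	}
	want := make(map[string]bool, len(desired))
	for _, id := range desired {
		// Checking want first skips duplicate entries in desired.
		if !want[id] && !have[id] {
			toAdd = append(toAdd, id)
		}
		want[id] = true
	}
	for _, id := range current {
		if !want[id] {
			toRemove = append(toRemove, id)
		}
	}
	return toAdd, toRemove
}
```

Computing the plan before issuing any requests lets a caller review the removals first.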

### RateLimits

Response Types:

- <a href="https://pkg.go.dev/github.com/anthropics/anthropic-sdk-go/v2">anthropic</a>.<a href="https://pkg.go.dev/github.com/anthropics/anthropic-sdk-go/v2#BetaOrganizationRateLimit">BetaOrganizationRateLimit</a>
- <a href="https://pkg.go.dev/github.com/anthropics/anthropic-sdk-go/v2">anthropic</a>.<a href="https://pkg.go.dev/github.com/anthropics/anthropic-sdk-go/v2#BetaOrganizationRateLimitBatchGroup">BetaOrganizationRateLimitBatchGroup</a>
- <a href="https://pkg.go.dev/github.com/anthropics/anthropic-sdk-go/v2">anthropic</a>.<a href="https://pkg.go.dev/github.com/anthropics/anthropic-sdk-go/v2#BetaOrganizationRateLimitFilesGroup">BetaOrganizationRateLimitFilesGroup</a>
- <a href="https://pkg.go.dev/github.com/anthropics/anthropic-sdk-go/v2">anthropic</a>.<a href="https://pkg.go.dev/github.com/anthropics/anthropic-sdk-go/v2#BetaOrganizationRateLimitModelGroup">BetaOrganizationRateLimitModelGroup</a>
- <a href="https://pkg.go.dev/github.com/anthropics/anthropic-sdk-go/v2">anthropic</a>.<a href="https://pkg.go.dev/github.com/anthropics/anthropic-sdk-go/v2#BetaOrganizationRateLimitSkillsGroup">BetaOrganizationRateLimitSkillsGroup</a>
- <a href="https://pkg.go.dev/github.com/anthropics/anthropic-sdk-go/v2">anthropic</a>.<a href="https://pkg.go.dev/github.com/anthropics/anthropic-sdk-go/v2#BetaOrganizationRateLimitTokenCountGroup">BetaOrganizationRateLimitTokenCountGroup</a>
- <a href="https://pkg.go.dev/github.com/anthropics/anthropic-sdk-go/v2">anthropic</a>.<a href="https://pkg.go.dev/github.com/anthropics/anthropic-sdk-go/v2#BetaOrganizationRateLimitValue">BetaOrganizationRateLimitValue</a>
- <a href="https://pkg.go.dev/github.com/anthropics/anthropic-sdk-go/v2">anthropic</a>.<a href="https://pkg.go.dev/github.com/anthropics/anthropic-sdk-go/v2#BetaOrganizationRateLimitWebSearchGroup">BetaOrganizationRateLimitWebSearchGroup</a>

Methods:

- <code title="get /v1/organizations/rate_limits">client.Beta.Organization.RateLimits.<a href="https://pkg.go.dev/github.com/anthropics/anthropic-sdk-go/v2#BetaOrganizationRateLimitService.List">List</a>(ctx <a href="https://pkg.go.dev/context">context</a>.<a href="https://pkg.go.dev/context#Context">Context</a>, query <a href="https://pkg.go.dev/github.com/anthropics/anthropic-sdk-go/v2">anthropic</a>.<a href="https://pkg.go.dev/github.com/anthropics/anthropic-sdk-go/v2#BetaOrganizationRateLimitListParams">BetaOrganizationRateLimitListParams</a>) (\*<a href="https://pkg.go.dev/github.com/anthropics/anthropic-sdk-go/v2/packages/pagination">pagination</a>.<a href="https://pkg.go.dev/github.com/anthropics/anthropic-sdk-go/v2/packages/pagination#PageCursor">PageCursor</a>[<a href="https://pkg.go.dev/github.com/anthropics/anthropic-sdk-go/v2">anthropic</a>.<a href="https://pkg.go.dev/github.com/anthropics/anthropic-sdk-go/v2#BetaOrganizationRateLimit">BetaOrganizationRateLimit</a>], <a href="https://pkg.go.dev/builtin#error">error</a>)</code>
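
This method returns a `pagination.PageCursor`, which suggests paging by an opaque token rather than by item ID. The following is a minimal sketch of a cursor loop, assuming the response body has `data` and `next_page` keys and that an empty or null cursor marks the last page. `cursorPage` and `collect` are hypothetical.

```go
package main

import "encoding/json"

// cursorPage is a hypothetical stand-in for pagination.PageCursor; both JSON
// keys are assumptions.
type cursorPage struct {
	Data     []json.RawMessage `json:"data"`
	NextPage string            `json:"next_page"`
}

// collect (hypothetical helper) follows cursors until none is returned.
// fetch receives "" for the first page and returns the raw response body.
func collect(fetch func(cursor string) ([]byte, error)) ([]json.RawMessage, error) {
	var items []json.RawMessage
	cursor := ""
	for {
		body, err := fetch(cursor)
		if err != nil {
			return nil, err
		}
		// A fresh value per page means a null next_page leaves NextPage empty.
		var p cursorPage
		if err := json.Unmarshal(body, &p); err != nil {
			return nil, err
		}
		items = append(items, p.Data...)
		if p.NextPage == "" {
			return items, nil
		}
		cursor = p.NextPage
	}
}
```

The loop passes the cursor back unchanged and never parses it.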

### ComplianceSettings

Params Types:

- <a href="https://pkg.go.dev/github.com/anthropics/anthropic-sdk-go/v2">anthropic</a>.<a href="https://pkg.go.dev/github.com/anthropics/anthropic-sdk-go/v2#BetaComplianceSettingsStateDisabledParam">BetaComplianceSettingsStateDisabledParam</a>
- <a href="https://pkg.go.dev/github.com/anthropics/anthropic-sdk-go/v2">anthropic</a>.<a href="https://pkg.go.dev/github.com/anthropics/anthropic-sdk-go/v2#BetaComplianceSettingsStateEnabledParam">BetaComplianceSettingsStateEnabledParam</a>
- <a href="https://pkg.go.dev/github.com/anthropics/anthropic-sdk-go/v2">anthropic</a>.<a href="https://pkg.go.dev/github.com/anthropics/anthropic-sdk-go/v2#BetaComplianceSettingsStateParamUnion">BetaComplianceSettingsStateParamUnion</a>

Response Types:

- <a href="https://pkg.go.dev/github.com/anthropics/anthropic-sdk-go/v2">anthropic</a>.<a href="https://pkg.go.dev/github.com/anthropics/anthropic-sdk-go/v2#BetaAccessTransparency">BetaAccessTransparency</a>
- <a href="https://pkg.go.dev/github.com/anthropics/anthropic-sdk-go/v2">anthropic</a>.<a href="https://pkg.go.dev/github.com/anthropics/anthropic-sdk-go/v2#BetaComplianceSettings">BetaComplianceSettings</a>
- <a href="https://pkg.go.dev/github.com/anthropics/anthropic-sdk-go/v2">anthropic</a>.<a href="https://pkg.go.dev/github.com/anthropics/anthropic-sdk-go/v2#BetaComplianceSettingsStateUnion">BetaComplianceSettingsStateUnion</a>
- <a href="https://pkg.go.dev/github.com/anthropics/anthropic-sdk-go/v2">anthropic</a>.<a href="https://pkg.go.dev/github.com/anthropics/anthropic-sdk-go/v2#BetaComplianceSettingsStateDisabled">BetaComplianceSettingsStateDisabled</a>
- <a href="https://pkg.go.dev/github.com/anthropics/anthropic-sdk-go/v2">anthropic</a>.<a href="https://pkg.go.dev/github.com/anthropics/anthropic-sdk-go/v2#BetaComplianceSettingsStateEnabled">BetaComplianceSettingsStateEnabled</a>

Methods:

- <code title="get /v1/organizations/compliance_settings">client.Beta.Organization.ComplianceSettings.<a href="https://pkg.go.dev/github.com/anthropics/anthropic-sdk-go/v2#BetaOrganizationComplianceSettingService.Get">Get</a>(ctx <a href="https://pkg.go.dev/context">context</a>.<a href="https://pkg.go.dev/context#Context">Context</a>, query <a href="https://pkg.go.dev/github.com/anthropics/anthropic-sdk-go/v2">anthropic</a>.<a href="https://pkg.go.dev/github.com/anthropics/anthropic-sdk-go/v2#BetaOrganizationComplianceSettingGetParams">BetaOrganizationComplianceSettingGetParams</a>) (\*<a href="https://pkg.go.dev/github.com/anthropics/anthropic-sdk-go/v2">anthropic</a>.<a href="https://pkg.go.dev/github.com/anthropics/anthropic-sdk-go/v2#BetaComplianceSettings">BetaComplianceSettings</a>, <a href="https://pkg.go.dev/builtin#error">error</a>)</code>
- <code title="post /v1/organizations/compliance_settings">client.Beta.Organization.ComplianceSettings.<a href="https://pkg.go.dev/github.com/anthropics/anthropic-sdk-go/v2#BetaOrganizationComplianceSettingService.Update">Update</a>(ctx <a href="https://pkg.go.dev/context">context</a>.<a href="https://pkg.go.dev/context#Context">Context</a>, params <a href="https://pkg.go.dev/github.com/anthropics/anthropic-sdk-go/v2">anthropic</a>.<a href="https://pkg.go.dev/github.com/anthropics/anthropic-sdk-go/v2#BetaOrganizationComplianceSettingUpdateParams">BetaOrganizationComplianceSettingUpdateParams</a>) (\*<a href="https://pkg.go.dev/github.com/anthropics/anthropic-sdk-go/v2">anthropic</a>.<a href="https://pkg.go.dev/github.com/anthropics/anthropic-sdk-go/v2#BetaComplianceSettings">BetaComplianceSettings</a>, <a href="https://pkg.go.dev/builtin#error">error</a>)</code>

### IPAllowlist

Response Types:

- <a href="https://pkg.go.dev/github.com/anthropics/anthropic-sdk-go/v2">anthropic</a>.<a href="https://pkg.go.dev/github.com/anthropics/anthropic-sdk-go/v2#BetaIPAllowlist">BetaIPAllowlist</a>
- <a href="https://pkg.go.dev/github.com/anthropics/anthropic-sdk-go/v2">anthropic</a>.<a href="https://pkg.go.dev/github.com/anthropics/anthropic-sdk-go/v2#BetaIPAllowlistAdminAccessUnion">BetaIPAllowlistAdminAccessUnion</a>
- <a href="https://pkg.go.dev/github.com/anthropics/anthropic-sdk-go/v2">anthropic</a>.<a href="https://pkg.go.dev/github.com/anthropics/anthropic-sdk-go/v2#BetaIPAllowlistAdminAccessAnyAddress">BetaIPAllowlistAdminAccessAnyAddress</a>
- <a href="https://pkg.go.dev/github.com/anthropics/anthropic-sdk-go/v2">anthropic</a>.<a href="https://pkg.go.dev/github.com/anthropics/anthropic-sdk-go/v2#BetaIPAllowlistAdminAccessListedAddressesOnly">BetaIPAllowlistAdminAccessListedAddressesOnly</a>
- <a href="https://pkg.go.dev/github.com/anthropics/anthropic-sdk-go/v2">anthropic</a>.<a href="https://pkg.go.dev/github.com/anthropics/anthropic-sdk-go/v2#BetaIPAllowlistBusyErrorDetails">BetaIPAllowlistBusyErrorDetails</a>
- <a href="https://pkg.go.dev/github.com/anthropics/anthropic-sdk-go/v2">anthropic</a>.<a href="https://pkg.go.dev/github.com/anthropics/anthropic-sdk-go/v2#BetaIPAllowlistCannotRemoveLastRangeErrorDetails">BetaIPAllowlistCannotRemoveLastRangeErrorDetails</a>
- <a href="https://pkg.go.dev/github.com/anthropics/anthropic-sdk-go/v2">anthropic</a>.<a href="https://pkg.go.dev/github.com/anthropics/anthropic-sdk-go/v2#BetaIPAllowlistChangesDisabledErrorDetails">BetaIPAllowlistChangesDisabledErrorDetails</a>
- <a href="https://pkg.go.dev/github.com/anthropics/anthropic-sdk-go/v2">anthropic</a>.<a href="https://pkg.go.dev/github.com/anthropics/anthropic-sdk-go/v2#BetaIPAllowlistDuplicateRangeErrorDetails">BetaIPAllowlistDuplicateRangeErrorDetails</a>
- <a href="https://pkg.go.dev/github.com/anthropics/anthropic-sdk-go/v2">anthropic</a>.<a href="https://pkg.go.dev/github.com/anthropics/anthropic-sdk-go/v2#BetaIPAllowlistEnforcementUnion">BetaIPAllowlistEnforcementUnion</a>
- <a href="https://pkg.go.dev/github.com/anthropics/anthropic-sdk-go/v2">anthropic</a>.<a href="https://pkg.go.dev/github.com/anthropics/anthropic-sdk-go/v2#BetaIPAllowlistEnforcementDisabled">BetaIPAllowlistEnforcementDisabled</a>
- <a href="https://pkg.go.dev/github.com/anthropics/anthropic-sdk-go/v2">anthropic</a>.<a href="https://pkg.go.dev/github.com/anthropics/anthropic-sdk-go/v2#BetaIPAllowlistEnforcementEnabled">BetaIPAllowlistEnforcementEnabled</a>
- <a href="https://pkg.go.dev/github.com/anthropics/anthropic-sdk-go/v2">anthropic</a>.<a href="https://pkg.go.dev/github.com/anthropics/anthropic-sdk-go/v2#BetaIPAllowlistRangeTooBroadErrorDetails">BetaIPAllowlistRangeTooBroadErrorDetails</a>
- <a href="https://pkg.go.dev/github.com/anthropics/anthropic-sdk-go/v2">anthropic</a>.<a href="https://pkg.go.dev/github.com/anthropics/anthropic-sdk-go/v2#BetaIPAllowlistTooManyChangesErrorDetails">BetaIPAllowlistTooManyChangesErrorDetails</a>
- <a href="https://pkg.go.dev/github.com/anthropics/anthropic-sdk-go/v2">anthropic</a>.<a href="https://pkg.go.dev/github.com/anthropics/anthropic-sdk-go/v2#BetaIPAllowlistTooManyRangesErrorDetails">BetaIPAllowlistTooManyRangesErrorDetails</a>
- <a href="https://pkg.go.dev/github.com/anthropics/anthropic-sdk-go/v2">anthropic</a>.<a href="https://pkg.go.dev/github.com/anthropics/anthropic-sdk-go/v2#BetaIPAllowlistVersionMismatchErrorDetails">BetaIPAllowlistVersionMismatchErrorDetails</a>
- <a href="https://pkg.go.dev/github.com/anthropics/anthropic-sdk-go/v2">anthropic</a>.<a href="https://pkg.go.dev/github.com/anthropics/anthropic-sdk-go/v2#BetaIPAllowlistWouldLockOutErrorDetails">BetaIPAllowlistWouldLockOutErrorDetails</a>

Methods:

- <code title="get /v1/organizations/ip_allowlist">client.Beta.Organization.IPAllowlist.<a href="https://pkg.go.dev/github.com/anthropics/anthropic-sdk-go/v2#BetaOrganizationIPAllowlistService.Get">Get</a>(ctx <a href="https://pkg.go.dev/context">context</a>.<a href="https://pkg.go.dev/context#Context">Context</a>, query <a href="https://pkg.go.dev/github.com/anthropics/anthropic-sdk-go/v2">anthropic</a>.<a href="https://pkg.go.dev/github.com/anthropics/anthropic-sdk-go/v2#BetaOrganizationIPAllowlistGetParams">BetaOrganizationIPAllowlistGetParams</a>) (\*<a href="https://pkg.go.dev/github.com/anthropics/anthropic-sdk-go/v2">anthropic</a>.<a href="https://pkg.go.dev/github.com/anthropics/anthropic-sdk-go/v2#BetaIPAllowlist">BetaIPAllowlist</a>, <a href="https://pkg.go.dev/builtin#error">error</a>)</code>
- <code title="post /v1/organizations/ip_allowlist">client.Beta.Organization.IPAllowlist.<a href="https://pkg.go.dev/github.com/anthropics/anthropic-sdk-go/v2#BetaOrganizationIPAllowlistService.Update">Update</a>(ctx <a href="https://pkg.go.dev/context">context</a>.<a href="https://pkg.go.dev/context#Context">Context</a>, params <a href="https://pkg.go.dev/github.com/anthropics/anthropic-sdk-go/v2">anthropic</a>.<a href="https://pkg.go.dev/github.com/anthropics/anthropic-sdk-go/v2#BetaOrganizationIPAllowlistUpdateParams">BetaOrganizationIPAllowlistUpdateParams</a>) (\*<a href="https://pkg.go.dev/github.com/anthropics/anthropic-sdk-go/v2">anthropic</a>.<a href="https://pkg.go.dev/github.com/anthropics/anthropic-sdk-go/v2#BetaIPAllowlist">BetaIPAllowlist</a>, <a href="https://pkg.go.dev/builtin#error">error</a>)</code>

### Analytics

Params Types:

- <a href="https://pkg.go.dev/github.com/anthropics/anthropic-sdk-go/v2">anthropic</a>.<a href="https://pkg.go.dev/github.com/anthropics/anthropic-sdk-go/v2#BetaAnalyticsActorType">BetaAnalyticsActorType</a>
- <a href="https://pkg.go.dev/github.com/anthropics/anthropic-sdk-go/v2">anthropic</a>.<a href="https://pkg.go.dev/github.com/anthropics/anthropic-sdk-go/v2#BetaAnalyticsArtifactGroupBy">BetaAnalyticsArtifactGroupBy</a>
- <a href="https://pkg.go.dev/github.com/anthropics/anthropic-sdk-go/v2">anthropic</a>.<a href="https://pkg.go.dev/github.com/anthropics/anthropic-sdk-go/v2#BetaAnalyticsClaudeTagCategory">BetaAnalyticsClaudeTagCategory</a>
- <a href="https://pkg.go.dev/github.com/anthropics/anthropic-sdk-go/v2">anthropic</a>.<a href="https://pkg.go.dev/github.com/anthropics/anthropic-sdk-go/v2#BetaAnalyticsConnectorGroupBy">BetaAnalyticsConnectorGroupBy</a>
- <a href="https://pkg.go.dev/github.com/anthropics/anthropic-sdk-go/v2">anthropic</a>.<a href="https://pkg.go.dev/github.com/anthropics/anthropic-sdk-go/v2#BetaAnalyticsContextWindow">BetaAnalyticsContextWindow</a>
- <a href="https://pkg.go.dev/github.com/anthropics/anthropic-sdk-go/v2">anthropic</a>.<a href="https://pkg.go.dev/github.com/anthropics/anthropic-sdk-go/v2#BetaAnalyticsInferenceGeoFilter">BetaAnalyticsInferenceGeoFilter</a>
- <a href="https://pkg.go.dev/github.com/anthropics/anthropic-sdk-go/v2">anthropic</a>.<a href="https://pkg.go.dev/github.com/anthropics/anthropic-sdk-go/v2#BetaAnalyticsOrder">BetaAnalyticsOrder</a>
- <a href="https://pkg.go.dev/github.com/anthropics/anthropic-sdk-go/v2">anthropic</a>.<a href="https://pkg.go.dev/github.com/anthropics/anthropic-sdk-go/v2#BetaAnalyticsPluginGroupBy">BetaAnalyticsPluginGroupBy</a>
- <a href="https://pkg.go.dev/github.com/anthropics/anthropic-sdk-go/v2">anthropic</a>.<a href="https://pkg.go.dev/github.com/anthropics/anthropic-sdk-go/v2#BetaAnalyticsProductFilter">BetaAnalyticsProductFilter</a>
- <a href="https://pkg.go.dev/github.com/anthropics/anthropic-sdk-go/v2">anthropic</a>.<a href="https://pkg.go.dev/github.com/anthropics/anthropic-sdk-go/v2#BetaAnalyticsProjectGroupBy">BetaAnalyticsProjectGroupBy</a>
- <a href="https://pkg.go.dev/github.com/anthropics/anthropic-sdk-go/v2">anthropic</a>.<a href="https://pkg.go.dev/github.com/anthropics/anthropic-sdk-go/v2#BetaAnalyticsServiceTier">BetaAnalyticsServiceTier</a>
- <a href="https://pkg.go.dev/github.com/anthropics/anthropic-sdk-go/v2">anthropic</a>.<a href="https://pkg.go.dev/github.com/anthropics/anthropic-sdk-go/v2#BetaAnalyticsSessionProjectGroupBy">BetaAnalyticsSessionProjectGroupBy</a>
- <a href="https://pkg.go.dev/github.com/anthropics/anthropic-sdk-go/v2">anthropic</a>.<a href="https://pkg.go.dev/github.com/anthropics/anthropic-sdk-go/v2#BetaAnalyticsSkillGroupBy">BetaAnalyticsSkillGroupBy</a>
- <a href="https://pkg.go.dev/github.com/anthropics/anthropic-sdk-go/v2">anthropic</a>.<a href="https://pkg.go.dev/github.com/anthropics/anthropic-sdk-go/v2#BetaAnalyticsSpeed">BetaAnalyticsSpeed</a>
- <a href="https://pkg.go.dev/github.com/anthropics/anthropic-sdk-go/v2">anthropic</a>.<a href="https://pkg.go.dev/github.com/anthropics/anthropic-sdk-go/v2#BetaAnalyticsTimeBucketWidth">BetaAnalyticsTimeBucketWidth</a>
- <a href="https://pkg.go.dev/github.com/anthropics/anthropic-sdk-go/v2">anthropic</a>.<a href="https://pkg.go.dev/github.com/anthropics/anthropic-sdk-go/v2#BetaAnalyticsUsageCostProductFilter">BetaAnalyticsUsageCostProductFilter</a>
- <a href="https://pkg.go.dev/github.com/anthropics/anthropic-sdk-go/v2">anthropic</a>.<a href="https://pkg.go.dev/github.com/anthropics/anthropic-sdk-go/v2#BetaAnalyticsUsageCostSortOrder">BetaAnalyticsUsageCostSortOrder</a>
- <a href="https://pkg.go.dev/github.com/anthropics/anthropic-sdk-go/v2">anthropic</a>.<a href="https://pkg.go.dev/github.com/anthropics/anthropic-sdk-go/v2#BetaAnalyticsUserGroupBy">BetaAnalyticsUserGroupBy</a>

Response Types:

- <a href="https://pkg.go.dev/github.com/anthropics/anthropic-sdk-go/v2">anthropic</a>.<a href="https://pkg.go.dev/github.com/anthropics/anthropic-sdk-go/v2#BetaAnalyticsActorUnion">BetaAnalyticsActorUnion</a>
- <a href="https://pkg.go.dev/github.com/anthropics/anthropic-sdk-go/v2">anthropic</a>.<a href="https://pkg.go.dev/github.com/anthropics/anthropic-sdk-go/v2#BetaAnalyticsActorType">BetaAnalyticsActorType</a>
- <a href="https://pkg.go.dev/github.com/anthropics/anthropic-sdk-go/v2">anthropic</a>.<a href="https://pkg.go.dev/github.com/anthropics/anthropic-sdk-go/v2#BetaAnalyticsAPIActor">BetaAnalyticsAPIActor</a>
- <a href="https://pkg.go.dev/github.com/anthropics/anthropic-sdk-go/v2">anthropic</a>.<a href="https://pkg.go.dev/github.com/anthropics/anthropic-sdk-go/v2#BetaAnalyticsArtifactActivity">BetaAnalyticsArtifactActivity</a>
- <a href="https://pkg.go.dev/github.com/anthropics/anthropic-sdk-go/v2">anthropic</a>.<a href="https://pkg.go.dev/github.com/anthropics/anthropic-sdk-go/v2#BetaAnalyticsChatCoworkUnifiedChatMetrics">BetaAnalyticsChatCoworkUnifiedChatMetrics</a>
- <a href="https://pkg.go.dev/github.com/anthropics/anthropic-sdk-go/v2">anthropic</a>.<a href="https://pkg.go.dev/github.com/anthropics/anthropic-sdk-go/v2#BetaAnalyticsChatCoworkUnifiedMetrics">BetaAnalyticsChatCoworkUnifiedMetrics</a>
- <a href="https://pkg.go.dev/github.com/anthropics/anthropic-sdk-go/v2">anthropic</a>.<a href="https://pkg.go.dev/github.com/anthropics/anthropic-sdk-go/v2#BetaAnalyticsChatCoworkUnifiedSessionsMetrics">BetaAnalyticsChatCoworkUnifiedSessionsMetrics</a>
- <a href="https://pkg.go.dev/github.com/anthropics/anthropic-sdk-go/v2">anthropic</a>.<a href="https://pkg.go.dev/github.com/anthropics/anthropic-sdk-go/v2#BetaAnalyticsChatMetrics">BetaAnalyticsChatMetrics</a>
- <a href="https://pkg.go.dev/github.com/anthropics/anthropic-sdk-go/v2">anthropic</a>.<a href="https://pkg.go.dev/github.com/anthropics/anthropic-sdk-go/v2#BetaAnalyticsClaudeCodeMetrics">BetaAnalyticsClaudeCodeMetrics</a>
- <a href="https://pkg.go.dev/github.com/anthropics/anthropic-sdk-go/v2">anthropic</a>.<a href="https://pkg.go.dev/github.com/anthropics/anthropic-sdk-go/v2#BetaAnalyticsClaudeTagCategory">BetaAnalyticsClaudeTagCategory</a>
- <a href="https://pkg.go.dev/github.com/anthropics/anthropic-sdk-go/v2">anthropic</a>.<a href="https://pkg.go.dev/github.com/anthropics/anthropic-sdk-go/v2#BetaAnalyticsClaudeTagMetrics">BetaAnalyticsClaudeTagMetrics</a>
- <a href="https://pkg.go.dev/github.com/anthropics/anthropic-sdk-go/v2">anthropic</a>.<a href="https://pkg.go.dev/github.com/anthropics/anthropic-sdk-go/v2#BetaAnalyticsConnectorActivity">BetaAnalyticsConnectorActivity</a>
- <a href="https://pkg.go.dev/github.com/anthropics/anthropic-sdk-go/v2">anthropic</a>.<a href="https://pkg.go.dev/github.com/anthropics/anthropic-sdk-go/v2#BetaAnalyticsConnectorChatCoworkUnifiedChatMetrics">BetaAnalyticsConnectorChatCoworkUnifiedChatMetrics</a>
- <a href="https://pkg.go.dev/github.com/anthropics/anthropic-sdk-go/v2">anthropic</a>.<a href="https://pkg.go.dev/github.com/anthropics/anthropic-sdk-go/v2#BetaAnalyticsConnectorChatCoworkUnifiedMetrics">BetaAnalyticsConnectorChatCoworkUnifiedMetrics</a>
- <a href="https://pkg.go.dev/github.com/anthropics/anthropic-sdk-go/v2">anthropic</a>.<a href="https://pkg.go.dev/github.com/anthropics/anthropic-sdk-go/v2#BetaAnalyticsConnectorChatCoworkUnifiedSessionsMetrics">BetaAnalyticsConnectorChatCoworkUnifiedSessionsMetrics</a>
- <a href="https://pkg.go.dev/github.com/anthropics/anthropic-sdk-go/v2">anthropic</a>.<a href="https://pkg.go.dev/github.com/anthropics/anthropic-sdk-go/v2#BetaAnalyticsConnectorChatMetrics">BetaAnalyticsConnectorChatMetrics</a>
- <a href="https://pkg.go.dev/github.com/anthropics/anthropic-sdk-go/v2">anthropic</a>.<a href="https://pkg.go.dev/github.com/anthropics/anthropic-sdk-go/v2#BetaAnalyticsConnectorClaudeCodeMetrics">BetaAnalyticsConnectorClaudeCodeMetrics</a>
- <a href="https://pkg.go.dev/github.com/anthropics/anthropic-sdk-go/v2">anthropic</a>.<a href="https://pkg.go.dev/github.com/anthropics/anthropic-sdk-go/v2#BetaAnalyticsConnectorCoworkMetrics">BetaAnalyticsConnectorCoworkMetrics</a>
- <a href="https://pkg.go.dev/github.com/anthropics/anthropic-sdk-go/v2">anthropic</a>.<a href="https://pkg.go.dev/github.com/anthropics/anthropic-sdk-go/v2#BetaAnalyticsConnectorOfficeMetrics">BetaAnalyticsConnectorOfficeMetrics</a>
- <a href="https://pkg.go.dev/github.com/anthropics/anthropic-sdk-go/v2">anthropic</a>.<a href="https://pkg.go.dev/github.com/anthropics/anthropic-sdk-go/v2#BetaAnalyticsConnectorOfficeProductMetrics">BetaAnalyticsConnectorOfficeProductMetrics</a>
- <a href="https://pkg.go.dev/github.com/anthropics/anthropic-sdk-go/v2">anthropic</a>.<a href="https://pkg.go.dev/github.com/anthropics/anthropic-sdk-go/v2#BetaAnalyticsContextWindow">BetaAnalyticsContextWindow</a>
- <a href="https://pkg.go.dev/github.com/anthropics/anthropic-sdk-go/v2">anthropic</a>.<a href="https://pkg.go.dev/github.com/anthropics/anthropic-sdk-go/v2#BetaAnalyticsCoreCodeMetrics">BetaAnalyticsCoreCodeMetrics</a>
- <a href="https://pkg.go.dev/github.com/anthropics/anthropic-sdk-go/v2">anthropic</a>.<a href="https://pkg.go.dev/github.com/anthropics/anthropic-sdk-go/v2#BetaAnalyticsCostBucketedResult">BetaAnalyticsCostBucketedResult</a>
- <a href="https://pkg.go.dev/github.com/anthropics/anthropic-sdk-go/v2">anthropic</a>.<a href="https://pkg.go.dev/github.com/anthropics/anthropic-sdk-go/v2#BetaAnalyticsCostReportTimeBucket">BetaAnalyticsCostReportTimeBucket</a>
- <a href="https://pkg.go.dev/github.com/anthropics/anthropic-sdk-go/v2">anthropic</a>.<a href="https://pkg.go.dev/github.com/anthropics/anthropic-sdk-go/v2#BetaAnalyticsCostType">BetaAnalyticsCostType</a>
- <a href="https://pkg.go.dev/github.com/anthropics/anthropic-sdk-go/v2">anthropic</a>.<a href="https://pkg.go.dev/github.com/anthropics/anthropic-sdk-go/v2#BetaAnalyticsCostUsersItem">BetaAnalyticsCostUsersItem</a>
- <a href="https://pkg.go.dev/github.com/anthropics/anthropic-sdk-go/v2">anthropic</a>.<a href="https://pkg.go.dev/github.com/anthropics/anthropic-sdk-go/v2#BetaAnalyticsCoworkMetrics">BetaAnalyticsCoworkMetrics</a>
- <a href="https://pkg.go.dev/github.com/anthropics/anthropic-sdk-go/v2">anthropic</a>.<a href="https://pkg.go.dev/github.com/anthropics/anthropic-sdk-go/v2#BetaAnalyticsDesignMetrics">BetaAnalyticsDesignMetrics</a>
- <a href="https://pkg.go.dev/github.com/anthropics/anthropic-sdk-go/v2">anthropic</a>.<a href="https://pkg.go.dev/github.com/anthropics/anthropic-sdk-go/v2#BetaAnalyticsFederatedActor">BetaAnalyticsFederatedActor</a>
- <a href="https://pkg.go.dev/github.com/anthropics/anthropic-sdk-go/v2">anthropic</a>.<a href="https://pkg.go.dev/github.com/anthropics/anthropic-sdk-go/v2#BetaAnalyticsFederatedActorAWSProvider">BetaAnalyticsFederatedActorAWSProvider</a>
- <a href="https://pkg.go.dev/github.com/anthropics/anthropic-sdk-go/v2">anthropic</a>.<a href="https://pkg.go.dev/github.com/anthropics/anthropic-sdk-go/v2#BetaAnalyticsFederatedActorAzureProvider">BetaAnalyticsFederatedActorAzureProvider</a>
- <a href="https://pkg.go.dev/github.com/anthropics/anthropic-sdk-go/v2">anthropic</a>.<a href="https://pkg.go.dev/github.com/anthropics/anthropic-sdk-go/v2#BetaAnalyticsFederatedActorGCPProvider">BetaAnalyticsFederatedActorGCPProvider</a>
- <a href="https://pkg.go.dev/github.com/anthropics/anthropic-sdk-go/v2">anthropic</a>.<a href="https://pkg.go.dev/github.com/anthropics/anthropic-sdk-go/v2#BetaAnalyticsFederatedActorOIDCProvider">BetaAnalyticsFederatedActorOIDCProvider</a>
- <a href="https://pkg.go.dev/github.com/anthropics/anthropic-sdk-go/v2">anthropic</a>.<a href="https://pkg.go.dev/github.com/anthropics/anthropic-sdk-go/v2#BetaAnalyticsFederatedActorProviderUnion">BetaAnalyticsFederatedActorProviderUnion</a>
- <a href="https://pkg.go.dev/github.com/anthropics/anthropic-sdk-go/v2">anthropic</a>.<a href="https://pkg.go.dev/github.com/anthropics/anthropic-sdk-go/v2#BetaAnalyticsGroupedCostType">BetaAnalyticsGroupedCostType</a>
- <a href="https://pkg.go.dev/github.com/anthropics/anthropic-sdk-go/v2">anthropic</a>.<a href="https://pkg.go.dev/github.com/anthropics/anthropic-sdk-go/v2#BetaAnalyticsLinesOfCode">BetaAnalyticsLinesOfCode</a>
- <a href="https://pkg.go.dev/github.com/anthropics/anthropic-sdk-go/v2">anthropic</a>.<a href="https://pkg.go.dev/github.com/anthropics/anthropic-sdk-go/v2#BetaAnalyticsOfficeMetrics">BetaAnalyticsOfficeMetrics</a>
- <a href="https://pkg.go.dev/github.com/anthropics/anthropic-sdk-go/v2">anthropic</a>.<a href="https://pkg.go.dev/github.com/anthropics/anthropic-sdk-go/v2#BetaAnalyticsOfficeProductMetrics">BetaAnalyticsOfficeProductMetrics</a>
- <a href="https://pkg.go.dev/github.com/anthropics/anthropic-sdk-go/v2">anthropic</a>.<a href="https://pkg.go.dev/github.com/anthropics/anthropic-sdk-go/v2#BetaAnalyticsPluginActivity">BetaAnalyticsPluginActivity</a>
- <a href="https://pkg.go.dev/github.com/anthropics/anthropic-sdk-go/v2">anthropic</a>.<a href="https://pkg.go.dev/github.com/anthropics/anthropic-sdk-go/v2#BetaAnalyticsPluginChatCoworkUnifiedMetrics">BetaAnalyticsPluginChatCoworkUnifiedMetrics</a>
- <a href="https://pkg.go.dev/github.com/anthropics/anthropic-sdk-go/v2">anthropic</a>.<a href="https://pkg.go.dev/github.com/anthropics/anthropic-sdk-go/v2#BetaAnalyticsPluginClaudeCodeMetrics">BetaAnalyticsPluginClaudeCodeMetrics</a>
- <a href="https://pkg.go.dev/github.com/anthropics/anthropic-sdk-go/v2">anthropic</a>.<a href="https://pkg.go.dev/github.com/anthropics/anthropic-sdk-go/v2#BetaAnalyticsPluginCoworkMetrics">BetaAnalyticsPluginCoworkMetrics</a>
- <a href="https://pkg.go.dev/github.com/anthropics/anthropic-sdk-go/v2">anthropic</a>.<a href="https://pkg.go.dev/github.com/anthropics/anthropic-sdk-go/v2#BetaAnalyticsProjectActivity">BetaAnalyticsProjectActivity</a>
- <a href="https://pkg.go.dev/github.com/anthropics/anthropic-sdk-go/v2">anthropic</a>.<a href="https://pkg.go.dev/github.com/anthropics/anthropic-sdk-go/v2#BetaAnalyticsProjectCreatorActor">BetaAnalyticsProjectCreatorActor</a>
- <a href="https://pkg.go.dev/github.com/anthropics/anthropic-sdk-go/v2">anthropic</a>.<a href="https://pkg.go.dev/github.com/anthropics/anthropic-sdk-go/v2#BetaAnalyticsReportUserActor">BetaAnalyticsReportUserActor</a>
- <a href="https://pkg.go.dev/github.com/anthropics/anthropic-sdk-go/v2">anthropic</a>.<a href="https://pkg.go.dev/github.com/anthropics/anthropic-sdk-go/v2#BetaAnalyticsScienceMetrics">BetaAnalyticsScienceMetrics</a>
- <a href="https://pkg.go.dev/github.com/anthropics/anthropic-sdk-go/v2">anthropic</a>.<a href="https://pkg.go.dev/github.com/anthropics/anthropic-sdk-go/v2#BetaAnalyticsServerToolUse">BetaAnalyticsServerToolUse</a>
- <a href="https://pkg.go.dev/github.com/anthropics/anthropic-sdk-go/v2">anthropic</a>.<a href="https://pkg.go.dev/github.com/anthropics/anthropic-sdk-go/v2#BetaAnalyticsServiceAccountActor">BetaAnalyticsServiceAccountActor</a>
- <a href="https://pkg.go.dev/github.com/anthropics/anthropic-sdk-go/v2">anthropic</a>.<a href="https://pkg.go.dev/github.com/anthropics/anthropic-sdk-go/v2#BetaAnalyticsServiceTier">BetaAnalyticsServiceTier</a>
- <a href="https://pkg.go.dev/github.com/anthropics/anthropic-sdk-go/v2">anthropic</a>.<a href="https://pkg.go.dev/github.com/anthropics/anthropic-sdk-go/v2#BetaAnalyticsSessionProjectActivity">BetaAnalyticsSessionProjectActivity</a>
- <a href="https://pkg.go.dev/github.com/anthropics/anthropic-sdk-go/v2">anthropic</a>.<a href="https://pkg.go.dev/github.com/anthropics/anthropic-sdk-go/v2#BetaAnalyticsSessionProjectStatus">BetaAnalyticsSessionProjectStatus</a>
- <a href="https://pkg.go.dev/github.com/anthropics/anthropic-sdk-go/v2">anthropic</a>.<a href="https://pkg.go.dev/github.com/anthropics/anthropic-sdk-go/v2#BetaAnalyticsSingleDayActivitySummary">BetaAnalyticsSingleDayActivitySummary</a>
- <a href="https://pkg.go.dev/github.com/anthropics/anthropic-sdk-go/v2">anthropic</a>.<a href="https://pkg.go.dev/github.com/anthropics/anthropic-sdk-go/v2#BetaAnalyticsSkillActivity">BetaAnalyticsSkillActivity</a>
- <a href="https://pkg.go.dev/github.com/anthropics/anthropic-sdk-go/v2">anthropic</a>.<a href="https://pkg.go.dev/github.com/anthropics/anthropic-sdk-go/v2#BetaAnalyticsSkillChatCoworkUnifiedChatMetrics">BetaAnalyticsSkillChatCoworkUnifiedChatMetrics</a>
- <a href="https://pkg.go.dev/github.com/anthropics/anthropic-sdk-go/v2">anthropic</a>.<a href="https://pkg.go.dev/github.com/anthropics/anthropic-sdk-go/v2#BetaAnalyticsSkillChatCoworkUnifiedMetrics">BetaAnalyticsSkillChatCoworkUnifiedMetrics</a>
- <a href="https://pkg.go.dev/github.com/anthropics/anthropic-sdk-go/v2">anthropic</a>.<a href="https://pkg.go.dev/github.com/anthropics/anthropic-sdk-go/v2#BetaAnalyticsSkillChatCoworkUnifiedSessionsMetrics">BetaAnalyticsSkillChatCoworkUnifiedSessionsMetrics</a>
- <a href="https://pkg.go.dev/github.com/anthropics/anthropic-sdk-go/v2">anthropic</a>.<a href="https://pkg.go.dev/github.com/anthropics/anthropic-sdk-go/v2#BetaAnalyticsSkillChatMetrics">BetaAnalyticsSkillChatMetrics</a>
- <a href="https://pkg.go.dev/github.com/anthropics/anthropic-sdk-go/v2">anthropic</a>.<a href="https://pkg.go.dev/github.com/anthropics/anthropic-sdk-go/v2#BetaAnalyticsSkillClaudeCodeMetrics">BetaAnalyticsSkillClaudeCodeMetrics</a>
- <a href="https://pkg.go.dev/github.com/anthropics/anthropic-sdk-go/v2">anthropic</a>.<a href="https://pkg.go.dev/github.com/anthropics/anthropic-sdk-go/v2#BetaAnalyticsSkillCoworkMetrics">BetaAnalyticsSkillCoworkMetrics</a>
- <a href="https://pkg.go.dev/github.com/anthropics/anthropic-sdk-go/v2">anthropic</a>.<a href="https://pkg.go.dev/github.com/anthropics/anthropic-sdk-go/v2#BetaAnalyticsSkillOfficeMetrics">BetaAnalyticsSkillOfficeMetrics</a>
- <a href="https://pkg.go.dev/github.com/anthropics/anthropic-sdk-go/v2">anthropic</a>.<a href="https://pkg.go.dev/github.com/anthropics/anthropic-sdk-go/v2#BetaAnalyticsSkillOfficeProductMetrics">BetaAnalyticsSkillOfficeProductMetrics</a>
- <a href="https://pkg.go.dev/github.com/anthropics/anthropic-sdk-go/v2">anthropic</a>.<a href="https://pkg.go.dev/github.com/anthropics/anthropic-sdk-go/v2#BetaAnalyticsSpeed">BetaAnalyticsSpeed</a>
- <a href="https://pkg.go.dev/github.com/anthropics/anthropic-sdk-go/v2">anthropic</a>.<a href="https://pkg.go.dev/github.com/anthropics/anthropic-sdk-go/v2#BetaAnalyticsTokenType">BetaAnalyticsTokenType</a>
- <a href="https://pkg.go.dev/github.com/anthropics/anthropic-sdk-go/v2">anthropic</a>.<a href="https://pkg.go.dev/github.com/anthropics/anthropic-sdk-go/v2#BetaAnalyticsToolActionCounts">BetaAnalyticsToolActionCounts</a>
- <a href="https://pkg.go.dev/github.com/anthropics/anthropic-sdk-go/v2">anthropic</a>.<a href="https://pkg.go.dev/github.com/anthropics/anthropic-sdk-go/v2#BetaAnalyticsToolActions">BetaAnalyticsToolActions</a>
- <a href="https://pkg.go.dev/github.com/anthropics/anthropic-sdk-go/v2">anthropic</a>.<a href="https://pkg.go.dev/github.com/anthropics/anthropic-sdk-go/v2#BetaAnalyticsUsageBucketedResult">BetaAnalyticsUsageBucketedResult</a>
- <a href="https://pkg.go.dev/github.com/anthropics/anthropic-sdk-go/v2">anthropic</a>.<a href="https://pkg.go.dev/github.com/anthropics/anthropic-sdk-go/v2#BetaAnalyticsUsageCostInferenceGeo">BetaAnalyticsUsageCostInferenceGeo</a>
- <a href="https://pkg.go.dev/github.com/anthropics/anthropic-sdk-go/v2">anthropic</a>.<a href="https://pkg.go.dev/github.com/anthropics/anthropic-sdk-go/v2#BetaAnalyticsUsageReportTimeBucket">BetaAnalyticsUsageReportTimeBucket</a>
- <a href="https://pkg.go.dev/github.com/anthropics/anthropic-sdk-go/v2">anthropic</a>.<a href="https://pkg.go.dev/github.com/anthropics/anthropic-sdk-go/v2#BetaAnalyticsUsageUsersItem">BetaAnalyticsUsageUsersItem</a>
- <a href="https://pkg.go.dev/github.com/anthropics/anthropic-sdk-go/v2">anthropic</a>.<a href="https://pkg.go.dev/github.com/anthropics/anthropic-sdk-go/v2#BetaAnalyticsUser">BetaAnalyticsUser</a>
- <a href="https://pkg.go.dev/github.com/anthropics/anthropic-sdk-go/v2">anthropic</a>.<a href="https://pkg.go.dev/github.com/anthropics/anthropic-sdk-go/v2#BetaAnalyticsUserActivity">BetaAnalyticsUserActivity</a>
- <a href="https://pkg.go.dev/github.com/anthropics/anthropic-sdk-go/v2">anthropic</a>.<a href="https://pkg.go.dev/github.com/anthropics/anthropic-sdk-go/v2#BetaAnalyticsUserActor">BetaAnalyticsUserActor</a>

#### Summaries

Methods:

- <code title="get /v1/organizations/analytics/summaries">client.Beta.Organization.Analytics.Summaries.<a href="https://pkg.go.dev/github.com/anthropics/anthropic-sdk-go/v2#BetaOrganizationAnalyticsSummaryService.List">List</a>(ctx <a href="https://pkg.go.dev/context">context</a>.<a href="https://pkg.go.dev/context#Context">Context</a>, query <a href="https://pkg.go.dev/github.com/anthropics/anthropic-sdk-go/v2">anthropic</a>.<a href="https://pkg.go.dev/github.com/anthropics/anthropic-sdk-go/v2#BetaOrganizationAnalyticsSummaryListParams">BetaOrganizationAnalyticsSummaryListParams</a>) (\*<a href="https://pkg.go.dev/github.com/anthropics/anthropic-sdk-go/v2/packages/pagination">pagination</a>.<a href="https://pkg.go.dev/github.com/anthropics/anthropic-sdk-go/v2/packages/pagination#PageCursor">PageCursor</a>[<a href="https://pkg.go.dev/github.com/anthropics/anthropic-sdk-go/v2">anthropic</a>.<a href="https://pkg.go.dev/github.com/anthropics/anthropic-sdk-go/v2#BetaAnalyticsSingleDayActivitySummary">BetaAnalyticsSingleDayActivitySummary</a>], <a href="https://pkg.go.dev/builtin#error">error</a>)</code>

#### Users

Methods:

- <code title="get /v1/organizations/analytics/users">client.Beta.Organization.Analytics.Users.<a href="https://pkg.go.dev/github.com/anthropics/anthropic-sdk-go/v2#BetaOrganizationAnalyticsUserService.List">List</a>(ctx <a href="https://pkg.go.dev/context">context</a>.<a href="https://pkg.go.dev/context#Context">Context</a>, query <a href="https://pkg.go.dev/github.com/anthropics/anthropic-sdk-go/v2">anthropic</a>.<a href="https://pkg.go.dev/github.com/anthropics/anthropic-sdk-go/v2#BetaOrganizationAnalyticsUserListParams">BetaOrganizationAnalyticsUserListParams</a>) (\*<a href="https://pkg.go.dev/github.com/anthropics/anthropic-sdk-go/v2/packages/pagination">pagination</a>.<a href="https://pkg.go.dev/github.com/anthropics/anthropic-sdk-go/v2/packages/pagination#PageCursor">PageCursor</a>[<a href="https://pkg.go.dev/github.com/anthropics/anthropic-sdk-go/v2">anthropic</a>.<a href="https://pkg.go.dev/github.com/anthropics/anthropic-sdk-go/v2#BetaAnalyticsUserActivity">BetaAnalyticsUserActivity</a>], <a href="https://pkg.go.dev/builtin#error">error</a>)</code>

#### Apps

##### Chat

###### Projects

Methods:

- <code title="get /v1/organizations/analytics/apps/chat/projects">client.Beta.Organization.Analytics.Apps.Chat.Projects.<a href="https://pkg.go.dev/github.com/anthropics/anthropic-sdk-go/v2#BetaOrganizationAnalyticsAppChatProjectService.List">List</a>(ctx <a href="https://pkg.go.dev/context">context</a>.<a href="https://pkg.go.dev/context#Context">Context</a>, query <a href="https://pkg.go.dev/github.com/anthropics/anthropic-sdk-go/v2">anthropic</a>.<a href="https://pkg.go.dev/github.com/anthropics/anthropic-sdk-go/v2#BetaOrganizationAnalyticsAppChatProjectListParams">BetaOrganizationAnalyticsAppChatProjectListParams</a>) (\*<a href="https://pkg.go.dev/github.com/anthropics/anthropic-sdk-go/v2/packages/pagination">pagination</a>.<a href="https://pkg.go.dev/github.com/anthropics/anthropic-sdk-go/v2/packages/pagination#PageCursor">PageCursor</a>[<a href="https://pkg.go.dev/github.com/anthropics/anthropic-sdk-go/v2">anthropic</a>.<a href="https://pkg.go.dev/github.com/anthropics/anthropic-sdk-go/v2#BetaAnalyticsProjectActivity">BetaAnalyticsProjectActivity</a>], <a href="https://pkg.go.dev/builtin#error">error</a>)</code>

#### Projects

Methods:

- <code title="get /v1/organizations/analytics/projects">client.Beta.Organization.Analytics.Projects.<a href="https://pkg.go.dev/github.com/anthropics/anthropic-sdk-go/v2#BetaOrganizationAnalyticsProjectService.List">List</a>(ctx <a href="https://pkg.go.dev/context">context</a>.<a href="https://pkg.go.dev/context#Context">Context</a>, query <a href="https://pkg.go.dev/github.com/anthropics/anthropic-sdk-go/v2">anthropic</a>.<a href="https://pkg.go.dev/github.com/anthropics/anthropic-sdk-go/v2#BetaOrganizationAnalyticsProjectListParams">BetaOrganizationAnalyticsProjectListParams</a>) (\*<a href="https://pkg.go.dev/github.com/anthropics/anthropic-sdk-go/v2/packages/pagination">pagination</a>.<a href="https://pkg.go.dev/github.com/anthropics/anthropic-sdk-go/v2/packages/pagination#PageCursor">PageCursor</a>[<a href="https://pkg.go.dev/github.com/anthropics/anthropic-sdk-go/v2">anthropic</a>.<a href="https://pkg.go.dev/github.com/anthropics/anthropic-sdk-go/v2#BetaAnalyticsSessionProjectActivity">BetaAnalyticsSessionProjectActivity</a>], <a href="https://pkg.go.dev/builtin#error">error</a>)</code>

#### Connectors

Methods:

- <code title="get /v1/organizations/analytics/connectors">client.Beta.Organization.Analytics.Connectors.<a href="https://pkg.go.dev/github.com/anthropics/anthropic-sdk-go/v2#BetaOrganizationAnalyticsConnectorService.List">List</a>(ctx <a href="https://pkg.go.dev/context">context</a>.<a href="https://pkg.go.dev/context#Context">Context</a>, query <a href="https://pkg.go.dev/github.com/anthropics/anthropic-sdk-go/v2">anthropic</a>.<a href="https://pkg.go.dev/github.com/anthropics/anthropic-sdk-go/v2#BetaOrganizationAnalyticsConnectorListParams">BetaOrganizationAnalyticsConnectorListParams</a>) (\*<a href="https://pkg.go.dev/github.com/anthropics/anthropic-sdk-go/v2/packages/pagination">pagination</a>.<a href="https://pkg.go.dev/github.com/anthropics/anthropic-sdk-go/v2/packages/pagination#PageCursor">PageCursor</a>[<a href="https://pkg.go.dev/github.com/anthropics/anthropic-sdk-go/v2">anthropic</a>.<a href="https://pkg.go.dev/github.com/anthropics/anthropic-sdk-go/v2#BetaAnalyticsConnectorActivity">BetaAnalyticsConnectorActivity</a>], <a href="https://pkg.go.dev/builtin#error">error</a>)</code>

#### Plugins

Methods:

- <code title="get /v1/organizations/analytics/plugins">client.Beta.Organization.Analytics.Plugins.<a href="https://pkg.go.dev/github.com/anthropics/anthropic-sdk-go/v2#BetaOrganizationAnalyticsPluginService.List">List</a>(ctx <a href="https://pkg.go.dev/context">context</a>.<a href="https://pkg.go.dev/context#Context">Context</a>, query <a href="https://pkg.go.dev/github.com/anthropics/anthropic-sdk-go/v2">anthropic</a>.<a href="https://pkg.go.dev/github.com/anthropics/anthropic-sdk-go/v2#BetaOrganizationAnalyticsPluginListParams">BetaOrganizationAnalyticsPluginListParams</a>) (\*<a href="https://pkg.go.dev/github.com/anthropics/anthropic-sdk-go/v2/packages/pagination">pagination</a>.<a href="https://pkg.go.dev/github.com/anthropics/anthropic-sdk-go/v2/packages/pagination#PageCursor">PageCursor</a>[<a href="https://pkg.go.dev/github.com/anthropics/anthropic-sdk-go/v2">anthropic</a>.<a href="https://pkg.go.dev/github.com/anthropics/anthropic-sdk-go/v2#BetaAnalyticsPluginActivity">BetaAnalyticsPluginActivity</a>], <a href="https://pkg.go.dev/builtin#error">error</a>)</code>

#### Skills

Methods:

- <code title="get /v1/organizations/analytics/skills">client.Beta.Organization.Analytics.Skills.<a href="https://pkg.go.dev/github.com/anthropics/anthropic-sdk-go/v2#BetaOrganizationAnalyticsSkillService.List">List</a>(ctx <a href="https://pkg.go.dev/context">context</a>.<a href="https://pkg.go.dev/context#Context">Context</a>, query <a href="https://pkg.go.dev/github.com/anthropics/anthropic-sdk-go/v2">anthropic</a>.<a href="https://pkg.go.dev/github.com/anthropics/anthropic-sdk-go/v2#BetaOrganizationAnalyticsSkillListParams">BetaOrganizationAnalyticsSkillListParams</a>) (\*<a href="https://pkg.go.dev/github.com/anthropics/anthropic-sdk-go/v2/packages/pagination">pagination</a>.<a href="https://pkg.go.dev/github.com/anthropics/anthropic-sdk-go/v2/packages/pagination#PageCursor">PageCursor</a>[<a href="https://pkg.go.dev/github.com/anthropics/anthropic-sdk-go/v2">anthropic</a>.<a href="https://pkg.go.dev/github.com/anthropics/anthropic-sdk-go/v2#BetaAnalyticsSkillActivity">BetaAnalyticsSkillActivity</a>], <a href="https://pkg.go.dev/builtin#error">error</a>)</code>

#### Artifacts

Methods:

- <code title="get /v1/organizations/analytics/artifacts">client.Beta.Organization.Analytics.Artifacts.<a href="https://pkg.go.dev/github.com/anthropics/anthropic-sdk-go/v2#BetaOrganizationAnalyticsArtifactService.List">List</a>(ctx <a href="https://pkg.go.dev/context">context</a>.<a href="https://pkg.go.dev/context#Context">Context</a>, query <a href="https://pkg.go.dev/github.com/anthropics/anthropic-sdk-go/v2">anthropic</a>.<a href="https://pkg.go.dev/github.com/anthropics/anthropic-sdk-go/v2#BetaOrganizationAnalyticsArtifactListParams">BetaOrganizationAnalyticsArtifactListParams</a>) (\*<a href="https://pkg.go.dev/github.com/anthropics/anthropic-sdk-go/v2/packages/pagination">pagination</a>.<a href="https://pkg.go.dev/github.com/anthropics/anthropic-sdk-go/v2/packages/pagination#PageCursor">PageCursor</a>[<a href="https://pkg.go.dev/github.com/anthropics/anthropic-sdk-go/v2">anthropic</a>.<a href="https://pkg.go.dev/github.com/anthropics/anthropic-sdk-go/v2#BetaAnalyticsArtifactActivity">BetaAnalyticsArtifactActivity</a>], <a href="https://pkg.go.dev/builtin#error">error</a>)</code>
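
The `List` methods for projects, connectors, plugins, skills, and artifacts each return a single `*pagination.PageCursor[T]`, so reading every row means walking pages until none remain. A minimal sketch of that loop, assuming a nil next page marks the end of the results. `collectAll`, `fakePage`, and `collectDemo` are hypothetical names, and the page accessors are passed in as functions because this reference does not list the fields or methods of `PageCursor`.

```go
package main

import "fmt"

// collectAll (hypothetical helper) walks pages starting at first and gathers every item.
// Assumption: next returns a nil page once there are no more results.
func collectAll[P, T any](first *P, items func(*P) []T, next func(*P) (*P, error)) ([]T, error) {
	var all []T
	page := first
	for page != nil {
		all = append(all, items(page)...)
		var err error
		if page, err = next(page); err != nil {
			// Return the rows gathered so far alongside the error.
			return all, err
		}
	}
	return all, nil
}

// fakePage is a hypothetical stand-in for pagination.PageCursor[T].
type fakePage struct {
	data []string
	next *fakePage
}

// collectDemo runs collectAll over two linked in-memory pages.
func collectDemo() ([]string, error) {
	first := &fakePage{data: []string{"a", "b"}, next: &fakePage{data: []string{"c"}}}
	return collectAll(first,
		func(p *fakePage) []string { return p.data },
		func(p *fakePage) (*fakePage, error) { return p.next, nil },
	)
}

func main() {
	rows, err := collectDemo()
	if err != nil {
		panic(err)
	}
	fmt.Println(rows) // [a b c]
}
```

Against the SDK, `first` would be the page returned by a call such as `client.Beta.Organization.Analytics.Artifacts.List`, and the two accessors would use whatever the `pagination` package exposes for items and the next page.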

#### Usage

Params Types:

- <a href="https://pkg.go.dev/github.com/anthropics/anthropic-sdk-go/v2">anthropic</a>.<a href="https://pkg.go.dev/github.com/anthropics/anthropic-sdk-go/v2#BetaAnalyticsUsageGroupBy">BetaAnalyticsUsageGroupBy</a>
- <a href="https://pkg.go.dev/github.com/anthropics/anthropic-sdk-go/v2">anthropic</a>.<a href="https://pkg.go.dev/github.com/anthropics/anthropic-sdk-go/v2#BetaAnalyticsUsageOrderBy">BetaAnalyticsUsageOrderBy</a>

Response Types:

- <a href="https://pkg.go.dev/github.com/anthropics/anthropic-sdk-go/v2">anthropic</a>.<a href="https://pkg.go.dev/github.com/anthropics/anthropic-sdk-go/v2#BetaAnalyticsUsageGroup">BetaAnalyticsUsageGroup</a>
- <a href="https://pkg.go.dev/github.com/anthropics/anthropic-sdk-go/v2">anthropic</a>.<a href="https://pkg.go.dev/github.com/anthropics/anthropic-sdk-go/v2#BetaAnalyticsUsageItem">BetaAnalyticsUsageItem</a>
- <a href="https://pkg.go.dev/github.com/anthropics/anthropic-sdk-go/v2">anthropic</a>.<a href="https://pkg.go.dev/github.com/anthropics/anthropic-sdk-go/v2#BetaAnalyticsUsageMetrics">BetaAnalyticsUsageMetrics</a>

Methods:

- <code title="get /v1/organizations/analytics/usage">client.Beta.Organization.Analytics.Usage.<a href="https://pkg.go.dev/github.com/anthropics/anthropic-sdk-go/v2#BetaOrganizationAnalyticsUsageService.List">List</a>(ctx <a href="https://pkg.go.dev/context">context</a>.<a href="https://pkg.go.dev/context#Context">Context</a>, params <a href="https://pkg.go.dev/github.com/anthropics/anthropic-sdk-go/v2">anthropic</a>.<a href="https://pkg.go.dev/github.com/anthropics/anthropic-sdk-go/v2#BetaOrganizationAnalyticsUsageListParams">BetaOrganizationAnalyticsUsageListParams</a>) (\*<a href="https://pkg.go.dev/github.com/anthropics/anthropic-sdk-go/v2/packages/pagination">pagination</a>.<a href="https://pkg.go.dev/github.com/anthropics/anthropic-sdk-go/v2/packages/pagination#ReportPageCursor">ReportPageCursor</a>[<a href="https://pkg.go.dev/github.com/anthropics/anthropic-sdk-go/v2">anthropic</a>.<a href="https://pkg.go.dev/github.com/anthropics/anthropic-sdk-go/v2#BetaAnalyticsUsageItem">BetaAnalyticsUsageItem</a>], <a href="https://pkg.go.dev/builtin#error">error</a>)</code>

#### Cost

Params Types:

- <a href="https://pkg.go.dev/github.com/anthropics/anthropic-sdk-go/v2">anthropic</a>.<a href="https://pkg.go.dev/github.com/anthropics/anthropic-sdk-go/v2#BetaAnalyticsCostGroupBy">BetaAnalyticsCostGroupBy</a>
- <a href="https://pkg.go.dev/github.com/anthropics/anthropic-sdk-go/v2">anthropic</a>.<a href="https://pkg.go.dev/github.com/anthropics/anthropic-sdk-go/v2#BetaAnalyticsCostOrderBy">BetaAnalyticsCostOrderBy</a>

Response Types:

- <a href="https://pkg.go.dev/github.com/anthropics/anthropic-sdk-go/v2">anthropic</a>.<a href="https://pkg.go.dev/github.com/anthropics/anthropic-sdk-go/v2#BetaAnalyticsCostGroup">BetaAnalyticsCostGroup</a>
- <a href="https://pkg.go.dev/github.com/anthropics/anthropic-sdk-go/v2">anthropic</a>.<a href="https://pkg.go.dev/github.com/anthropics/anthropic-sdk-go/v2#BetaAnalyticsCostItem">BetaAnalyticsCostItem</a>
- <a href="https://pkg.go.dev/github.com/anthropics/anthropic-sdk-go/v2">anthropic</a>.<a href="https://pkg.go.dev/github.com/anthropics/anthropic-sdk-go/v2#BetaAnalyticsCostMetrics">BetaAnalyticsCostMetrics</a>

Methods:

- <code title="get /v1/organizations/analytics/cost">client.Beta.Organization.Analytics.Cost.<a href="https://pkg.go.dev/github.com/anthropics/anthropic-sdk-go/v2#BetaOrganizationAnalyticsCostService.List">List</a>(ctx <a href="https://pkg.go.dev/context">context</a>.<a href="https://pkg.go.dev/context#Context">Context</a>, params <a href="https://pkg.go.dev/github.com/anthropics/anthropic-sdk-go/v2">anthropic</a>.<a href="https://pkg.go.dev/github.com/anthropics/anthropic-sdk-go/v2#BetaOrganizationAnalyticsCostListParams">BetaOrganizationAnalyticsCostListParams</a>) (\*<a href="https://pkg.go.dev/github.com/anthropics/anthropic-sdk-go/v2/packages/pagination">pagination</a>.<a href="https://pkg.go.dev/github.com/anthropics/anthropic-sdk-go/v2/packages/pagination#ReportPageCursor">ReportPageCursor</a>[<a href="https://pkg.go.dev/github.com/anthropics/anthropic-sdk-go/v2">anthropic</a>.<a href="https://pkg.go.dev/github.com/anthropics/anthropic-sdk-go/v2#BetaAnalyticsCostItem">BetaAnalyticsCostItem</a>], <a href="https://pkg.go.dev/builtin#error">error</a>)</code>
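
`Usage.List` and `Cost.List` are separate endpoints with different item types, so a caller that needs both can issue the requests concurrently. One possible approach, assuming Go 1.20 or later for `errors.Join`; `fetchBoth` and `fetchDemo` are hypothetical names, and the closures return placeholder strings instead of real report pages.

```go
package main

import (
	"context"
	"errors"
	"fmt"
	"sync"
)

// fetchBoth (hypothetical helper) runs two calls concurrently and cancels the
// shared context as soon as either one fails.
func fetchBoth[A, B any](ctx context.Context,
	fa func(context.Context) (A, error),
	fb func(context.Context) (B, error),
) (A, B, error) {
	ctx, cancel := context.WithCancel(ctx)
	defer cancel()

	var (
		a          A
		b          B
		errA, errB error
		wg         sync.WaitGroup
	)
	wg.Add(2)
	go func() {
		defer wg.Done()
		if a, errA = fa(ctx); errA != nil {
			cancel()
		}
	}()
	go func() {
		defer wg.Done()
		if b, errB = fb(ctx); errB != nil {
			cancel()
		}
	}()
	wg.Wait()
	// errors.Join returns nil when both errors are nil.
	return a, b, errors.Join(errA, errB)
}

// fetchDemo uses placeholder closures in place of Usage.List and Cost.List.
func fetchDemo(failCost bool) (string, string, error) {
	return fetchBoth(context.Background(),
		func(context.Context) (string, error) { return "usage page", nil },
		func(context.Context) (string, error) {
			if failCost {
				return "", errors.New("cost request failed")
			}
			return "cost page", nil
		},
	)
}

func main() {
	usage, cost, err := fetchDemo(false)
	if err != nil {
		panic(err)
	}
	fmt.Println(usage, "|", cost) // usage page | cost page
}
```

In practice each closure would capture its params value and call the matching `List` method with the context it receives, so cancellation reaches the in-flight request.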

#### UsageReport

Methods:

- <code title="get /v1/organizations/analytics/usage_report">client.Beta.Organization.Analytics.UsageReport.<a href="https://pkg.go.dev/github.com/anthropics/anthropic-sdk-go/v2#BetaOrganizationAnalyticsUsageReportService.List">List</a>(ctx <a href="https://pkg.go.dev/context">context</a>.<a href="https://pkg.go.dev/context#Context">Context</a>, query <a href="https://pkg.go.dev/github.com/anthropics/anthropic-sdk-go/v2">anthropic</a>.<a href="https://pkg.go.dev/github.com/anthropics/anthropic-sdk-go/v2#BetaOrganizationAnalyticsUsageReportListParams">BetaOrganizationAnalyticsUsageReportListParams</a>) (\*<a href="https://pkg.go.dev/github.com/anthropics/anthropic-sdk-go/v2/packages/pagination">pagination</a>.<a href="https://pkg.go.dev/github.com/anthropics/anthropic-sdk-go/v2/packages/pagination#ReportPageCursor">ReportPageCursor</a>[<a href="https://pkg.go.dev/github.com/anthropics/anthropic-sdk-go/v2">anthropic</a>.<a href="https://pkg.go.dev/github.com/anthropics/anthropic-sdk-go/v2#BetaAnalyticsUsageReportTimeBucket">BetaAnalyticsUsageReportTimeBucket</a>], <a href="https://pkg.go.dev/builtin#error">error</a>)</code>

#### UserUsageReport

Methods:

- <code title="get /v1/organizations/analytics/user_usage_report">client.Beta.Organization.Analytics.UserUsageReport.<a href="https://pkg.go.dev/github.com/anthropics/anthropic-sdk-go/v2#BetaOrganizationAnalyticsUserUsageReportService.List">List</a>(ctx <a href="https://pkg.go.dev/context">context</a>.<a href="https://pkg.go.dev/context#Context">Context</a>, query <a href="https://pkg.go.dev/github.com/anthropics/anthropic-sdk-go/v2">anthropic</a>.<a href="https://pkg.go.dev/github.com/anthropics/anthropic-sdk-go/v2#BetaOrganizationAnalyticsUserUsageReportListParams">BetaOrganizationAnalyticsUserUsageReportListParams</a>) (\*<a href="https://pkg.go.dev/github.com/anthropics/anthropic-sdk-go/v2/packages/pagination">pagination</a>.<a href="https://pkg.go.dev/github.com/anthropics/anthropic-sdk-go/v2/packages/pagination#ReportPageCursor">ReportPageCursor</a>[<a href="https://pkg.go.dev/github.com/anthropics/anthropic-sdk-go/v2">anthropic</a>.<a href="https://pkg.go.dev/github.com/anthropics/anthropic-sdk-go/v2#BetaAnalyticsUsageUsersItem">BetaAnalyticsUsageUsersItem</a>], <a href="https://pkg.go.dev/builtin#error">error</a>)</code>

#### CostReport

Methods:

- <code title="get /v1/organizations/analytics/cost_report">client.Beta.Organization.Analytics.CostReport.<a href="https://pkg.go.dev/github.com/anthropics/anthropic-sdk-go/v2#BetaOrganizationAnalyticsCostReportService.List">List</a>(ctx <a href="https://pkg.go.dev/context">context</a>.<a href="https://pkg.go.dev/context#Context">Context</a>, query <a href="https://pkg.go.dev/github.com/anthropics/anthropic-sdk-go/v2">anthropic</a>.<a href="https://pkg.go.dev/github.com/anthropics/anthropic-sdk-go/v2#BetaOrganizationAnalyticsCostReportListParams">BetaOrganizationAnalyticsCostReportListParams</a>) (\*<a href="https://pkg.go.dev/github.com/anthropics/anthropic-sdk-go/v2/packages/pagination">pagination</a>.<a href="https://pkg.go.dev/github.com/anthropics/anthropic-sdk-go/v2/packages/pagination#ReportPageCursor">ReportPageCursor</a>[<a href="https://pkg.go.dev/github.com/anthropics/anthropic-sdk-go/v2">anthropic</a>.<a href="https://pkg.go.dev/github.com/anthropics/anthropic-sdk-go/v2#BetaAnalyticsCostReportTimeBucket">BetaAnalyticsCostReportTimeBucket</a>], <a href="https://pkg.go.dev/builtin#error">error</a>)</code>

#### UserCostReport

Methods:

- <code title="get /v1/organizations/analytics/user_cost_report">client.Beta.Organization.Analytics.UserCostReport.<a href="https://pkg.go.dev/github.com/anthropics/anthropic-sdk-go/v2#BetaOrganizationAnalyticsUserCostReportService.List">List</a>(ctx <a href="https://pkg.go.dev/context">context</a>.<a href="https://pkg.go.dev/context#Context">Context</a>, query <a href="https://pkg.go.dev/github.com/anthropics/anthropic-sdk-go/v2">anthropic</a>.<a href="https://pkg.go.dev/github.com/anthropics/anthropic-sdk-go/v2#BetaOrganizationAnalyticsUserCostReportListParams">BetaOrganizationAnalyticsUserCostReportListParams</a>) (\*<a href="https://pkg.go.dev/github.com/anthropics/anthropic-sdk-go/v2/packages/pagination">pagination</a>.<a href="https://pkg.go.dev/github.com/anthropics/anthropic-sdk-go/v2/packages/pagination#ReportPageCursor">ReportPageCursor</a>[<a href="https://pkg.go.dev/github.com/anthropics/anthropic-sdk-go/v2">anthropic</a>.<a href="https://pkg.go.dev/github.com/anthropics/anthropic-sdk-go/v2#BetaAnalyticsCostUsersItem">BetaAnalyticsCostUsersItem</a>], <a href="https://pkg.go.dev/builtin#error">error</a>)</code>

### SpendLimits

Params Types:

- <a href="https://pkg.go.dev/github.com/anthropics/anthropic-sdk-go/v2">anthropic</a>.<a href="https://pkg.go.dev/github.com/anthropics/anthropic-sdk-go/v2#BetaSpendLimitOrganizationScopeParam">BetaSpendLimitOrganizationScopeParam</a>
- <a href="https://pkg.go.dev/github.com/anthropics/anthropic-sdk-go/v2">anthropic</a>.<a href="https://pkg.go.dev/github.com/anthropics/anthropic-sdk-go/v2#BetaSpendLimitPeriod">BetaSpendLimitPeriod</a>
- <a href="https://pkg.go.dev/github.com/anthropics/anthropic-sdk-go/v2">anthropic</a>.<a href="https://pkg.go.dev/github.com/anthropics/anthropic-sdk-go/v2#BetaSpendLimitUserScopeParam">BetaSpendLimitUserScopeParam</a>
- <a href="https://pkg.go.dev/github.com/anthropics/anthropic-sdk-go/v2">anthropic</a>.<a href="https://pkg.go.dev/github.com/anthropics/anthropic-sdk-go/v2#BetaSpendLimitWorkspaceScopeParam">BetaSpendLimitWorkspaceScopeParam</a>

Response Types:

- <a href="https://pkg.go.dev/github.com/anthropics/anthropic-sdk-go/v2">anthropic</a>.<a href="https://pkg.go.dev/github.com/anthropics/anthropic-sdk-go/v2#BetaSpendLimit">BetaSpendLimit</a>
- <a href="https://pkg.go.dev/github.com/anthropics/anthropic-sdk-go/v2">anthropic</a>.<a href="https://pkg.go.dev/github.com/anthropics/anthropic-sdk-go/v2#BetaSpendLimitAutoRaise">BetaSpendLimitAutoRaise</a>
- <a href="https://pkg.go.dev/github.com/anthropics/anthropic-sdk-go/v2">anthropic</a>.<a href="https://pkg.go.dev/github.com/anthropics/anthropic-sdk-go/v2#BetaSpendLimitAutoRaiseRevertsToUnion">BetaSpendLimitAutoRaiseRevertsToUnion</a>
- <a href="https://pkg.go.dev/github.com/anthropics/anthropic-sdk-go/v2">anthropic</a>.<a href="https://pkg.go.dev/github.com/anthropics/anthropic-sdk-go/v2#BetaSpendLimitAutoRaiseRevertsToAmount">BetaSpendLimitAutoRaiseRevertsToAmount</a>
- <a href="https://pkg.go.dev/github.com/anthropics/anthropic-sdk-go/v2">anthropic</a>.<a href="https://pkg.go.dev/github.com/anthropics/anthropic-sdk-go/v2#BetaSpendLimitAutoRaiseRevertsToInherited">BetaSpendLimitAutoRaiseRevertsToInherited</a>
- <a href="https://pkg.go.dev/github.com/anthropics/anthropic-sdk-go/v2">anthropic</a>.<a href="https://pkg.go.dev/github.com/anthropics/anthropic-sdk-go/v2#BetaSpendLimitOrganizationScope">BetaSpendLimitOrganizationScope</a>
- <a href="https://pkg.go.dev/github.com/anthropics/anthropic-sdk-go/v2">anthropic</a>.<a href="https://pkg.go.dev/github.com/anthropics/anthropic-sdk-go/v2#BetaSpendLimitOrganizationServiceScope">BetaSpendLimitOrganizationServiceScope</a>
- <a href="https://pkg.go.dev/github.com/anthropics/anthropic-sdk-go/v2">anthropic</a>.<a href="https://pkg.go.dev/github.com/anthropics/anthropic-sdk-go/v2#BetaSpendLimitPeriod">BetaSpendLimitPeriod</a>
- <a href="https://pkg.go.dev/github.com/anthropics/anthropic-sdk-go/v2">anthropic</a>.<a href="https://pkg.go.dev/github.com/anthropics/anthropic-sdk-go/v2#BetaSpendLimitRBACGroupScope">BetaSpendLimitRBACGroupScope</a>
- <a href="https://pkg.go.dev/github.com/anthropics/anthropic-sdk-go/v2">anthropic</a>.<a href="https://pkg.go.dev/github.com/anthropics/anthropic-sdk-go/v2#BetaSpendLimitScopedAPIKeyActor">BetaSpendLimitScopedAPIKeyActor</a>
- <a href="https://pkg.go.dev/github.com/anthropics/anthropic-sdk-go/v2">anthropic</a>.<a href="https://pkg.go.dev/github.com/anthropics/anthropic-sdk-go/v2#BetaSpendLimitSeatTierScope">BetaSpendLimitSeatTierScope</a>
- <a href="https://pkg.go.dev/github.com/anthropics/anthropic-sdk-go/v2">anthropic</a>.<a href="https://pkg.go.dev/github.com/anthropics/anthropic-sdk-go/v2#BetaSpendLimitUsageTierScope">BetaSpendLimitUsageTierScope</a>
- <a href="https://pkg.go.dev/github.com/anthropics/anthropic-sdk-go/v2">anthropic</a>.<a href="https://pkg.go.dev/github.com/anthropics/anthropic-sdk-go/v2#BetaSpendLimitUserActor">BetaSpendLimitUserActor</a>
- <a href="https://pkg.go.dev/github.com/anthropics/anthropic-sdk-go/v2">anthropic</a>.<a href="https://pkg.go.dev/github.com/anthropics/anthropic-sdk-go/v2#BetaSpendLimitUserScope">BetaSpendLimitUserScope</a>
- <a href="https://pkg.go.dev/github.com/anthropics/anthropic-sdk-go/v2">anthropic</a>.<a href="https://pkg.go.dev/github.com/anthropics/anthropic-sdk-go/v2#BetaSpendLimitWorkspaceScope">BetaSpendLimitWorkspaceScope</a>
- <a href="https://pkg.go.dev/github.com/anthropics/anthropic-sdk-go/v2">anthropic</a>.<a href="https://pkg.go.dev/github.com/anthropics/anthropic-sdk-go/v2#BetaSpendLimitsAdminAPIWritesNotEnabledErrorDetails">BetaSpendLimitsAdminAPIWritesNotEnabledErrorDetails</a>
- <a href="https://pkg.go.dev/github.com/anthropics/anthropic-sdk-go/v2">anthropic</a>.<a href="https://pkg.go.dev/github.com/anthropics/anthropic-sdk-go/v2#BetaSpendSummary">BetaSpendSummary</a>
- <a href="https://pkg.go.dev/github.com/anthropics/anthropic-sdk-go/v2">anthropic</a>.<a href="https://pkg.go.dev/github.com/anthropics/anthropic-sdk-go/v2#BetaOrganizationSpendLimitDeleteResponse">BetaOrganizationSpendLimitDeleteResponse</a>

Methods:

- <code title="get /v1/organizations/spend_limits/{spend_limit_id}">client.Beta.Organization.SpendLimits.<a href="https://pkg.go.dev/github.com/anthropics/anthropic-sdk-go/v2#BetaOrganizationSpendLimitService.Get">Get</a>(ctx <a href="https://pkg.go.dev/context">context</a>.<a href="https://pkg.go.dev/context#Context">Context</a>, spendLimitID <a href="https://pkg.go.dev/builtin#string">string</a>) (\*<a href="https://pkg.go.dev/github.com/anthropics/anthropic-sdk-go/v2">anthropic</a>.<a href="https://pkg.go.dev/github.com/anthropics/anthropic-sdk-go/v2#BetaSpendLimit">BetaSpendLimit</a>, <a href="https://pkg.go.dev/builtin#error">error</a>)</code>
- <code title="get /v1/organizations/spend_limits">client.Beta.Organization.SpendLimits.<a href="https://pkg.go.dev/github.com/anthropics/anthropic-sdk-go/v2#BetaOrganizationSpendLimitService.List">List</a>(ctx <a href="https://pkg.go.dev/context">context</a>.<a href="https://pkg.go.dev/context#Context">Context</a>, params <a href="https://pkg.go.dev/github.com/anthropics/anthropic-sdk-go/v2">anthropic</a>.<a href="https://pkg.go.dev/github.com/anthropics/anthropic-sdk-go/v2#BetaOrganizationSpendLimitListParams">BetaOrganizationSpendLimitListParams</a>) (\*<a href="https://pkg.go.dev/github.com/anthropics/anthropic-sdk-go/v2/packages/pagination">pagination</a>.<a href="https://pkg.go.dev/github.com/anthropics/anthropic-sdk-go/v2/packages/pagination#PageCursor">PageCursor</a>[<a href="https://pkg.go.dev/github.com/anthropics/anthropic-sdk-go/v2">anthropic</a>.<a href="https://pkg.go.dev/github.com/anthropics/anthropic-sdk-go/v2#BetaSpendLimit">BetaSpendLimit</a>], <a href="https://pkg.go.dev/builtin#error">error</a>)</code>
- <code title="delete /v1/organizations/spend_limits/{spend_limit_id}">client.Beta.Organization.SpendLimits.<a href="https://pkg.go.dev/github.com/anthropics/anthropic-sdk-go/v2#BetaOrganizationSpendLimitService.Delete">Delete</a>(ctx <a href="https://pkg.go.dev/context">context</a>.<a href="https://pkg.go.dev/context#Context">Context</a>, spendLimitID <a href="https://pkg.go.dev/builtin#string">string</a>) (\*<a href="https://pkg.go.dev/github.com/anthropics/anthropic-sdk-go/v2">anthropic</a>.<a href="https://pkg.go.dev/github.com/anthropics/anthropic-sdk-go/v2#BetaOrganizationSpendLimitDeleteResponse">BetaOrganizationSpendLimitDeleteResponse</a>, <a href="https://pkg.go.dev/builtin#error">error</a>)</code>
- <code title="post /v1/organizations/spend_limits">client.Beta.Organization.SpendLimits.<a href="https://pkg.go.dev/github.com/anthropics/anthropic-sdk-go/v2#BetaOrganizationSpendLimitService.Set">Set</a>(ctx <a href="https://pkg.go.dev/context">context</a>.<a href="https://pkg.go.dev/context#Context">Context</a>, params <a href="https://pkg.go.dev/github.com/anthropics/anthropic-sdk-go/v2">anthropic</a>.<a href="https://pkg.go.dev/github.com/anthropics/anthropic-sdk-go/v2#BetaOrganizationSpendLimitSetParams">BetaOrganizationSpendLimitSetParams</a>) (\*<a href="https://pkg.go.dev/github.com/anthropics/anthropic-sdk-go/v2">anthropic</a>.<a href="https://pkg.go.dev/github.com/anthropics/anthropic-sdk-go/v2#BetaSpendLimit">BetaSpendLimit</a>, <a href="https://pkg.go.dev/builtin#error">error</a>)</code>
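
`Get` and `Delete` both take a `spendLimitID`, so a caller can read a limit before removing it and keep the old value for auditing or for a later `Set`. A minimal sketch under that assumption; `deleteWithBackup`, `deleteDemo`, the `fake*` types, and the ID string are hypothetical and only mirror the argument and return shapes listed above.

```go
package main

import (
	"context"
	"fmt"
)

// deleteWithBackup (hypothetical helper) fetches a record, deletes it, and
// returns the fetched copy. Nothing is deleted if the fetch fails.
func deleteWithBackup[L, D any](ctx context.Context, id string,
	get func(context.Context, string) (*L, error),
	del func(context.Context, string) (*D, error),
) (*L, error) {
	backup, err := get(ctx, id)
	if err != nil {
		return nil, fmt.Errorf("get %s: %w", id, err)
	}
	if _, err := del(ctx, id); err != nil {
		return nil, fmt.Errorf("delete %s: %w", id, err)
	}
	return backup, nil
}

// Hypothetical stand-ins for BetaSpendLimit and the delete response.
type fakeLimit struct{ ID string }
type fakeDeleted struct{ ID string }

// fakeService is a hypothetical in-memory replacement for the SpendLimits service.
type fakeService struct{ limits map[string]*fakeLimit }

func (s *fakeService) Get(_ context.Context, id string) (*fakeLimit, error) {
	limit, ok := s.limits[id]
	if !ok {
		return nil, fmt.Errorf("not found")
	}
	return limit, nil
}

func (s *fakeService) Delete(_ context.Context, id string) (*fakeDeleted, error) {
	delete(s.limits, id)
	return &fakeDeleted{ID: id}, nil
}

// deleteDemo returns the backup and the number of limits left afterwards.
func deleteDemo(id string) (*fakeLimit, int, error) {
	svc := &fakeService{limits: map[string]*fakeLimit{"limit-1": {ID: "limit-1"}}}
	backup, err := deleteWithBackup(context.Background(), id, svc.Get, svc.Delete)
	return backup, len(svc.limits), err
}

func main() {
	backup, remaining, err := deleteDemo("limit-1")
	if err != nil {
		panic(err)
	}
	fmt.Println(backup.ID, remaining) // limit-1 0
}
```

If the SDK methods accept additional arguments not shown in the signatures above, wrap `client.Beta.Organization.SpendLimits.Get` and `Delete` in small closures before passing them in.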

#### Effective

Methods:

- <code title="get /v1/organizations/spend_limits/effective">client.Beta.Organization.SpendLimits.Effective.<a href="https://pkg.go.dev/github.com/anthropics/anthropic-sdk-go/v2#BetaOrganizationSpendLimitEffectiveService.List">List</a>(ctx <a href="https://pkg.go.dev/context">context</a>.<a href="https://pkg.go.dev/context#Context">Context</a>, query <a href="https://pkg.go.dev/github.com/anthropics/anthropic-sdk-go/v2">anthropic</a>.<a href="https://pkg.go.dev/github.com/anthropics/anthropic-sdk-go/v2#BetaOrganizationSpendLimitEffectiveListParams">BetaOrganizationSpendLimitEffectiveListParams</a>) (\*<a href="https://pkg.go.dev/github.com/anthropics/anthropic-sdk-go/v2/packages/pagination">pagination</a>.<a href="https://pkg.go.dev/github.com/anthropics/anthropic-sdk-go/v2/packages/pagination#PageCursor">PageCursor</a>[<a href="https://pkg.go.dev/github.com/anthropics/anthropic-sdk-go/v2">anthropic</a>.<a href="https://pkg.go.dev/github.com/anthropics/anthropic-sdk-go/v2#BetaSpendSummary">BetaSpendSummary</a>], <a href="https://pkg.go.dev/builtin#error">error</a>)</code>

#### IncreaseRequests

Params Types:

- <a href="https://pkg.go.dev/github.com/anthropics/anthropic-sdk-go/v2">anthropic</a>.<a href="https://pkg.go.dev/github.com/anthropics/anthropic-sdk-go/v2#BetaSpendLimitIncreaseRequestStatus">BetaSpendLimitIncreaseRequestStatus</a>

Response Types:

- <a href="https://pkg.go.dev/github.com/anthropics/anthropic-sdk-go/v2">anthropic</a>.<a href="https://pkg.go.dev/github.com/anthropics/anthropic-sdk-go/v2#BetaSpendLimitIncreaseRequest">BetaSpendLimitIncreaseRequest</a>
- <a href="https://pkg.go.dev/github.com/anthropics/anthropic-sdk-go/v2">anthropic</a>.<a href="https://pkg.go.dev/github.com/anthropics/anthropic-sdk-go/v2#BetaSpendLimitIncreaseRequestActorUnion">BetaSpendLimitIncreaseRequestActorUnion</a>
- <a href="https://pkg.go.dev/github.com/anthropics/anthropic-sdk-go/v2">anthropic</a>.<a href="https://pkg.go.dev/github.com/anthropics/anthropic-sdk-go/v2#BetaSpendLimitIncreaseRequestAutoApprovalResolution">BetaSpendLimitIncreaseRequestAutoApprovalResolution</a>
- <a href="https://pkg.go.dev/github.com/anthropics/anthropic-sdk-go/v2">anthropic</a>.<a href="https://pkg.go.dev/github.com/anthropics/anthropic-sdk-go/v2#BetaSpendLimitIncreaseRequestDecisionResolution">BetaSpendLimitIncreaseRequestDecisionResolution</a>
- <a href="https://pkg.go.dev/github.com/anthropics/anthropic-sdk-go/v2">anthropic</a>.<a href="https://pkg.go.dev/github.com/anthropics/anthropic-sdk-go/v2#BetaSpendLimitIncreaseRequestResolutionUnion">BetaSpendLimitIncreaseRequestResolutionUnion</a>
- <a href="https://pkg.go.dev/github.com/anthropics/anthropic-sdk-go/v2">anthropic</a>.<a href="https://pkg.go.dev/github.com/anthropics/anthropic-sdk-go/v2#BetaSpendLimitIncreaseRequestResolvedByUnion">BetaSpendLimitIncreaseRequestResolvedByUnion</a>
- <a href="https://pkg.go.dev/github.com/anthropics/anthropic-sdk-go/v2">anthropic</a>.<a href="https://pkg.go.dev/github.com/anthropics/anthropic-sdk-go/v2#BetaSpendLimitIncreaseRequestStatus">BetaSpendLimitIncreaseRequestStatus</a>
- <a href="https://pkg.go.dev/github.com/anthropics/anthropic-sdk-go/v2">anthropic</a>.<a href="https://pkg.go.dev/github.com/anthropics/anthropic-sdk-go/v2#BetaOrganizationSpendLimitIncreaseRequestApproveResponse">BetaOrganizationSpendLimitIncreaseRequestApproveResponse</a>

Methods:

- <code title="get /v1/organizations/spend_limit_increase_requests/{spend_limit_increase_request_id}">client.Beta.Organization.SpendLimits.IncreaseRequests.<a href="https://pkg.go.dev/github.com/anthropics/anthropic-sdk-go/v2#BetaOrganizationSpendLimitIncreaseRequestService.Get">Get</a>(ctx <a href="https://pkg.go.dev/context">context</a>.<a href="https://pkg.go.dev/context#Context">Context</a>, spendLimitIncreaseRequestID <a href="https://pkg.go.dev/builtin#string">string</a>) (\*<a href="https://pkg.go.dev/github.com/anthropics/anthropic-sdk-go/v2">anthropic</a>.<a href="https://pkg.go.dev/github.com/anthropics/anthropic-sdk-go/v2#BetaSpendLimitIncreaseRequest">BetaSpendLimitIncreaseRequest</a>, <a href="https://pkg.go.dev/builtin#error">error</a>)</code>
- <code title="get /v1/organizations/spend_limit_increase_requests">client.Beta.Organization.SpendLimits.IncreaseRequests.<a href="https://pkg.go.dev/github.com/anthropics/anthropic-sdk-go/v2#BetaOrganizationSpendLimitIncreaseRequestService.List">List</a>(ctx <a href="https://pkg.go.dev/context">context</a>.<a href="https://pkg.go.dev/context#Context">Context</a>, query <a href="https://pkg.go.dev/github.com/anthropics/anthropic-sdk-go/v2">anthropic</a>.<a href="https://pkg.go.dev/github.com/anthropics/anthropic-sdk-go/v2#BetaOrganizationSpendLimitIncreaseRequestListParams">BetaOrganizationSpendLimitIncreaseRequestListParams</a>) (\*<a href="https://pkg.go.dev/github.com/anthropics/anthropic-sdk-go/v2/packages/pagination">pagination</a>.<a href="https://pkg.go.dev/github.com/anthropics/anthropic-sdk-go/v2/packages/pagination#PageCursor">PageCursor</a>[<a href="https://pkg.go.dev/github.com/anthropics/anthropic-sdk-go/v2">anthropic</a>.<a href="https://pkg.go.dev/github.com/anthropics/anthropic-sdk-go/v2#BetaSpendLimitIncreaseRequest">BetaSpendLimitIncreaseRequest</a>], <a href="https://pkg.go.dev/builtin#error">error</a>)</code>
- <code title="post /v1/organizations/spend_limit_increase_requests/{spend_limit_increase_request_id}/approve">client.Beta.Organization.SpendLimits.IncreaseRequests.<a href="https://pkg.go.dev/github.com/anthropics/anthropic-sdk-go/v2#BetaOrganizationSpendLimitIncreaseRequestService.Approve">Approve</a>(ctx <a href="https://pkg.go.dev/context">context</a>.<a href="https://pkg.go.dev/context#Context">Context</a>, spendLimitIncreaseRequestID <a href="https://pkg.go.dev/builtin#string">string</a>, body <a href="https://pkg.go.dev/github.com/anthropics/anthropic-sdk-go/v2">anthropic</a>.<a href="https://pkg.go.dev/github.com/anthropics/anthropic-sdk-go/v2#BetaOrganizationSpendLimitIncreaseRequestApproveParams">BetaOrganizationSpendLimitIncreaseRequestApproveParams</a>) (\*<a href="https://pkg.go.dev/github.com/anthropics/anthropic-sdk-go/v2">anthropic</a>.<a href="https://pkg.go.dev/github.com/anthropics/anthropic-sdk-go/v2#BetaOrganizationSpendLimitIncreaseRequestApproveResponse">BetaOrganizationSpendLimitIncreaseRequestApproveResponse</a>, <a href="https://pkg.go.dev/builtin#error">error</a>)</code>
- <code title="post /v1/organizations/spend_limit_increase_requests/{spend_limit_increase_request_id}/deny">client.Beta.Organization.SpendLimits.IncreaseRequests.<a href="https://pkg.go.dev/github.com/anthropics/anthropic-sdk-go/v2#BetaOrganizationSpendLimitIncreaseRequestService.Deny">Deny</a>(ctx <a href="https://pkg.go.dev/context">context</a>.<a href="https://pkg.go.dev/context#Context">Context</a>, spendLimitIncreaseRequestID <a href="https://pkg.go.dev/builtin#string">string</a>, body <a href="https://pkg.go.dev/github.com/anthropics/anthropic-sdk-go/v2">anthropic</a>.<a href="https://pkg.go.dev/github.com/anthropics/anthropic-sdk-go/v2#BetaOrganizationSpendLimitIncreaseRequestDenyParams">BetaOrganizationSpendLimitIncreaseRequestDenyParams</a>) (\*<a href="https://pkg.go.dev/github.com/anthropics/anthropic-sdk-go/v2">anthropic</a>.<a href="https://pkg.go.dev/github.com/anthropics/anthropic-sdk-go/v2#BetaSpendLimitIncreaseRequest">BetaSpendLimitIncreaseRequest</a>, <a href="https://pkg.go.dev/builtin#error">error</a>)</code>

### RBACGroups

Response Types:

- <a href="https://pkg.go.dev/github.com/anthropics/anthropic-sdk-go/v2">anthropic</a>.<a href="https://pkg.go.dev/github.com/anthropics/anthropic-sdk-go/v2#BetaDeletedRBACGroup">BetaDeletedRBACGroup</a>
- <a href="https://pkg.go.dev/github.com/anthropics/anthropic-sdk-go/v2">anthropic</a>.<a href="https://pkg.go.dev/github.com/anthropics/anthropic-sdk-go/v2#BetaRBACGroup">BetaRBACGroup</a>
- <a href="https://pkg.go.dev/github.com/anthropics/anthropic-sdk-go/v2">anthropic</a>.<a href="https://pkg.go.dev/github.com/anthropics/anthropic-sdk-go/v2#BetaRBACGroupNotFoundErrorDetails">BetaRBACGroupNotFoundErrorDetails</a>

Methods:

- <code title="post /v1/organizations/rbac_groups">client.Beta.Organization.RBACGroups.<a href="https://pkg.go.dev/github.com/anthropics/anthropic-sdk-go/v2#BetaOrganizationRBACGroupService.New">New</a>(ctx <a href="https://pkg.go.dev/context">context</a>.<a href="https://pkg.go.dev/context#Context">Context</a>, body <a href="https://pkg.go.dev/github.com/anthropics/anthropic-sdk-go/v2">anthropic</a>.<a href="https://pkg.go.dev/github.com/anthropics/anthropic-sdk-go/v2#BetaOrganizationRBACGroupNewParams">BetaOrganizationRBACGroupNewParams</a>) (\*<a href="https://pkg.go.dev/github.com/anthropics/anthropic-sdk-go/v2">anthropic</a>.<a href="https://pkg.go.dev/github.com/anthropics/anthropic-sdk-go/v2#BetaRBACGroup">BetaRBACGroup</a>, <a href="https://pkg.go.dev/builtin#error">error</a>)</code>
- <code title="get /v1/organizations/rbac_groups/{rbac_group_id}">client.Beta.Organization.RBACGroups.<a href="https://pkg.go.dev/github.com/anthropics/anthropic-sdk-go/v2#BetaOrganizationRBACGroupService.Get">Get</a>(ctx <a href="https://pkg.go.dev/context">context</a>.<a href="https://pkg.go.dev/context#Context">Context</a>, rbacGroupID <a href="https://pkg.go.dev/builtin#string">string</a>) (\*<a href="https://pkg.go.dev/github.com/anthropics/anthropic-sdk-go/v2">anthropic</a>.<a href="https://pkg.go.dev/github.com/anthropics/anthropic-sdk-go/v2#BetaRBACGroup">BetaRBACGroup</a>, <a href="https://pkg.go.dev/builtin#error">error</a>)</code>
- <code title="post /v1/organizations/rbac_groups/{rbac_group_id}">client.Beta.Organization.RBACGroups.<a href="https://pkg.go.dev/github.com/anthropics/anthropic-sdk-go/v2#BetaOrganizationRBACGroupService.Update">Update</a>(ctx <a href="https://pkg.go.dev/context">context</a>.<a href="https://pkg.go.dev/context#Context">Context</a>, rbacGroupID <a href="https://pkg.go.dev/builtin#string">string</a>, body <a href="https://pkg.go.dev/github.com/anthropics/anthropic-sdk-go/v2">anthropic</a>.<a href="https://pkg.go.dev/github.com/anthropics/anthropic-sdk-go/v2#BetaOrganizationRBACGroupUpdateParams">BetaOrganizationRBACGroupUpdateParams</a>) (\*<a href="https://pkg.go.dev/github.com/anthropics/anthropic-sdk-go/v2">anthropic</a>.<a href="https://pkg.go.dev/github.com/anthropics/anthropic-sdk-go/v2#BetaRBACGroup">BetaRBACGroup</a>, <a href="https://pkg.go.dev/builtin#error">error</a>)</code>
- <code title="get /v1/organizations/rbac_groups">client.Beta.Organization.RBACGroups.<a href="https://pkg.go.dev/github.com/anthropics/anthropic-sdk-go/v2#BetaOrganizationRBACGroupService.List">List</a>(ctx <a href="https://pkg.go.dev/context">context</a>.<a href="https://pkg.go.dev/context#Context">Context</a>, query <a href="https://pkg.go.dev/github.com/anthropics/anthropic-sdk-go/v2">anthropic</a>.<a href="https://pkg.go.dev/github.com/anthropics/anthropic-sdk-go/v2#BetaOrganizationRBACGroupListParams">BetaOrganizationRBACGroupListParams</a>) (\*<a href="https://pkg.go.dev/github.com/anthropics/anthropic-sdk-go/v2/packages/pagination">pagination</a>.<a href="https://pkg.go.dev/github.com/anthropics/anthropic-sdk-go/v2/packages/pagination#PageCursor">PageCursor</a>[<a href="https://pkg.go.dev/github.com/anthropics/anthropic-sdk-go/v2">anthropic</a>.<a href="https://pkg.go.dev/github.com/anthropics/anthropic-sdk-go/v2#BetaRBACGroup">BetaRBACGroup</a>], <a href="https://pkg.go.dev/builtin#error">error</a>)</code>
- <code title="delete /v1/organizations/rbac_groups/{rbac_group_id}">client.Beta.Organization.RBACGroups.<a href="https://pkg.go.dev/github.com/anthropics/anthropic-sdk-go/v2#BetaOrganizationRBACGroupService.Delete">Delete</a>(ctx <a href="https://pkg.go.dev/context">context</a>.<a href="https://pkg.go.dev/context#Context">Context</a>, rbacGroupID <a href="https://pkg.go.dev/builtin#string">string</a>) (\*<a href="https://pkg.go.dev/github.com/anthropics/anthropic-sdk-go/v2">anthropic</a>.<a href="https://pkg.go.dev/github.com/anthropics/anthropic-sdk-go/v2#BetaDeletedRBACGroup">BetaDeletedRBACGroup</a>, <a href="https://pkg.go.dev/builtin#error">error</a>)</code>

#### Members

Response Types:

- <a href="https://pkg.go.dev/github.com/anthropics/anthropic-sdk-go/v2">anthropic</a>.<a href="https://pkg.go.dev/github.com/anthropics/anthropic-sdk-go/v2#BetaDeletedRBACGroupMember">BetaDeletedRBACGroupMember</a>
- <a href="https://pkg.go.dev/github.com/anthropics/anthropic-sdk-go/v2">anthropic</a>.<a href="https://pkg.go.dev/github.com/anthropics/anthropic-sdk-go/v2#BetaRBACGroupMember">BetaRBACGroupMember</a>

Methods:

- <code title="get /v1/organizations/rbac_groups/{rbac_group_id}/members">client.Beta.Organization.RBACGroups.Members.<a href="https://pkg.go.dev/github.com/anthropics/anthropic-sdk-go/v2#BetaOrganizationRBACGroupMemberService.List">List</a>(ctx <a href="https://pkg.go.dev/context">context</a>.<a href="https://pkg.go.dev/context#Context">Context</a>, rbacGroupID <a href="https://pkg.go.dev/builtin#string">string</a>, query <a href="https://pkg.go.dev/github.com/anthropics/anthropic-sdk-go/v2">anthropic</a>.<a href="https://pkg.go.dev/github.com/anthropics/anthropic-sdk-go/v2#BetaOrganizationRBACGroupMemberListParams">BetaOrganizationRBACGroupMemberListParams</a>) (\*<a href="https://pkg.go.dev/github.com/anthropics/anthropic-sdk-go/v2/packages/pagination">pagination</a>.<a href="https://pkg.go.dev/github.com/anthropics/anthropic-sdk-go/v2/packages/pagination#PageCursor">PageCursor</a>[<a href="https://pkg.go.dev/github.com/anthropics/anthropic-sdk-go/v2">anthropic</a>.<a href="https://pkg.go.dev/github.com/anthropics/anthropic-sdk-go/v2#BetaRBACGroupMember">BetaRBACGroupMember</a>], <a href="https://pkg.go.dev/builtin#error">error</a>)</code>
- <code title="post /v1/organizations/rbac_groups/{rbac_group_id}/members">client.Beta.Organization.RBACGroups.Members.<a href="https://pkg.go.dev/github.com/anthropics/anthropic-sdk-go/v2#BetaOrganizationRBACGroupMemberService.Add">Add</a>(ctx <a href="https://pkg.go.dev/context">context</a>.<a href="https://pkg.go.dev/context#Context">Context</a>, rbacGroupID <a href="https://pkg.go.dev/builtin#string">string</a>, body <a href="https://pkg.go.dev/github.com/anthropics/anthropic-sdk-go/v2">anthropic</a>.<a href="https://pkg.go.dev/github.com/anthropics/anthropic-sdk-go/v2#BetaOrganizationRBACGroupMemberAddParams">BetaOrganizationRBACGroupMemberAddParams</a>) (\*<a href="https://pkg.go.dev/github.com/anthropics/anthropic-sdk-go/v2">anthropic</a>.<a href="https://pkg.go.dev/github.com/anthropics/anthropic-sdk-go/v2#BetaRBACGroupMember">BetaRBACGroupMember</a>, <a href="https://pkg.go.dev/builtin#error">error</a>)</code>
- <code title="delete /v1/organizations/rbac_groups/{rbac_group_id}/members/{user_id}">client.Beta.Organization.RBACGroups.Members.<a href="https://pkg.go.dev/github.com/anthropics/anthropic-sdk-go/v2#BetaOrganizationRBACGroupMemberService.Remove">Remove</a>(ctx <a href="https://pkg.go.dev/context">context</a>.<a href="https://pkg.go.dev/context#Context">Context</a>, userID <a href="https://pkg.go.dev/builtin#string">string</a>, body <a href="https://pkg.go.dev/github.com/anthropics/anthropic-sdk-go/v2">anthropic</a>.<a href="https://pkg.go.dev/github.com/anthropics/anthropic-sdk-go/v2#BetaOrganizationRBACGroupMemberRemoveParams">BetaOrganizationRBACGroupMemberRemoveParams</a>) (\*<a href="https://pkg.go.dev/github.com/anthropics/anthropic-sdk-go/v2">anthropic</a>.<a href="https://pkg.go.dev/github.com/anthropics/anthropic-sdk-go/v2#BetaDeletedRBACGroupMember">BetaDeletedRBACGroupMember</a>, <a href="https://pkg.go.dev/builtin#error">error</a>)</code>
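
The `Remove` route has two path parameters, but the method takes only `userID` positionally, so the group ID presumably travels in `BetaOrganizationRBACGroupMemberRemoveParams`. This sketch shows how the two values would combine into the route. The `removeParams` type, its `RBACGroupID` field, the `removeMemberPath` helper, and the sample IDs are hypothetical stand-ins, not SDK code.

```go
package main

import (
	"errors"
	"fmt"
	"net/url"
)

// removeParams is a hypothetical stand-in for the SDK params struct.
// Assumption: the parent group ID is carried in a field like this one.
type removeParams struct {
	RBACGroupID string
}

// removeMemberPath (hypothetical) fills both path parameters of the delete route.
func removeMemberPath(userID string, body removeParams) (string, error) {
	if body.RBACGroupID == "" || userID == "" {
		return "", errors.New("both the group ID and the user ID are required")
	}
	// Escape each value so it stays a single path segment.
	return fmt.Sprintf("/v1/organizations/rbac_groups/%s/members/%s",
		url.PathEscape(body.RBACGroupID), url.PathEscape(userID)), nil
}

func main() {
	path, err := removeMemberPath("user-7", removeParams{RBACGroupID: "group-1"})
	if err != nil {
		panic(err)
	}
	fmt.Println(path) // /v1/organizations/rbac_groups/group-1/members/user-7
}
```

`Plugins.Versions.Get`, `Plugins.Versions.Download`, `Plugins.InstallationSettings.Update`, and `Plugins.InstallationSettings.Remove` have the same shape: only the last path parameter is positional.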

### RBACRoles

Response Types:

- <a href="https://pkg.go.dev/github.com/anthropics/anthropic-sdk-go/v2">anthropic</a>.<a href="https://pkg.go.dev/github.com/anthropics/anthropic-sdk-go/v2#BetaRBACRole">BetaRBACRole</a>
- <a href="https://pkg.go.dev/github.com/anthropics/anthropic-sdk-go/v2">anthropic</a>.<a href="https://pkg.go.dev/github.com/anthropics/anthropic-sdk-go/v2#BetaRBACRoleSourceUnion">BetaRBACRoleSourceUnion</a>
- <a href="https://pkg.go.dev/github.com/anthropics/anthropic-sdk-go/v2">anthropic</a>.<a href="https://pkg.go.dev/github.com/anthropics/anthropic-sdk-go/v2#BetaRBACRoleSourceBuiltIn">BetaRBACRoleSourceBuiltIn</a>
- <a href="https://pkg.go.dev/github.com/anthropics/anthropic-sdk-go/v2">anthropic</a>.<a href="https://pkg.go.dev/github.com/anthropics/anthropic-sdk-go/v2#BetaRBACRoleSourceCustom">BetaRBACRoleSourceCustom</a>

Methods:

- <code title="get /v1/organizations/rbac_roles/{rbac_role_id}">client.Beta.Organization.RBACRoles.<a href="https://pkg.go.dev/github.com/anthropics/anthropic-sdk-go/v2#BetaOrganizationRBACRoleService.Get">Get</a>(ctx <a href="https://pkg.go.dev/context">context</a>.<a href="https://pkg.go.dev/context#Context">Context</a>, rbacRoleID <a href="https://pkg.go.dev/builtin#string">string</a>) (\*<a href="https://pkg.go.dev/github.com/anthropics/anthropic-sdk-go/v2">anthropic</a>.<a href="https://pkg.go.dev/github.com/anthropics/anthropic-sdk-go/v2#BetaRBACRole">BetaRBACRole</a>, <a href="https://pkg.go.dev/builtin#error">error</a>)</code>
- <code title="get /v1/organizations/rbac_roles">client.Beta.Organization.RBACRoles.<a href="https://pkg.go.dev/github.com/anthropics/anthropic-sdk-go/v2#BetaOrganizationRBACRoleService.List">List</a>(ctx <a href="https://pkg.go.dev/context">context</a>.<a href="https://pkg.go.dev/context#Context">Context</a>, query <a href="https://pkg.go.dev/github.com/anthropics/anthropic-sdk-go/v2">anthropic</a>.<a href="https://pkg.go.dev/github.com/anthropics/anthropic-sdk-go/v2#BetaOrganizationRBACRoleListParams">BetaOrganizationRBACRoleListParams</a>) (\*<a href="https://pkg.go.dev/github.com/anthropics/anthropic-sdk-go/v2/packages/pagination">pagination</a>.<a href="https://pkg.go.dev/github.com/anthropics/anthropic-sdk-go/v2/packages/pagination#PageCursor">PageCursor</a>[<a href="https://pkg.go.dev/github.com/anthropics/anthropic-sdk-go/v2">anthropic</a>.<a href="https://pkg.go.dev/github.com/anthropics/anthropic-sdk-go/v2#BetaRBACRole">BetaRBACRole</a>], <a href="https://pkg.go.dev/builtin#error">error</a>)</code>
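
The type names suggest that `BetaRBACRoleSourceUnion` holds either a `BetaRBACRoleSourceBuiltIn` or a `BetaRBACRoleSourceCustom`. Assuming so, a type switch is one way to branch on the variant. In this sketch, `sourceBuiltIn`, `sourceCustom`, and `describeSource` are hypothetical stand-ins; how the variant is extracted from the real union is left to the SDK documentation.

```go
package main

import "fmt"

// Hypothetical stand-ins for the two assumed variants of the source union.
type sourceBuiltIn struct{}
type sourceCustom struct{}

// describeSource (hypothetical) labels a role source by its concrete type.
func describeSource(variant any) string {
	switch variant.(type) {
	case sourceBuiltIn:
		return "built-in"
	case sourceCustom:
		return "custom"
	default:
		// Reached for any variant this code does not recognize.
		return "unknown"
	}
}

func main() {
	fmt.Println(describeSource(sourceBuiltIn{})) // built-in
	fmt.Println(describeSource(sourceCustom{}))  // custom
}
```

The `default` branch keeps the caller working if the union later gains another variant.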

#### Permissions

Response Types:

- <a href="https://pkg.go.dev/github.com/anthropics/anthropic-sdk-go/v2">anthropic</a>.<a href="https://pkg.go.dev/github.com/anthropics/anthropic-sdk-go/v2#BetaRBACAllConnectorsPermissionResource">BetaRBACAllConnectorsPermissionResource</a>
- <a href="https://pkg.go.dev/github.com/anthropics/anthropic-sdk-go/v2">anthropic</a>.<a href="https://pkg.go.dev/github.com/anthropics/anthropic-sdk-go/v2#BetaRBACConnectorPermissionResource">BetaRBACConnectorPermissionResource</a>
- <a href="https://pkg.go.dev/github.com/anthropics/anthropic-sdk-go/v2">anthropic</a>.<a href="https://pkg.go.dev/github.com/anthropics/anthropic-sdk-go/v2#BetaRBACConnectorScopePermissionResource">BetaRBACConnectorScopePermissionResource</a>
- <a href="https://pkg.go.dev/github.com/anthropics/anthropic-sdk-go/v2">anthropic</a>.<a href="https://pkg.go.dev/github.com/anthropics/anthropic-sdk-go/v2#BetaRBACConnectorToolPermissionResource">BetaRBACConnectorToolPermissionResource</a>
- <a href="https://pkg.go.dev/github.com/anthropics/anthropic-sdk-go/v2">anthropic</a>.<a href="https://pkg.go.dev/github.com/anthropics/anthropic-sdk-go/v2#BetaRBACOrganizationPermissionResource">BetaRBACOrganizationPermissionResource</a>
- <a href="https://pkg.go.dev/github.com/anthropics/anthropic-sdk-go/v2">anthropic</a>.<a href="https://pkg.go.dev/github.com/anthropics/anthropic-sdk-go/v2#BetaRBACRolePermission">BetaRBACRolePermission</a>

Methods:

- <code title="get /v1/organizations/rbac_roles/{rbac_role_id}/permissions">client.Beta.Organization.RBACRoles.Permissions.<a href="https://pkg.go.dev/github.com/anthropics/anthropic-sdk-go/v2#BetaOrganizationRBACRolePermissionService.List">List</a>(ctx <a href="https://pkg.go.dev/context">context</a>.<a href="https://pkg.go.dev/context#Context">Context</a>, rbacRoleID <a href="https://pkg.go.dev/builtin#string">string</a>, query <a href="https://pkg.go.dev/github.com/anthropics/anthropic-sdk-go/v2">anthropic</a>.<a href="https://pkg.go.dev/github.com/anthropics/anthropic-sdk-go/v2#BetaOrganizationRBACRolePermissionListParams">BetaOrganizationRBACRolePermissionListParams</a>) (\*<a href="https://pkg.go.dev/github.com/anthropics/anthropic-sdk-go/v2/packages/pagination">pagination</a>.<a href="https://pkg.go.dev/github.com/anthropics/anthropic-sdk-go/v2/packages/pagination#PageCursor">PageCursor</a>[<a href="https://pkg.go.dev/github.com/anthropics/anthropic-sdk-go/v2">anthropic</a>.<a href="https://pkg.go.dev/github.com/anthropics/anthropic-sdk-go/v2#BetaRBACRolePermission">BetaRBACRolePermission</a>], <a href="https://pkg.go.dev/builtin#error">error</a>)</code>

### Plugins

Params Types:

- <a href="https://pkg.go.dev/github.com/anthropics/anthropic-sdk-go/v2">anthropic</a>.<a href="https://pkg.go.dev/github.com/anthropics/anthropic-sdk-go/v2#BetaPluginInstallationPreference">BetaPluginInstallationPreference</a>
- <a href="https://pkg.go.dev/github.com/anthropics/anthropic-sdk-go/v2">anthropic</a>.<a href="https://pkg.go.dev/github.com/anthropics/anthropic-sdk-go/v2#BetaPluginOwnerType">BetaPluginOwnerType</a>

Response Types:

- <a href="https://pkg.go.dev/github.com/anthropics/anthropic-sdk-go/v2">anthropic</a>.<a href="https://pkg.go.dev/github.com/anthropics/anthropic-sdk-go/v2#BetaDeletedPlugin">BetaDeletedPlugin</a>
- <a href="https://pkg.go.dev/github.com/anthropics/anthropic-sdk-go/v2">anthropic</a>.<a href="https://pkg.go.dev/github.com/anthropics/anthropic-sdk-go/v2#BetaPlugin">BetaPlugin</a>
- <a href="https://pkg.go.dev/github.com/anthropics/anthropic-sdk-go/v2">anthropic</a>.<a href="https://pkg.go.dev/github.com/anthropics/anthropic-sdk-go/v2#BetaPluginActorUnion">BetaPluginActorUnion</a>
- <a href="https://pkg.go.dev/github.com/anthropics/anthropic-sdk-go/v2">anthropic</a>.<a href="https://pkg.go.dev/github.com/anthropics/anthropic-sdk-go/v2#BetaPluginAPIActor">BetaPluginAPIActor</a>
- <a href="https://pkg.go.dev/github.com/anthropics/anthropic-sdk-go/v2">anthropic</a>.<a href="https://pkg.go.dev/github.com/anthropics/anthropic-sdk-go/v2#BetaPluginComponent">BetaPluginComponent</a>
- <a href="https://pkg.go.dev/github.com/anthropics/anthropic-sdk-go/v2">anthropic</a>.<a href="https://pkg.go.dev/github.com/anthropics/anthropic-sdk-go/v2#BetaPluginContentScan">BetaPluginContentScan</a>
- <a href="https://pkg.go.dev/github.com/anthropics/anthropic-sdk-go/v2">anthropic</a>.<a href="https://pkg.go.dev/github.com/anthropics/anthropic-sdk-go/v2#BetaPluginInstallationPreference">BetaPluginInstallationPreference</a>
- <a href="https://pkg.go.dev/github.com/anthropics/anthropic-sdk-go/v2">anthropic</a>.<a href="https://pkg.go.dev/github.com/anthropics/anthropic-sdk-go/v2#BetaPluginInstallationTargetUnion">BetaPluginInstallationTargetUnion</a>
- <a href="https://pkg.go.dev/github.com/anthropics/anthropic-sdk-go/v2">anthropic</a>.<a href="https://pkg.go.dev/github.com/anthropics/anthropic-sdk-go/v2#BetaPluginOwnerUnion">BetaPluginOwnerUnion</a>
- <a href="https://pkg.go.dev/github.com/anthropics/anthropic-sdk-go/v2">anthropic</a>.<a href="https://pkg.go.dev/github.com/anthropics/anthropic-sdk-go/v2#BetaPluginOwnerOrganization">BetaPluginOwnerOrganization</a>
- <a href="https://pkg.go.dev/github.com/anthropics/anthropic-sdk-go/v2">anthropic</a>.<a href="https://pkg.go.dev/github.com/anthropics/anthropic-sdk-go/v2#BetaPluginOwnerUser">BetaPluginOwnerUser</a>
- <a href="https://pkg.go.dev/github.com/anthropics/anthropic-sdk-go/v2">anthropic</a>.<a href="https://pkg.go.dev/github.com/anthropics/anthropic-sdk-go/v2#BetaPluginReach">BetaPluginReach</a>
- <a href="https://pkg.go.dev/github.com/anthropics/anthropic-sdk-go/v2">anthropic</a>.<a href="https://pkg.go.dev/github.com/anthropics/anthropic-sdk-go/v2#BetaPluginShareTargetUnion">BetaPluginShareTargetUnion</a>
- <a href="https://pkg.go.dev/github.com/anthropics/anthropic-sdk-go/v2">anthropic</a>.<a href="https://pkg.go.dev/github.com/anthropics/anthropic-sdk-go/v2#BetaPluginTargetOrganization">BetaPluginTargetOrganization</a>
- <a href="https://pkg.go.dev/github.com/anthropics/anthropic-sdk-go/v2">anthropic</a>.<a href="https://pkg.go.dev/github.com/anthropics/anthropic-sdk-go/v2#BetaPluginTargetOrganizationMember">BetaPluginTargetOrganizationMember</a>
- <a href="https://pkg.go.dev/github.com/anthropics/anthropic-sdk-go/v2">anthropic</a>.<a href="https://pkg.go.dev/github.com/anthropics/anthropic-sdk-go/v2#BetaPluginTargetRBACGroup">BetaPluginTargetRBACGroup</a>
- <a href="https://pkg.go.dev/github.com/anthropics/anthropic-sdk-go/v2">anthropic</a>.<a href="https://pkg.go.dev/github.com/anthropics/anthropic-sdk-go/v2#BetaPluginUserActor">BetaPluginUserActor</a>

Methods:

- <code title="post /v1/organizations/plugins">client.Beta.Organization.Plugins.<a href="https://pkg.go.dev/github.com/anthropics/anthropic-sdk-go/v2#BetaOrganizationPluginService.New">New</a>(ctx <a href="https://pkg.go.dev/context">context</a>.<a href="https://pkg.go.dev/context#Context">Context</a>, params <a href="https://pkg.go.dev/github.com/anthropics/anthropic-sdk-go/v2">anthropic</a>.<a href="https://pkg.go.dev/github.com/anthropics/anthropic-sdk-go/v2#BetaOrganizationPluginNewParams">BetaOrganizationPluginNewParams</a>) (\*<a href="https://pkg.go.dev/github.com/anthropics/anthropic-sdk-go/v2">anthropic</a>.<a href="https://pkg.go.dev/github.com/anthropics/anthropic-sdk-go/v2#BetaPlugin">BetaPlugin</a>, <a href="https://pkg.go.dev/builtin#error">error</a>)</code>
- <code title="get /v1/organizations/plugins/{plugin_id}">client.Beta.Organization.Plugins.<a href="https://pkg.go.dev/github.com/anthropics/anthropic-sdk-go/v2#BetaOrganizationPluginService.Get">Get</a>(ctx <a href="https://pkg.go.dev/context">context</a>.<a href="https://pkg.go.dev/context#Context">Context</a>, pluginID <a href="https://pkg.go.dev/builtin#string">string</a>, params <a href="https://pkg.go.dev/github.com/anthropics/anthropic-sdk-go/v2">anthropic</a>.<a href="https://pkg.go.dev/github.com/anthropics/anthropic-sdk-go/v2#BetaOrganizationPluginGetParams">BetaOrganizationPluginGetParams</a>) (\*<a href="https://pkg.go.dev/github.com/anthropics/anthropic-sdk-go/v2">anthropic</a>.<a href="https://pkg.go.dev/github.com/anthropics/anthropic-sdk-go/v2#BetaPlugin">BetaPlugin</a>, <a href="https://pkg.go.dev/builtin#error">error</a>)</code>
- <code title="post /v1/organizations/plugins/{plugin_id}">client.Beta.Organization.Plugins.<a href="https://pkg.go.dev/github.com/anthropics/anthropic-sdk-go/v2#BetaOrganizationPluginService.Update">Update</a>(ctx <a href="https://pkg.go.dev/context">context</a>.<a href="https://pkg.go.dev/context#Context">Context</a>, pluginID <a href="https://pkg.go.dev/builtin#string">string</a>, params <a href="https://pkg.go.dev/github.com/anthropics/anthropic-sdk-go/v2">anthropic</a>.<a href="https://pkg.go.dev/github.com/anthropics/anthropic-sdk-go/v2#BetaOrganizationPluginUpdateParams">BetaOrganizationPluginUpdateParams</a>) (\*<a href="https://pkg.go.dev/github.com/anthropics/anthropic-sdk-go/v2">anthropic</a>.<a href="https://pkg.go.dev/github.com/anthropics/anthropic-sdk-go/v2#BetaPlugin">BetaPlugin</a>, <a href="https://pkg.go.dev/builtin#error">error</a>)</code>
- <code title="get /v1/organizations/plugins">client.Beta.Organization.Plugins.<a href="https://pkg.go.dev/github.com/anthropics/anthropic-sdk-go/v2#BetaOrganizationPluginService.List">List</a>(ctx <a href="https://pkg.go.dev/context">context</a>.<a href="https://pkg.go.dev/context#Context">Context</a>, params <a href="https://pkg.go.dev/github.com/anthropics/anthropic-sdk-go/v2">anthropic</a>.<a href="https://pkg.go.dev/github.com/anthropics/anthropic-sdk-go/v2#BetaOrganizationPluginListParams">BetaOrganizationPluginListParams</a>) (\*<a href="https://pkg.go.dev/github.com/anthropics/anthropic-sdk-go/v2/packages/pagination">pagination</a>.<a href="https://pkg.go.dev/github.com/anthropics/anthropic-sdk-go/v2/packages/pagination#PageCursor">PageCursor</a>[<a href="https://pkg.go.dev/github.com/anthropics/anthropic-sdk-go/v2">anthropic</a>.<a href="https://pkg.go.dev/github.com/anthropics/anthropic-sdk-go/v2#BetaPlugin">BetaPlugin</a>], <a href="https://pkg.go.dev/builtin#error">error</a>)</code>
- <code title="delete /v1/organizations/plugins/{plugin_id}">client.Beta.Organization.Plugins.<a href="https://pkg.go.dev/github.com/anthropics/anthropic-sdk-go/v2#BetaOrganizationPluginService.Delete">Delete</a>(ctx <a href="https://pkg.go.dev/context">context</a>.<a href="https://pkg.go.dev/context#Context">Context</a>, pluginID <a href="https://pkg.go.dev/builtin#string">string</a>, body <a href="https://pkg.go.dev/github.com/anthropics/anthropic-sdk-go/v2">anthropic</a>.<a href="https://pkg.go.dev/github.com/anthropics/anthropic-sdk-go/v2#BetaOrganizationPluginDeleteParams">BetaOrganizationPluginDeleteParams</a>) (\*<a href="https://pkg.go.dev/github.com/anthropics/anthropic-sdk-go/v2">anthropic</a>.<a href="https://pkg.go.dev/github.com/anthropics/anthropic-sdk-go/v2#BetaDeletedPlugin">BetaDeletedPlugin</a>, <a href="https://pkg.go.dev/builtin#error">error</a>)</code>

#### Versions

Response Types:

- <a href="https://pkg.go.dev/github.com/anthropics/anthropic-sdk-go/v2">anthropic</a>.<a href="https://pkg.go.dev/github.com/anthropics/anthropic-sdk-go/v2#BetaPluginVersion">BetaPluginVersion</a>

Methods:

- <code title="post /v1/organizations/plugins/{plugin_id}/versions">client.Beta.Organization.Plugins.Versions.<a href="https://pkg.go.dev/github.com/anthropics/anthropic-sdk-go/v2#BetaOrganizationPluginVersionService.New">New</a>(ctx <a href="https://pkg.go.dev/context">context</a>.<a href="https://pkg.go.dev/context#Context">Context</a>, pluginID <a href="https://pkg.go.dev/builtin#string">string</a>, params <a href="https://pkg.go.dev/github.com/anthropics/anthropic-sdk-go/v2">anthropic</a>.<a href="https://pkg.go.dev/github.com/anthropics/anthropic-sdk-go/v2#BetaOrganizationPluginVersionNewParams">BetaOrganizationPluginVersionNewParams</a>) (\*<a href="https://pkg.go.dev/github.com/anthropics/anthropic-sdk-go/v2">anthropic</a>.<a href="https://pkg.go.dev/github.com/anthropics/anthropic-sdk-go/v2#BetaPluginVersion">BetaPluginVersion</a>, <a href="https://pkg.go.dev/builtin#error">error</a>)</code>
- <code title="get /v1/organizations/plugins/{plugin_id}/versions/{version}">client.Beta.Organization.Plugins.Versions.<a href="https://pkg.go.dev/github.com/anthropics/anthropic-sdk-go/v2#BetaOrganizationPluginVersionService.Get">Get</a>(ctx <a href="https://pkg.go.dev/context">context</a>.<a href="https://pkg.go.dev/context#Context">Context</a>, version <a href="https://pkg.go.dev/builtin#string">string</a>, params <a href="https://pkg.go.dev/github.com/anthropics/anthropic-sdk-go/v2">anthropic</a>.<a href="https://pkg.go.dev/github.com/anthropics/anthropic-sdk-go/v2#BetaOrganizationPluginVersionGetParams">BetaOrganizationPluginVersionGetParams</a>) (\*<a href="https://pkg.go.dev/github.com/anthropics/anthropic-sdk-go/v2">anthropic</a>.<a href="https://pkg.go.dev/github.com/anthropics/anthropic-sdk-go/v2#BetaPluginVersion">BetaPluginVersion</a>, <a href="https://pkg.go.dev/builtin#error">error</a>)</code>
- <code title="get /v1/organizations/plugins/{plugin_id}/versions">client.Beta.Organization.Plugins.Versions.<a href="https://pkg.go.dev/github.com/anthropics/anthropic-sdk-go/v2#BetaOrganizationPluginVersionService.List">List</a>(ctx <a href="https://pkg.go.dev/context">context</a>.<a href="https://pkg.go.dev/context#Context">Context</a>, pluginID <a href="https://pkg.go.dev/builtin#string">string</a>, params <a href="https://pkg.go.dev/github.com/anthropics/anthropic-sdk-go/v2">anthropic</a>.<a href="https://pkg.go.dev/github.com/anthropics/anthropic-sdk-go/v2#BetaOrganizationPluginVersionListParams">BetaOrganizationPluginVersionListParams</a>) (\*<a href="https://pkg.go.dev/github.com/anthropics/anthropic-sdk-go/v2/packages/pagination">pagination</a>.<a href="https://pkg.go.dev/github.com/anthropics/anthropic-sdk-go/v2/packages/pagination#PageCursor">PageCursor</a>[<a href="https://pkg.go.dev/github.com/anthropics/anthropic-sdk-go/v2">anthropic</a>.<a href="https://pkg.go.dev/github.com/anthropics/anthropic-sdk-go/v2#BetaPluginVersion">BetaPluginVersion</a>], <a href="https://pkg.go.dev/builtin#error">error</a>)</code>
- <code title="get /v1/organizations/plugins/{plugin_id}/versions/{version}/content">client.Beta.Organization.Plugins.Versions.<a href="https://pkg.go.dev/github.com/anthropics/anthropic-sdk-go/v2#BetaOrganizationPluginVersionService.Download">Download</a>(ctx <a href="https://pkg.go.dev/context">context</a>.<a href="https://pkg.go.dev/context#Context">Context</a>, version <a href="https://pkg.go.dev/builtin#string">string</a>, params <a href="https://pkg.go.dev/github.com/anthropics/anthropic-sdk-go/v2">anthropic</a>.<a href="https://pkg.go.dev/github.com/anthropics/anthropic-sdk-go/v2#BetaOrganizationPluginVersionDownloadParams">BetaOrganizationPluginVersionDownloadParams</a>) (\*<a href="https://pkg.go.dev/net/http">http</a>.<a href="https://pkg.go.dev/net/http#Response">Response</a>, <a href="https://pkg.go.dev/builtin#error">error</a>)</code>

#### InstallationSettings

Response Types:

- <a href="https://pkg.go.dev/github.com/anthropics/anthropic-sdk-go/v2">anthropic</a>.<a href="https://pkg.go.dev/github.com/anthropics/anthropic-sdk-go/v2#BetaDeletedPluginInstallationSetting">BetaDeletedPluginInstallationSetting</a>
- <a href="https://pkg.go.dev/github.com/anthropics/anthropic-sdk-go/v2">anthropic</a>.<a href="https://pkg.go.dev/github.com/anthropics/anthropic-sdk-go/v2#BetaPluginInstallationSetting">BetaPluginInstallationSetting</a>

Methods:

- <code title="post /v1/organizations/plugins/{plugin_id}/installation_settings/{target}">client.Beta.Organization.Plugins.InstallationSettings.<a href="https://pkg.go.dev/github.com/anthropics/anthropic-sdk-go/v2#BetaOrganizationPluginInstallationSettingService.Update">Update</a>(ctx <a href="https://pkg.go.dev/context">context</a>.<a href="https://pkg.go.dev/context#Context">Context</a>, target <a href="https://pkg.go.dev/builtin#string">string</a>, params <a href="https://pkg.go.dev/github.com/anthropics/anthropic-sdk-go/v2">anthropic</a>.<a href="https://pkg.go.dev/github.com/anthropics/anthropic-sdk-go/v2#BetaOrganizationPluginInstallationSettingUpdateParams">BetaOrganizationPluginInstallationSettingUpdateParams</a>) (\*<a href="https://pkg.go.dev/github.com/anthropics/anthropic-sdk-go/v2">anthropic</a>.<a href="https://pkg.go.dev/github.com/anthropics/anthropic-sdk-go/v2#BetaPluginInstallationSetting">BetaPluginInstallationSetting</a>, <a href="https://pkg.go.dev/builtin#error">error</a>)</code>
- <code title="get /v1/organizations/plugins/{plugin_id}/installation_settings">client.Beta.Organization.Plugins.InstallationSettings.<a href="https://pkg.go.dev/github.com/anthropics/anthropic-sdk-go/v2#BetaOrganizationPluginInstallationSettingService.List">List</a>(ctx <a href="https://pkg.go.dev/context">context</a>.<a href="https://pkg.go.dev/context#Context">Context</a>, pluginID <a href="https://pkg.go.dev/builtin#string">string</a>, params <a href="https://pkg.go.dev/github.com/anthropics/anthropic-sdk-go/v2">anthropic</a>.<a href="https://pkg.go.dev/github.com/anthropics/anthropic-sdk-go/v2#BetaOrganizationPluginInstallationSettingListParams">BetaOrganizationPluginInstallationSettingListParams</a>) (\*<a href="https://pkg.go.dev/github.com/anthropics/anthropic-sdk-go/v2/packages/pagination">pagination</a>.<a href="https://pkg.go.dev/github.com/anthropics/anthropic-sdk-go/v2/packages/pagination#PageCursor">PageCursor</a>[<a href="https://pkg.go.dev/github.com/anthropics/anthropic-sdk-go/v2">anthropic</a>.<a href="https://pkg.go.dev/github.com/anthropics/anthropic-sdk-go/v2#BetaPluginInstallationSetting">BetaPluginInstallationSetting</a>], <a href="https://pkg.go.dev/builtin#error">error</a>)</code>
- <code title="delete /v1/organizations/plugins/{plugin_id}/installation_settings/{target}">client.Beta.Organization.Plugins.InstallationSettings.<a href="https://pkg.go.dev/github.com/anthropics/anthropic-sdk-go/v2#BetaOrganizationPluginInstallationSettingService.Remove">Remove</a>(ctx <a href="https://pkg.go.dev/context">context</a>.<a href="https://pkg.go.dev/context#Context">Context</a>, target <a href="https://pkg.go.dev/builtin#string">string</a>, params <a href="https://pkg.go.dev/github.com/anthropics/anthropic-sdk-go/v2">anthropic</a>.<a href="https://pkg.go.dev/github.com/anthropics/anthropic-sdk-go/v2#BetaOrganizationPluginInstallationSettingRemoveParams">BetaOrganizationPluginInstallationSettingRemoveParams</a>) (\*<a href="https://pkg.go.dev/github.com/anthropics/anthropic-sdk-go/v2">anthropic</a>.<a href="https://pkg.go.dev/github.com/anthropics/anthropic-sdk-go/v2#BetaDeletedPluginInstallationSetting">BetaDeletedPluginInstallationSetting</a>, <a href="https://pkg.go.dev/builtin#error">error</a>)</code>

#### Shares

Response Types:

- <a href="https://pkg.go.dev/github.com/anthropics/anthropic-sdk-go/v2">anthropic</a>.<a href="https://pkg.go.dev/github.com/anthropics/anthropic-sdk-go/v2#BetaPluginShare">BetaPluginShare</a>

Methods:

- <code title="get /v1/organizations/plugins/{plugin_id}/shares">client.Beta.Organization.Plugins.Shares.<a href="https://pkg.go.dev/github.com/anthropics/anthropic-sdk-go/v2#BetaOrganizationPluginShareService.List">List</a>(ctx <a href="https://pkg.go.dev/context">context</a>.<a href="https://pkg.go.dev/context#Context">Context</a>, pluginID <a href="https://pkg.go.dev/builtin#string">string</a>, params <a href="https://pkg.go.dev/github.com/anthropics/anthropic-sdk-go/v2">anthropic</a>.<a href="https://pkg.go.dev/github.com/anthropics/anthropic-sdk-go/v2#BetaOrganizationPluginShareListParams">BetaOrganizationPluginShareListParams</a>) (\*<a href="https://pkg.go.dev/github.com/anthropics/anthropic-sdk-go/v2/packages/pagination">pagination</a>.<a href="https://pkg.go.dev/github.com/anthropics/anthropic-sdk-go/v2/packages/pagination#PageCursor">PageCursor</a>[<a href="https://pkg.go.dev/github.com/anthropics/anthropic-sdk-go/v2">anthropic</a>.<a href="https://pkg.go.dev/github.com/anthropics/anthropic-sdk-go/v2#BetaPluginShare">BetaPluginShare</a>], <a href="https://pkg.go.dev/builtin#error">error</a>)</code>

### PluginMarketplaces

Params Types:

- <a href="https://pkg.go.dev/github.com/anthropics/anthropic-sdk-go/v2">anthropic</a>.<a href="https://pkg.go.dev/github.com/anthropics/anthropic-sdk-go/v2#BetaPluginMarketplaceSource">BetaPluginMarketplaceSource</a>

Response Types:

- <a href="https://pkg.go.dev/github.com/anthropics/anthropic-sdk-go/v2">anthropic</a>.<a href="https://pkg.go.dev/github.com/anthropics/anthropic-sdk-go/v2#BetaPluginMarketplace">BetaPluginMarketplace</a>
- <a href="https://pkg.go.dev/github.com/anthropics/anthropic-sdk-go/v2">anthropic</a>.<a href="https://pkg.go.dev/github.com/anthropics/anthropic-sdk-go/v2#BetaPluginMarketplaceSource">BetaPluginMarketplaceSource</a>
- <a href="https://pkg.go.dev/github.com/anthropics/anthropic-sdk-go/v2">anthropic</a>.<a href="https://pkg.go.dev/github.com/anthropics/anthropic-sdk-go/v2#BetaPluginMarketplaceValidationPluginErrorObject">BetaPluginMarketplaceValidationPluginErrorObject</a>
- <a href="https://pkg.go.dev/github.com/anthropics/anthropic-sdk-go/v2">anthropic</a>.<a href="https://pkg.go.dev/github.com/anthropics/anthropic-sdk-go/v2#BetaPluginMarketplaceValidationPluginWarning">BetaPluginMarketplaceValidationPluginWarning</a>
- <a href="https://pkg.go.dev/github.com/anthropics/anthropic-sdk-go/v2">anthropic</a>.<a href="https://pkg.go.dev/github.com/anthropics/anthropic-sdk-go/v2#BetaPluginMarketplaceValidationPluginWarnings">BetaPluginMarketplaceValidationPluginWarnings</a>
- <a href="https://pkg.go.dev/github.com/anthropics/anthropic-sdk-go/v2">anthropic</a>.<a href="https://pkg.go.dev/github.com/anthropics/anthropic-sdk-go/v2#BetaPluginMarketplaceValidationReport">BetaPluginMarketplaceValidationReport</a>

Methods:

- <code title="get /v1/organizations/plugin_marketplaces/{marketplace_id}">client.Beta.Organization.PluginMarketplaces.<a href="https://pkg.go.dev/github.com/anthropics/anthropic-sdk-go/v2#BetaOrganizationPluginMarketplaceService.Get">Get</a>(ctx <a href="https://pkg.go.dev/context">context</a>.<a href="https://pkg.go.dev/context#Context">Context</a>, marketplaceID <a href="https://pkg.go.dev/builtin#string">string</a>, params <a href="https://pkg.go.dev/github.com/anthropics/anthropic-sdk-go/v2">anthropic</a>.<a href="https://pkg.go.dev/github.com/anthropics/anthropic-sdk-go/v2#BetaOrganizationPluginMarketplaceGetParams">BetaOrganizationPluginMarketplaceGetParams</a>) (\*<a href="https://pkg.go.dev/github.com/anthropics/anthropic-sdk-go/v2">anthropic</a>.<a href="https://pkg.go.dev/github.com/anthropics/anthropic-sdk-go/v2#BetaPluginMarketplace">BetaPluginMarketplace</a>, <a href="https://pkg.go.dev/builtin#error">error</a>)</code>
- <code title="post /v1/organizations/plugin_marketplaces/{marketplace_id}">client.Beta.Organization.PluginMarketplaces.<a href="https://pkg.go.dev/github.com/anthropics/anthropic-sdk-go/v2#BetaOrganizationPluginMarketplaceService.Update">Update</a>(ctx <a href="https://pkg.go.dev/context">context</a>.<a href="https://pkg.go.dev/context#Context">Context</a>, marketplaceID <a href="https://pkg.go.dev/builtin#string">string</a>, params <a href="https://pkg.go.dev/github.com/anthropics/anthropic-sdk-go/v2">anthropic</a>.<a href="https://pkg.go.dev/github.com/anthropics/anthropic-sdk-go/v2#BetaOrganizationPluginMarketplaceUpdateParams">BetaOrganizationPluginMarketplaceUpdateParams</a>) (\*<a href="https://pkg.go.dev/github.com/anthropics/anthropic-sdk-go/v2">anthropic</a>.<a href="https://pkg.go.dev/github.com/anthropics/anthropic-sdk-go/v2#BetaPluginMarketplace">BetaPluginMarketplace</a>, <a href="https://pkg.go.dev/builtin#error">error</a>)</code>
- <code title="get /v1/organizations/plugin_marketplaces">client.Beta.Organization.PluginMarketplaces.<a href="https://pkg.go.dev/github.com/anthropics/anthropic-sdk-go/v2#BetaOrganizationPluginMarketplaceService.List">List</a>(ctx <a href="https://pkg.go.dev/context">context</a>.<a href="https://pkg.go.dev/context#Context">Context</a>, params <a href="https://pkg.go.dev/github.com/anthropics/anthropic-sdk-go/v2">anthropic</a>.<a href="https://pkg.go.dev/github.com/anthropics/anthropic-sdk-go/v2#BetaOrganizationPluginMarketplaceListParams">BetaOrganizationPluginMarketplaceListParams</a>) (\*<a href="https://pkg.go.dev/github.com/anthropics/anthropic-sdk-go/v2/packages/pagination">pagination</a>.<a href="https://pkg.go.dev/github.com/anthropics/anthropic-sdk-go/v2/packages/pagination#PageCursor">PageCursor</a>[<a href="https://pkg.go.dev/github.com/anthropics/anthropic-sdk-go/v2">anthropic</a>.<a href="https://pkg.go.dev/github.com/anthropics/anthropic-sdk-go/v2#BetaPluginMarketplace">BetaPluginMarketplace</a>], <a href="https://pkg.go.dev/builtin#error">error</a>)</code>
- <code title="post /v1/organizations/plugin_marketplaces/validate_archive">client.Beta.Organization.PluginMarketplaces.<a href="https://pkg.go.dev/github.com/anthropics/anthropic-sdk-go/v2#BetaOrganizationPluginMarketplaceService.ValidateArchive">ValidateArchive</a>(ctx <a href="https://pkg.go.dev/context">context</a>.<a href="https://pkg.go.dev/context#Context">Context</a>, params <a href="https://pkg.go.dev/github.com/anthropics/anthropic-sdk-go/v2">anthropic</a>.<a href="https://pkg.go.dev/github.com/anthropics/anthropic-sdk-go/v2#BetaOrganizationPluginMarketplaceValidateArchiveParams">BetaOrganizationPluginMarketplaceValidateArchiveParams</a>) (\*<a href="https://pkg.go.dev/github.com/anthropics/anthropic-sdk-go/v2">anthropic</a>.<a href="https://pkg.go.dev/github.com/anthropics/anthropic-sdk-go/v2#BetaPluginMarketplaceValidationReport">BetaPluginMarketplaceValidationReport</a>, <a href="https://pkg.go.dev/builtin#error">error</a>)</code>
- <code title="post /v1/organizations/plugin_marketplaces/validate_repository">client.Beta.Organization.PluginMarketplaces.<a href="https://pkg.go.dev/github.com/anthropics/anthropic-sdk-go/v2#BetaOrganizationPluginMarketplaceService.ValidateRepository">ValidateRepository</a>(ctx <a href="https://pkg.go.dev/context">context</a>.<a href="https://pkg.go.dev/context#Context">Context</a>, params <a href="https://pkg.go.dev/github.com/anthropics/anthropic-sdk-go/v2">anthropic</a>.<a href="https://pkg.go.dev/github.com/anthropics/anthropic-sdk-go/v2#BetaOrganizationPluginMarketplaceValidateRepositoryParams">BetaOrganizationPluginMarketplaceValidateRepositoryParams</a>) (\*<a href="https://pkg.go.dev/github.com/anthropics/anthropic-sdk-go/v2">anthropic</a>.<a href="https://pkg.go.dev/github.com/anthropics/anthropic-sdk-go/v2#BetaPluginMarketplaceValidationReport">BetaPluginMarketplaceValidationReport</a>, <a href="https://pkg.go.dev/builtin#error">error</a>)</code>
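
`ValidateArchive` and `ValidateRepository` both return a `BetaPluginMarketplaceValidationReport`, so a caller can treat them uniformly. A minimal sketch of that idea follows. The `report` type, its `Source` field, and the helpers `validateFunc`, `validateAll`, and `fakeValidator` are hypothetical stand-ins, not SDK names.

```go
package main

import (
	"context"
	"fmt"
)

// report is a hypothetical stand-in for BetaPluginMarketplaceValidationReport,
// whose fields are not listed in this reference.
type report struct{ Source string }

// validateFunc (hypothetical) hides which validation endpoint is called.
type validateFunc func(ctx context.Context) (*report, error)

// validateAll runs the validators in order and stops at the first error.
func validateAll(ctx context.Context, validators ...validateFunc) ([]*report, error) {
	reports := make([]*report, 0, len(validators))
	for i, validate := range validators {
		r, err := validate(ctx)
		if err != nil {
			return nil, fmt.Errorf("validator %d: %w", i, err)
		}
		reports = append(reports, r)
	}
	return reports, nil
}

// fakeValidator returns a canned report instead of calling the API.
func fakeValidator(source string) validateFunc {
	return func(context.Context) (*report, error) {
		return &report{Source: source}, nil
	}
}

func main() {
	reports, err := validateAll(context.Background(), fakeValidator("archive"), fakeValidator("repository"))
	if err != nil {
		panic(err)
	}
	for _, r := range reports {
		fmt.Println(r.Source)
	}
}
```

In real code, each closure would capture its own params struct and call one of the two SDK methods.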

### Academy

#### Enrollments

Response Types:

- <a href="https://pkg.go.dev/github.com/anthropics/anthropic-sdk-go/v2">anthropic</a>.<a href="https://pkg.go.dev/github.com/anthropics/anthropic-sdk-go/v2#BetaAcademyEnrollment">BetaAcademyEnrollment</a>
- <a href="https://pkg.go.dev/github.com/anthropics/anthropic-sdk-go/v2">anthropic</a>.<a href="https://pkg.go.dev/github.com/anthropics/anthropic-sdk-go/v2#BetaAcademyEnrollmentActorUnion">BetaAcademyEnrollmentActorUnion</a>
- <a href="https://pkg.go.dev/github.com/anthropics/anthropic-sdk-go/v2">anthropic</a>.<a href="https://pkg.go.dev/github.com/anthropics/anthropic-sdk-go/v2#BetaAcademyEnrollmentCompletedStatus">BetaAcademyEnrollmentCompletedStatus</a>
- <a href="https://pkg.go.dev/github.com/anthropics/anthropic-sdk-go/v2">anthropic</a>.<a href="https://pkg.go.dev/github.com/anthropics/anthropic-sdk-go/v2#BetaAcademyEnrollmentEnrolledStatus">BetaAcademyEnrollmentEnrolledStatus</a>
- <a href="https://pkg.go.dev/github.com/anthropics/anthropic-sdk-go/v2">anthropic</a>.<a href="https://pkg.go.dev/github.com/anthropics/anthropic-sdk-go/v2#BetaAcademyEnrollmentInProgressStatus">BetaAcademyEnrollmentInProgressStatus</a>
- <a href="https://pkg.go.dev/github.com/anthropics/anthropic-sdk-go/v2">anthropic</a>.<a href="https://pkg.go.dev/github.com/anthropics/anthropic-sdk-go/v2#BetaAcademyEnrollmentStatusUnion">BetaAcademyEnrollmentStatusUnion</a>
- <a href="https://pkg.go.dev/github.com/anthropics/anthropic-sdk-go/v2">anthropic</a>.<a href="https://pkg.go.dev/github.com/anthropics/anthropic-sdk-go/v2#BetaAcademyEnrollmentUserActor">BetaAcademyEnrollmentUserActor</a>
- <a href="https://pkg.go.dev/github.com/anthropics/anthropic-sdk-go/v2">anthropic</a>.<a href="https://pkg.go.dev/github.com/anthropics/anthropic-sdk-go/v2#BetaAcademyEnrollmentWithdrawnStatus">BetaAcademyEnrollmentWithdrawnStatus</a>

Methods:

- <code title="get /v1/organizations/academy/enrollments">client.Beta.Organization.Academy.Enrollments.<a href="https://pkg.go.dev/github.com/anthropics/anthropic-sdk-go/v2#BetaOrganizationAcademyEnrollmentService.List">List</a>(ctx <a href="https://pkg.go.dev/context">context</a>.<a href="https://pkg.go.dev/context#Context">Context</a>, params <a href="https://pkg.go.dev/github.com/anthropics/anthropic-sdk-go/v2">anthropic</a>.<a href="https://pkg.go.dev/github.com/anthropics/anthropic-sdk-go/v2#BetaOrganizationAcademyEnrollmentListParams">BetaOrganizationAcademyEnrollmentListParams</a>) (\*<a href="https://pkg.go.dev/github.com/anthropics/anthropic-sdk-go/v2/packages/pagination">pagination</a>.<a href="https://pkg.go.dev/github.com/anthropics/anthropic-sdk-go/v2/packages/pagination#PageCursor">PageCursor</a>[<a href="https://pkg.go.dev/github.com/anthropics/anthropic-sdk-go/v2">anthropic</a>.<a href="https://pkg.go.dev/github.com/anthropics/anthropic-sdk-go/v2#BetaAcademyEnrollment">BetaAcademyEnrollment</a>], <a href="https://pkg.go.dev/builtin#error">error</a>)</code>
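
`List` returns one `pagination.PageCursor` page rather than a full slice. The sketch below gathers every item across pages using a hypothetical `page` type. It assumes the real type exposes a `Data` slice and a `GetNextPage` method that yields `nil` after the last page; check the `pagination` package documentation to confirm.

```go
package main

import "fmt"

// page is a hypothetical stand-in for pagination.PageCursor.
// Assumption: the real type has a Data field and a similar GetNextPage method.
type page[T any] struct {
	Data []T
	next *page[T]
}

// GetNextPage returns the following page, or nil when none remains.
func (p *page[T]) GetNextPage() (*page[T], error) { return p.next, nil }

// collect walks the pages in order and concatenates their items.
func collect[T any](first *page[T]) ([]T, error) {
	var all []T
	for p := first; p != nil; {
		all = append(all, p.Data...)
		next, err := p.GetNextPage()
		if err != nil {
			return nil, err
		}
		p = next
	}
	return all, nil
}

func main() {
	// Placeholder strings stand in for BetaAcademyEnrollment values.
	first := &page[string]{Data: []string{"a", "b"}, next: &page[string]{Data: []string{"c"}}}
	items, err := collect(first)
	if err != nil {
		panic(err)
	}
	fmt.Println(items) // [a b c]
}
```

Collecting everything holds the whole result in memory; for large organizations, processing each page inside the loop may be preferable.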

### Connectors

Response Types:

- <a href="https://pkg.go.dev/github.com/anthropics/anthropic-sdk-go/v2">anthropic</a>.<a href="https://pkg.go.dev/github.com/anthropics/anthropic-sdk-go/v2#BetaConnector">BetaConnector</a>
- <a href="https://pkg.go.dev/github.com/anthropics/anthropic-sdk-go/v2">anthropic</a>.<a href="https://pkg.go.dev/github.com/anthropics/anthropic-sdk-go/v2#BetaConnectorAPIActor">BetaConnectorAPIActor</a>
- <a href="https://pkg.go.dev/github.com/anthropics/anthropic-sdk-go/v2">anthropic</a>.<a href="https://pkg.go.dev/github.com/anthropics/anthropic-sdk-go/v2#BetaConnectorPreviouslyRemovedErrorDetails">BetaConnectorPreviouslyRemovedErrorDetails</a>
- <a href="https://pkg.go.dev/github.com/anthropics/anthropic-sdk-go/v2">anthropic</a>.<a href="https://pkg.go.dev/github.com/anthropics/anthropic-sdk-go/v2#BetaConnectorRequiresSetupErrorDetails">BetaConnectorRequiresSetupErrorDetails</a>
- <a href="https://pkg.go.dev/github.com/anthropics/anthropic-sdk-go/v2">anthropic</a>.<a href="https://pkg.go.dev/github.com/anthropics/anthropic-sdk-go/v2#BetaConnectorSystemActor">BetaConnectorSystemActor</a>
- <a href="https://pkg.go.dev/github.com/anthropics/anthropic-sdk-go/v2">anthropic</a>.<a href="https://pkg.go.dev/github.com/anthropics/anthropic-sdk-go/v2#BetaConnectorToolPolicy">BetaConnectorToolPolicy</a>
- <a href="https://pkg.go.dev/github.com/anthropics/anthropic-sdk-go/v2">anthropic</a>.<a href="https://pkg.go.dev/github.com/anthropics/anthropic-sdk-go/v2#BetaConnectorUnavailableErrorDetails">BetaConnectorUnavailableErrorDetails</a>
- <a href="https://pkg.go.dev/github.com/anthropics/anthropic-sdk-go/v2">anthropic</a>.<a href="https://pkg.go.dev/github.com/anthropics/anthropic-sdk-go/v2#BetaConnectorUserActor">BetaConnectorUserActor</a>
- <a href="https://pkg.go.dev/github.com/anthropics/anthropic-sdk-go/v2">anthropic</a>.<a href="https://pkg.go.dev/github.com/anthropics/anthropic-sdk-go/v2#BetaDirectoryConnector">BetaDirectoryConnector</a>
- <a href="https://pkg.go.dev/github.com/anthropics/anthropic-sdk-go/v2">anthropic</a>.<a href="https://pkg.go.dev/github.com/anthropics/anthropic-sdk-go/v2#BetaTooManyConnectorsErrorDetails">BetaTooManyConnectorsErrorDetails</a>

Methods:

- <code title="get /v1/organizations/connectors/{connector_id}">client.Beta.Organization.Connectors.<a href="https://pkg.go.dev/github.com/anthropics/anthropic-sdk-go/v2#BetaOrganizationConnectorService.Get">Get</a>(ctx <a href="https://pkg.go.dev/context">context</a>.<a href="https://pkg.go.dev/context#Context">Context</a>, connectorID <a href="https://pkg.go.dev/builtin#string">string</a>, params <a href="https://pkg.go.dev/github.com/anthropics/anthropic-sdk-go/v2">anthropic</a>.<a href="https://pkg.go.dev/github.com/anthropics/anthropic-sdk-go/v2#BetaOrganizationConnectorGetParams">BetaOrganizationConnectorGetParams</a>) (\*<a href="https://pkg.go.dev/github.com/anthropics/anthropic-sdk-go/v2">anthropic</a>.<a href="https://pkg.go.dev/github.com/anthropics/anthropic-sdk-go/v2#BetaConnector">BetaConnector</a>, <a href="https://pkg.go.dev/builtin#error">error</a>)</code>
- <code title="get /v1/organizations/connectors">client.Beta.Organization.Connectors.<a href="https://pkg.go.dev/github.com/anthropics/anthropic-sdk-go/v2#BetaOrganizationConnectorService.List">List</a>(ctx <a href="https://pkg.go.dev/context">context</a>.<a href="https://pkg.go.dev/context#Context">Context</a>, params <a href="https://pkg.go.dev/github.com/anthropics/anthropic-sdk-go/v2">anthropic</a>.<a href="https://pkg.go.dev/github.com/anthropics/anthropic-sdk-go/v2#BetaOrganizationConnectorListParams">BetaOrganizationConnectorListParams</a>) (\*<a href="https://pkg.go.dev/github.com/anthropics/anthropic-sdk-go/v2/packages/pagination">pagination</a>.<a href="https://pkg.go.dev/github.com/anthropics/anthropic-sdk-go/v2/packages/pagination#PageCursor">PageCursor</a>[<a href="https://pkg.go.dev/github.com/anthropics/anthropic-sdk-go/v2">anthropic</a>.<a href="https://pkg.go.dev/github.com/anthropics/anthropic-sdk-go/v2#BetaConnector">BetaConnector</a>], <a href="https://pkg.go.dev/builtin#error">error</a>)</code>
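
`Get` maps to `GET /v1/organizations/connectors/{connector_id}`. As a rough illustration of how the `connectorID` argument fills that route, this sketch builds an equivalent request with the standard library. It is not the SDK's implementation: `connectorPath`, the base URL, and the sample ID are hypothetical, and authentication headers are omitted.

```go
package main

import (
	"context"
	"errors"
	"fmt"
	"net/http"
	"net/url"
)

// connectorPath (hypothetical) substitutes the ID into the documented route,
// escaping it so it stays a single path segment.
func connectorPath(connectorID string) (string, error) {
	if connectorID == "" {
		return "", errors.New("connectorID must not be empty")
	}
	return "/v1/organizations/connectors/" + url.PathEscape(connectorID), nil
}

func main() {
	path, err := connectorPath("conn_123") // hypothetical ID
	if err != nil {
		panic(err)
	}
	// Placeholder base URL; the request is built but never sent.
	req, err := http.NewRequestWithContext(context.Background(), http.MethodGet, "https://example.com"+path, nil)
	if err != nil {
		panic(err)
	}
	fmt.Println(req.Method, req.URL.EscapedPath()) // GET /v1/organizations/connectors/conn_123
}
```

Rejecting an empty ID keeps the path from collapsing into one that resembles the `List` route.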

#### RBACRoles

Response Types:

- <a href="https://pkg.go.dev/github.com/anthropics/anthropic-sdk-go/v2">anthropic</a>.<a href="https://pkg.go.dev/github.com/anthropics/anthropic-sdk-go/v2#BetaConnectorRBACRole">BetaConnectorRBACRole</a>

Methods:

- <code title="get /v1/organizations/connectors/{connector_id}/rbac_roles">client.Beta.Organization.Connectors.RBACRoles.<a href="https://pkg.go.dev/github.com/anthropics/anthropic-sdk-go/v2#BetaOrganizationConnectorRBACRoleService.List">List</a>(ctx <a href="https://pkg.go.dev/context">context</a>.<a href="https://pkg.go.dev/context#Context">Context</a>, connectorID <a href="https://pkg.go.dev/builtin#string">string</a>, params <a href="https://pkg.go.dev/github.com/anthropics/anthropic-sdk-go/v2">anthropic</a>.<a href="https://pkg.go.dev/github.com/anthropics/anthropic-sdk-go/v2#BetaOrganizationConnectorRBACRoleListParams">BetaOrganizationConnectorRBACRoleListParams</a>) (\*<a href="https://pkg.go.dev/github.com/anthropics/anthropic-sdk-go/v2/packages/pagination">pagination</a>.<a href="https://pkg.go.dev/github.com/anthropics/anthropic-sdk-go/v2/packages/pagination#PageCursor">PageCursor</a>[<a href="https://pkg.go.dev/github.com/anthropics/anthropic-sdk-go/v2">anthropic</a>.<a href="https://pkg.go.dev/github.com/anthropics/anthropic-sdk-go/v2#BetaConnectorRBACRole">BetaConnectorRBACRole</a>], <a href="https://pkg.go.dev/builtin#error">error</a>)</code>
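
Because this `List` takes a single `connectorID`, covering several connectors means one call per connector. A minimal sketch follows, assuming roles can be reduced to strings; `listRolesFunc`, `rolesByConnector`, `fakeListRoles`, and all IDs are hypothetical.

```go
package main

import (
	"context"
	"fmt"
)

// listRolesFunc (hypothetical) would wrap Connectors.RBACRoles.List,
// read all pages, and return one string per role.
type listRolesFunc func(ctx context.Context, connectorID string) ([]string, error)

// rolesByConnector calls list once per connector and indexes the results by ID.
func rolesByConnector(ctx context.Context, ids []string, list listRolesFunc) (map[string][]string, error) {
	out := make(map[string][]string, len(ids))
	for _, id := range ids {
		roles, err := list(ctx, id)
		if err != nil {
			return nil, fmt.Errorf("connector %s: %w", id, err)
		}
		out[id] = roles
	}
	return out, nil
}

// fakeListRoles returns canned data in place of an API call.
func fakeListRoles(_ context.Context, connectorID string) ([]string, error) {
	if connectorID == "conn_a" {
		return []string{"role_1", "role_2"}, nil
	}
	return nil, nil
}

func main() {
	roles, err := rolesByConnector(context.Background(), []string{"conn_a", "conn_b"}, fakeListRoles)
	if err != nil {
		panic(err)
	}
	fmt.Println(roles["conn_a"]) // [role_1 role_2]
}
```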

### ConnectorRequests

Params Types:

- <a href="https://pkg.go.dev/github.com/anthropics/anthropic-sdk-go/v2">anthropic</a>.<a href="https://pkg.go.dev/github.com/anthropics/anthropic-sdk-go/v2#BetaConnectorRequestStatus">BetaConnectorRequestStatus</a>

Response Types:

- <a href="https://pkg.go.dev/github.com/anthropics/anthropic-sdk-go/v2">anthropic</a>.<a href="https://pkg.go.dev/github.com/anthropics/anthropic-sdk-go/v2#BetaConnectorRequest">BetaConnectorRequest</a>
- <a href="https://pkg.go.dev/github.com/anthropics/anthropic-sdk-go/v2">anthropic</a>.<a href="https://pkg.go.dev/github.com/anthropics/anthropic-sdk-go/v2#BetaConnectorRequestApprovedErrorDetails">BetaConnectorRequestApprovedErrorDetails</a>
- <a href="https://pkg.go.dev/github.com/anthropics/anthropic-sdk-go/v2">anthropic</a>.<a href="https://pkg.go.dev/github.com/anthropics/anthropic-sdk-go/v2#BetaConnectorRequestDeniedErrorDetails">BetaConnectorRequestDeniedErrorDetails</a>
- <a href="https://pkg.go.dev/github.com/anthropics/anthropic-sdk-go/v2">anthropic</a>.<a href="https://pkg.go.dev/github.com/anthropics/anthropic-sdk-go/v2#BetaConnectorRequestResolvedByUnion">BetaConnectorRequestResolvedByUnion</a>
- <a href="https://pkg.go.dev/github.com/anthropics/anthropic-sdk-go/v2">anthropic</a>.<a href="https://pkg.go.dev/github.com/anthropics/anthropic-sdk-go/v2#BetaConnectorRequestStatus">BetaConnectorRequestStatus</a>
- <a href="https://pkg.go.dev/github.com/anthropics/anthropic-sdk-go/v2">anthropic</a>.<a href="https://pkg.go.dev/github.com/anthropics/anthropic-sdk-go/v2#BetaTooManyConnectorRequestsErrorDetails">BetaTooManyConnectorRequestsErrorDetails</a>

Methods:

- <code title="get /v1/organizations/connector_requests/{directory_connector_id}">client.Beta.Organization.ConnectorRequests.<a href="https://pkg.go.dev/github.com/anthropics/anthropic-sdk-go/v2#BetaOrganizationConnectorRequestService.Get">Get</a>(ctx <a href="https://pkg.go.dev/context">context</a>.<a href="https://pkg.go.dev/context#Context">Context</a>, directoryConnectorID <a href="https://pkg.go.dev/builtin#string">string</a>, params <a href="https://pkg.go.dev/github.com/anthropics/anthropic-sdk-go/v2">anthropic</a>.<a href="https://pkg.go.dev/github.com/anthropics/anthropic-sdk-go/v2#BetaOrganizationConnectorRequestGetParams">BetaOrganizationConnectorRequestGetParams</a>) (\*<a href="https://pkg.go.dev/github.com/anthropics/anthropic-sdk-go/v2">anthropic</a>.<a href="https://pkg.go.dev/github.com/anthropics/anthropic-sdk-go/v2#BetaConnectorRequest">BetaConnectorRequest</a>, <a href="https://pkg.go.dev/builtin#error">error</a>)</code>
- <code title="get /v1/organizations/connector_requests">client.Beta.Organization.ConnectorRequests.<a href="https://pkg.go.dev/github.com/anthropics/anthropic-sdk-go/v2#BetaOrganizationConnectorRequestService.List">List</a>(ctx <a href="https://pkg.go.dev/context">context</a>.<a href="https://pkg.go.dev/context#Context">Context</a>, params <a href="https://pkg.go.dev/github.com/anthropics/anthropic-sdk-go/v2">anthropic</a>.<a href="https://pkg.go.dev/github.com/anthropics/anthropic-sdk-go/v2#BetaOrganizationConnectorRequestListParams">BetaOrganizationConnectorRequestListParams</a>) (\*<a href="https://pkg.go.dev/github.com/anthropics/anthropic-sdk-go/v2/packages/pagination">pagination</a>.<a href="https://pkg.go.dev/github.com/anthropics/anthropic-sdk-go/v2/packages/pagination#PageCursor">PageCursor</a>[<a href="https://pkg.go.dev/github.com/anthropics/anthropic-sdk-go/v2">anthropic</a>.<a href="https://pkg.go.dev/github.com/anthropics/anthropic-sdk-go/v2#BetaConnectorRequest">BetaConnectorRequest</a>], <a href="https://pkg.go.dev/builtin#error">error</a>)</code>
- <code title="post /v1/organizations/connector_requests/{directory_connector_id}/approve">client.Beta.Organization.ConnectorRequests.<a href="https://pkg.go.dev/github.com/anthropics/anthropic-sdk-go/v2#BetaOrganizationConnectorRequestService.Approve">Approve</a>(ctx <a href="https://pkg.go.dev/context">context</a>.<a href="https://pkg.go.dev/context#Context">Context</a>, directoryConnectorID <a href="https://pkg.go.dev/builtin#string">string</a>, body <a href="https://pkg.go.dev/github.com/anthropics/anthropic-sdk-go/v2">anthropic</a>.<a href="https://pkg.go.dev/github.com/anthropics/anthropic-sdk-go/v2#BetaOrganizationConnectorRequestApproveParams">BetaOrganizationConnectorRequestApproveParams</a>) (\*<a href="https://pkg.go.dev/github.com/anthropics/anthropic-sdk-go/v2">anthropic</a>.<a href="https://pkg.go.dev/github.com/anthropics/anthropic-sdk-go/v2#BetaConnectorRequest">BetaConnectorRequest</a>, <a href="https://pkg.go.dev/builtin#error">error</a>)</code>
- <code title="post /v1/organizations/connector_requests/{directory_connector_id}/deny">client.Beta.Organization.ConnectorRequests.<a href="https://pkg.go.dev/github.com/anthropics/anthropic-sdk-go/v2#BetaOrganizationConnectorRequestService.Deny">Deny</a>(ctx <a href="https://pkg.go.dev/context">context</a>.<a href="https://pkg.go.dev/context#Context">Context</a>, directoryConnectorID <a href="https://pkg.go.dev/builtin#string">string</a>, params <a href="https://pkg.go.dev/github.com/anthropics/anthropic-sdk-go/v2">anthropic</a>.<a href="https://pkg.go.dev/github.com/anthropics/anthropic-sdk-go/v2#BetaOrganizationConnectorRequestDenyParams">BetaOrganizationConnectorRequestDenyParams</a>) (\*<a href="https://pkg.go.dev/github.com/anthropics/anthropic-sdk-go/v2">anthropic</a>.<a href="https://pkg.go.dev/github.com/anthropics/anthropic-sdk-go/v2#BetaConnectorRequest">BetaConnectorRequest</a>, <a href="https://pkg.go.dev/builtin#error">error</a>)</code>
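
`Approve` and `Deny` are both keyed by `directoryConnectorID`. One possible way to drive them is from an allowlist, sketched below. The allowlist policy, the simplified `resolver` interface (which drops the params arguments and returned values), `resolve`, and `recorder` are hypothetical.

```go
package main

import (
	"context"
	"fmt"
)

// resolver is a hypothetical, simplified view of the ConnectorRequests service.
type resolver interface {
	Approve(ctx context.Context, directoryConnectorID string) error
	Deny(ctx context.Context, directoryConnectorID string) error
}

// resolve approves allowlisted connectors and denies all others.
func resolve(ctx context.Context, svc resolver, id string, allowed map[string]bool) error {
	if allowed[id] {
		return svc.Approve(ctx, id)
	}
	return svc.Deny(ctx, id)
}

// recorder logs calls instead of contacting the API.
type recorder struct{ calls []string }

func (r *recorder) Approve(_ context.Context, id string) error {
	r.calls = append(r.calls, "approve:"+id)
	return nil
}

func (r *recorder) Deny(_ context.Context, id string) error {
	r.calls = append(r.calls, "deny:"+id)
	return nil
}

func main() {
	rec := &recorder{}
	allowed := map[string]bool{"dir_a": true} // hypothetical IDs
	for _, id := range []string{"dir_a", "dir_b"} {
		if err := resolve(context.Background(), rec, id, allowed); err != nil {
			panic(err)
		}
	}
	fmt.Println(rec.calls) // [approve:dir_a deny:dir_b]
}
```

A narrow interface like this lets the decision logic be tested without network access.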

#### Requesters

Response Types:

- <a href="https://pkg.go.dev/github.com/anthropics/anthropic-sdk-go/v2">anthropic</a>.<a href="https://pkg.go.dev/github.com/anthropics/anthropic-sdk-go/v2#BetaConnectorRequestRequester">BetaConnectorRequestRequester</a>

Methods:

- <code title="get /v1/organizations/connector_requests/{directory_connector_id}/requesters">client.Beta.Organization.ConnectorRequests.Requesters.<a href="https://pkg.go.dev/github.com/anthropics/anthropic-sdk-go/v2#BetaOrganizationConnectorRequestRequesterService.List">List</a>(ctx <a href="https://pkg.go.dev/context">context</a>.<a href="https://pkg.go.dev/context#Context">Context</a>, directoryConnectorID <a href="https://pkg.go.dev/builtin#string">string</a>, params <a href="https://pkg.go.dev/github.com/anthropics/anthropic-sdk-go/v2">anthropic</a>.<a href="https://pkg.go.dev/github.com/anthropics/anthropic-sdk-go/v2#BetaOrganizationConnectorRequestRequesterListParams">BetaOrganizationConnectorRequestRequesterListParams</a>) (\*<a href="https://pkg.go.dev/github.com/anthropics/anthropic-sdk-go/v2/packages/pagination">pagination</a>.<a href="https://pkg.go.dev/github.com/anthropics/anthropic-sdk-go/v2/packages/pagination#PageCursor">PageCursor</a>[<a href="https://pkg.go.dev/github.com/anthropics/anthropic-sdk-go/v2">anthropic</a>.<a href="https://pkg.go.dev/github.com/anthropics/anthropic-sdk-go/v2#BetaConnectorRequestRequester">BetaConnectorRequestRequester</a>], <a href="https://pkg.go.dev/builtin#error">error</a>)</code>
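
Requester lists could, for example, be used to order connector requests by demand. This sketch assumes the results of `List` have already been gathered into a map keyed by `directoryConnectorID`; `rankByRequesters` and the sample IDs are hypothetical.

```go
package main

import (
	"fmt"
	"sort"
)

// rankByRequesters (hypothetical) orders IDs by requester count, highest first,
// breaking ties alphabetically so the output is deterministic.
func rankByRequesters(requesters map[string][]string) []string {
	ids := make([]string, 0, len(requesters))
	for id := range requesters {
		ids = append(ids, id)
	}
	sort.Slice(ids, func(i, j int) bool {
		ni, nj := len(requesters[ids[i]]), len(requesters[ids[j]])
		if ni != nj {
			return ni > nj
		}
		return ids[i] < ids[j]
	})
	return ids
}

func main() {
	// Placeholder strings stand in for BetaConnectorRequestRequester values.
	requesters := map[string][]string{
		"dir_a": {"u1"},
		"dir_b": {"u1", "u2"},
		"dir_c": {"u3"},
	}
	fmt.Println(rankByRequesters(requesters)) // [dir_b dir_a dir_c]
}
```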

### ConnectorRequestBlocks

Response Types:

- <a href="https://pkg.go.dev/github.com/anthropics/anthropic-sdk-go/v2">anthropic</a>.<a href="https://pkg.go.dev/github.com/anthropics/anthropic-sdk-go/v2#BetaBlockNotRecordedErrorDetails">BetaBlockNotRecordedErrorDetails</a>
- <a href="https://pkg.go.dev/github.com/anthropics/anthropic-sdk-go/v2">anthropic</a>.<a href="https://pkg.go.dev/github.com/anthropics/anthropic-sdk-go/v2#BetaBlockNotRemovedErrorDetails">BetaBlockNotRemovedErrorDetails</a>
- <a href="https://pkg.go.dev/github.com/anthropics/anthropic-sdk-go/v2">anthropic</a>.<a href="https://pkg.go.dev/github.com/anthropics/anthropic-sdk-go/v2#BetaConnectorRequestBlock">BetaConnectorRequestBlock</a>
- <a href="https://pkg.go.dev/github.com/anthropics/anthropic-sdk-go/v2">anthropic</a>.<a href="https://pkg.go.dev/github.com/anthropics/anthropic-sdk-go/v2#BetaDeletedConnectorRequestBlock">BetaDeletedConnectorRequestBlock</a>

Methods:

- <code title="get /v1/organizations/connector_request_blocks/{directory_connector_id}">client.Beta.Organization.ConnectorRequestBlocks.<a href="https://pkg.go.dev/github.com/anthropics/anthropic-sdk-go/v2#BetaOrganizationConnectorRequestBlockService.Get">Get</a>(ctx <a href="https://pkg.go.dev/context">context</a>.<a href="https://pkg.go.dev/context#Context">Context</a>, directoryConnectorID <a href="https://pkg.go.dev/builtin#string">string</a>, params <a href="https://pkg.go.dev/github.com/anthropics/anthropic-sdk-go/v2">anthropic</a>.<a href="https://pkg.go.dev/github.com/anthropics/anthropic-sdk-go/v2#BetaOrganizationConnectorRequestBlockGetParams">BetaOrganizationConnectorRequestBlockGetParams</a>) (\*<a href="https://pkg.go.dev/github.com/anthropics/anthropic-sdk-go/v2">anthropic</a>.<a href="https://pkg.go.dev/github.com/anthropics/anthropic-sdk-go/v2#BetaConnectorRequestBlock">BetaConnectorRequestBlock</a>, <a href="https://pkg.go.dev/builtin#error">error</a>)</code>
- <code title="get /v1/organizations/connector_request_blocks">client.Beta.Organization.ConnectorRequestBlocks.<a href="https://pkg.go.dev/github.com/anthropics/anthropic-sdk-go/v2#BetaOrganizationConnectorRequestBlockService.List">List</a>(ctx <a href="https://pkg.go.dev/context">context</a>.<a href="https://pkg.go.dev/context#Context">Context</a>, params <a href="https://pkg.go.dev/github.com/anthropics/anthropic-sdk-go/v2">anthropic</a>.<a href="https://pkg.go.dev/github.com/anthropics/anthropic-sdk-go/v2#BetaOrganizationConnectorRequestBlockListParams">BetaOrganizationConnectorRequestBlockListParams</a>) (\*<a href="https://pkg.go.dev/github.com/anthropics/anthropic-sdk-go/v2/packages/pagination">pagination</a>.<a href="https://pkg.go.dev/github.com/anthropics/anthropic-sdk-go/v2/packages/pagination#PageCursor">PageCursor</a>[<a href="https://pkg.go.dev/github.com/anthropics/anthropic-sdk-go/v2">anthropic</a>.<a href="https://pkg.go.dev/github.com/anthropics/anthropic-sdk-go/v2#BetaConnectorRequestBlock">BetaConnectorRequestBlock</a>], <a href="https://pkg.go.dev/builtin#error">error</a>)</code>
- <code title="delete /v1/organizations/connector_request_blocks/{directory_connector_id}">client.Beta.Organization.ConnectorRequestBlocks.<a href="https://pkg.go.dev/github.com/anthropics/anthropic-sdk-go/v2#BetaOrganizationConnectorRequestBlockService.Delete">Delete</a>(ctx <a href="https://pkg.go.dev/context">context</a>.<a href="https://pkg.go.dev/context#Context">Context</a>, directoryConnectorID <a href="https://pkg.go.dev/builtin#string">string</a>, body <a href="https://pkg.go.dev/github.com/anthropics/anthropic-sdk-go/v2">anthropic</a>.<a href="https://pkg.go.dev/github.com/anthropics/anthropic-sdk-go/v2#BetaOrganizationConnectorRequestBlockDeleteParams">BetaOrganizationConnectorRequestBlockDeleteParams</a>) (\*<a href="https://pkg.go.dev/github.com/anthropics/anthropic-sdk-go/v2">anthropic</a>.<a href="https://pkg.go.dev/github.com/anthropics/anthropic-sdk-go/v2#BetaDeletedConnectorRequestBlock">BetaDeletedConnectorRequestBlock</a>, <a href="https://pkg.go.dev/builtin#error">error</a>)</code>
- <code title="post /v1/organizations/connector_request_blocks/{directory_connector_id}">client.Beta.Organization.ConnectorRequestBlocks.<a href="https://pkg.go.dev/github.com/anthropics/anthropic-sdk-go/v2#BetaOrganizationConnectorRequestBlockService.Set">Set</a>(ctx <a href="https://pkg.go.dev/context">context</a>.<a href="https://pkg.go.dev/context#Context">Context</a>, directoryConnectorID <a href="https://pkg.go.dev/builtin#string">string</a>, body <a href="https://pkg.go.dev/github.com/anthropics/anthropic-sdk-go/v2">anthropic</a>.<a href="https://pkg.go.dev/github.com/anthropics/anthropic-sdk-go/v2#BetaOrganizationConnectorRequestBlockSetParams">BetaOrganizationConnectorRequestBlockSetParams</a>) (\*<a href="https://pkg.go.dev/github.com/anthropics/anthropic-sdk-go/v2">anthropic</a>.<a href="https://pkg.go.dev/github.com/anthropics/anthropic-sdk-go/v2#BetaConnectorRequestBlock">BetaConnectorRequestBlock</a>, <a href="https://pkg.go.dev/builtin#error">error</a>)</code>
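
`List`, `Set`, and `Delete` can be combined to bring the current blocks in line with a desired set. The sketch below computes only the plan, assuming each block is identified by its `directoryConnectorID`; `planBlockChanges`, `difference`, and the sample IDs are hypothetical.

```go
package main

import "fmt"

// difference returns the elements of a that are absent from b, in order.
func difference(a, b []string) []string {
	inB := make(map[string]bool, len(b))
	for _, id := range b {
		inB[id] = true
	}
	var out []string
	for _, id := range a {
		if !inB[id] {
			out = append(out, id)
		}
	}
	return out
}

// planBlockChanges (hypothetical) compares the IDs obtained from List with the
// desired IDs and reports which need Set and which need Delete.
func planBlockChanges(current, desired []string) (toSet, toDelete []string) {
	return difference(desired, current), difference(current, desired)
}

func main() {
	toSet, toDelete := planBlockChanges([]string{"dir_a", "dir_b"}, []string{"dir_b", "dir_c"})
	fmt.Println(toSet, toDelete) // [dir_c] [dir_a]
}
```

Separating the plan from the API calls makes it possible to review the changes before applying them.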

### TelemetryDestinations

Params Types:

- <a href="https://pkg.go.dev/github.com/anthropics/anthropic-sdk-go/v2">anthropic</a>.<a href="https://pkg.go.dev/github.com/anthropics/anthropic-sdk-go/v2#BetaTelemetryDestinationContentMode">BetaTelemetryDestinationContentMode</a>
- <a href="https://pkg.go.dev/github.com/anthropics/anthropic-sdk-go/v2">anthropic</a>.<a href="https://pkg.go.dev/github.com/anthropics/anthropic-sdk-go/v2#BetaTelemetryDestinationStateDisabledParams">BetaTelemetryDestinationStateDisabledParams</a>
- <a href="https://pkg.go.dev/github.com/anthropics/anthropic-sdk-go/v2">anthropic</a>.<a href="https://pkg.go.dev/github.com/anthropics/anthropic-sdk-go/v2#BetaTelemetryDestinationStateEnabledParams">BetaTelemetryDestinationStateEnabledParams</a>
- <a href="https://pkg.go.dev/github.com/anthropics/anthropic-sdk-go/v2">anthropic</a>.<a href="https://pkg.go.dev/github.com/anthropics/anthropic-sdk-go/v2#BetaTelemetryDestinationStateParamsUnion">BetaTelemetryDestinationStateParamsUnion</a>
- <a href="https://pkg.go.dev/github.com/anthropics/anthropic-sdk-go/v2">anthropic</a>.<a href="https://pkg.go.dev/github.com/anthropics/anthropic-sdk-go/v2#BetaTelemetryDestinationTracesParams">BetaTelemetryDestinationTracesParams</a>
- <a href="https://pkg.go.dev/github.com/anthropics/anthropic-sdk-go/v2">anthropic</a>.<a href="https://pkg.go.dev/github.com/anthropics/anthropic-sdk-go/v2#BetaTelemetryDestinationWorkspacesAllParams">BetaTelemetryDestinationWorkspacesAllParams</a>
- <a href="https://pkg.go.dev/github.com/anthropics/anthropic-sdk-go/v2">anthropic</a>.<a href="https://pkg.go.dev/github.com/anthropics/anthropic-sdk-go/v2#BetaTelemetryDestinationWorkspacesExcludeParams">BetaTelemetryDestinationWorkspacesExcludeParams</a>
- <a href="https://pkg.go.dev/github.com/anthropics/anthropic-sdk-go/v2">anthropic</a>.<a href="https://pkg.go.dev/github.com/anthropics/anthropic-sdk-go/v2#BetaTelemetryDestinationWorkspacesIncludeParams">BetaTelemetryDestinationWorkspacesIncludeParams</a>
- <a href="https://pkg.go.dev/github.com/anthropics/anthropic-sdk-go/v2">anthropic</a>.<a href="https://pkg.go.dev/github.com/anthropics/anthropic-sdk-go/v2#BetaTelemetryDestinationWorkspacesParamsUnion">BetaTelemetryDestinationWorkspacesParamsUnion</a>

Response Types:

- <a href="https://pkg.go.dev/github.com/anthropics/anthropic-sdk-go/v2">anthropic</a>.<a href="https://pkg.go.dev/github.com/anthropics/anthropic-sdk-go/v2#BetaDeletedTelemetryDestination">BetaDeletedTelemetryDestination</a>
- <a href="https://pkg.go.dev/github.com/anthropics/anthropic-sdk-go/v2">anthropic</a>.<a href="https://pkg.go.dev/github.com/anthropics/anthropic-sdk-go/v2#BetaTelemetryDestination">BetaTelemetryDestination</a>
- <a href="https://pkg.go.dev/github.com/anthropics/anthropic-sdk-go/v2">anthropic</a>.<a href="https://pkg.go.dev/github.com/anthropics/anthropic-sdk-go/v2#BetaTelemetryDestinationContentMode">BetaTelemetryDestinationContentMode</a>
- <a href="https://pkg.go.dev/github.com/anthropics/anthropic-sdk-go/v2">anthropic</a>.<a href="https://pkg.go.dev/github.com/anthropics/anthropic-sdk-go/v2#BetaTelemetryDestinationDeliveryHealth">BetaTelemetryDestinationDeliveryHealth</a>
- <a href="https://pkg.go.dev/github.com/anthropics/anthropic-sdk-go/v2">anthropic</a>.<a href="https://pkg.go.dev/github.com/anthropics/anthropic-sdk-go/v2#BetaTelemetryDestinationDisabledReasonUnion">BetaTelemetryDestinationDisabledReasonUnion</a>
- <a href="https://pkg.go.dev/github.com/anthropics/anthropic-sdk-go/v2">anthropic</a>.<a href="https://pkg.go.dev/github.com/anthropics/anthropic-sdk-go/v2#BetaTelemetryDestinationDisabledReasonCaller">BetaTelemetryDestinationDisabledReasonCaller</a>
- <a href="https://pkg.go.dev/github.com/anthropics/anthropic-sdk-go/v2">anthropic</a>.<a href="https://pkg.go.dev/github.com/anthropics/anthropic-sdk-go/v2#BetaTelemetryDestinationDisabledReasonInvalidAddress">BetaTelemetryDestinationDisabledReasonInvalidAddress</a>
- <a href="https://pkg.go.dev/github.com/anthropics/anthropic-sdk-go/v2">anthropic</a>.<a href="https://pkg.go.dev/github.com/anthropics/anthropic-sdk-go/v2#BetaTelemetryDestinationDisabledReasonRedirect">BetaTelemetryDestinationDisabledReasonRedirect</a>
- <a href="https://pkg.go.dev/github.com/anthropics/anthropic-sdk-go/v2">anthropic</a>.<a href="https://pkg.go.dev/github.com/anthropics/anthropic-sdk-go/v2#BetaTelemetryDestinationDisabledReasonSustainedFailure">BetaTelemetryDestinationDisabledReasonSustainedFailure</a>
- <a href="https://pkg.go.dev/github.com/anthropics/anthropic-sdk-go/v2">anthropic</a>.<a href="https://pkg.go.dev/github.com/anthropics/anthropic-sdk-go/v2#BetaTelemetryDestinationSignalDeliveryHealth">BetaTelemetryDestinationSignalDeliveryHealth</a>
- <a href="https://pkg.go.dev/github.com/anthropics/anthropic-sdk-go/v2">anthropic</a>.<a href="https://pkg.go.dev/github.com/anthropics/anthropic-sdk-go/v2#BetaTelemetryDestinationStateUnion">BetaTelemetryDestinationStateUnion</a>
- <a href="https://pkg.go.dev/github.com/anthropics/anthropic-sdk-go/v2">anthropic</a>.<a href="https://pkg.go.dev/github.com/anthropics/anthropic-sdk-go/v2#BetaTelemetryDestinationStateDisabled">BetaTelemetryDestinationStateDisabled</a>
- <a href="https://pkg.go.dev/github.com/anthropics/anthropic-sdk-go/v2">anthropic</a>.<a href="https://pkg.go.dev/github.com/anthropics/anthropic-sdk-go/v2#BetaTelemetryDestinationStateEnabled">BetaTelemetryDestinationStateEnabled</a>
- <a href="https://pkg.go.dev/github.com/anthropics/anthropic-sdk-go/v2">anthropic</a>.<a href="https://pkg.go.dev/github.com/anthropics/anthropic-sdk-go/v2#BetaTelemetryDestinationTestFailure">BetaTelemetryDestinationTestFailure</a>
- <a href="https://pkg.go.dev/github.com/anthropics/anthropic-sdk-go/v2">anthropic</a>.<a href="https://pkg.go.dev/github.com/anthropics/anthropic-sdk-go/v2#BetaTelemetryDestinationTestResponse">BetaTelemetryDestinationTestResponse</a>
- <a href="https://pkg.go.dev/github.com/anthropics/anthropic-sdk-go/v2">anthropic</a>.<a href="https://pkg.go.dev/github.com/anthropics/anthropic-sdk-go/v2#BetaTelemetryDestinationTestResultUnion">BetaTelemetryDestinationTestResultUnion</a>
- <a href="https://pkg.go.dev/github.com/anthropics/anthropic-sdk-go/v2">anthropic</a>.<a href="https://pkg.go.dev/github.com/anthropics/anthropic-sdk-go/v2#BetaTelemetryDestinationTestSuccess">BetaTelemetryDestinationTestSuccess</a>
- <a href="https://pkg.go.dev/github.com/anthropics/anthropic-sdk-go/v2">anthropic</a>.<a href="https://pkg.go.dev/github.com/anthropics/anthropic-sdk-go/v2#BetaTelemetryDestinationTraces">BetaTelemetryDestinationTraces</a>
- <a href="https://pkg.go.dev/github.com/anthropics/anthropic-sdk-go/v2">anthropic</a>.<a href="https://pkg.go.dev/github.com/anthropics/anthropic-sdk-go/v2#BetaTelemetryDestinationWorkspacesUnion">BetaTelemetryDestinationWorkspacesUnion</a>
- <a href="https://pkg.go.dev/github.com/anthropics/anthropic-sdk-go/v2">anthropic</a>.<a href="https://pkg.go.dev/github.com/anthropics/anthropic-sdk-go/v2#BetaTelemetryDestinationWorkspacesAll">BetaTelemetryDestinationWorkspacesAll</a>
- <a href="https://pkg.go.dev/github.com/anthropics/anthropic-sdk-go/v2">anthropic</a>.<a href="https://pkg.go.dev/github.com/anthropics/anthropic-sdk-go/v2#BetaTelemetryDestinationWorkspacesExclude">BetaTelemetryDestinationWorkspacesExclude</a>
- <a href="https://pkg.go.dev/github.com/anthropics/anthropic-sdk-go/v2">anthropic</a>.<a href="https://pkg.go.dev/github.com/anthropics/anthropic-sdk-go/v2#BetaTelemetryDestinationWorkspacesInclude">BetaTelemetryDestinationWorkspacesInclude</a>

Methods:

- <code title="post /v1/organizations/telemetry_destinations">client.Beta.Organization.TelemetryDestinations.<a href="https://pkg.go.dev/github.com/anthropics/anthropic-sdk-go/v2#BetaOrganizationTelemetryDestinationService.New">New</a>(ctx <a href="https://pkg.go.dev/context">context</a>.<a href="https://pkg.go.dev/context#Context">Context</a>, params <a href="https://pkg.go.dev/github.com/anthropics/anthropic-sdk-go/v2">anthropic</a>.<a href="https://pkg.go.dev/github.com/anthropics/anthropic-sdk-go/v2#BetaOrganizationTelemetryDestinationNewParams">BetaOrganizationTelemetryDestinationNewParams</a>) (\*<a href="https://pkg.go.dev/github.com/anthropics/anthropic-sdk-go/v2">anthropic</a>.<a href="https://pkg.go.dev/github.com/anthropics/anthropic-sdk-go/v2#BetaTelemetryDestination">BetaTelemetryDestination</a>, <a href="https://pkg.go.dev/builtin#error">error</a>)</code>
- <code title="get /v1/organizations/telemetry_destinations/{destination_id}">client.Beta.Organization.TelemetryDestinations.<a href="https://pkg.go.dev/github.com/anthropics/anthropic-sdk-go/v2#BetaOrganizationTelemetryDestinationService.Get">Get</a>(ctx <a href="https://pkg.go.dev/context">context</a>.<a href="https://pkg.go.dev/context#Context">Context</a>, destinationID <a href="https://pkg.go.dev/builtin#string">string</a>, query <a href="https://pkg.go.dev/github.com/anthropics/anthropic-sdk-go/v2">anthropic</a>.<a href="https://pkg.go.dev/github.com/anthropics/anthropic-sdk-go/v2#BetaOrganizationTelemetryDestinationGetParams">BetaOrganizationTelemetryDestinationGetParams</a>) (\*<a href="https://pkg.go.dev/github.com/anthropics/anthropic-sdk-go/v2">anthropic</a>.<a href="https://pkg.go.dev/github.com/anthropics/anthropic-sdk-go/v2#BetaTelemetryDestination">BetaTelemetryDestination</a>, <a href="https://pkg.go.dev/builtin#error">error</a>)</code>
- <code title="post /v1/organizations/telemetry_destinations/{destination_id}">client.Beta.Organization.TelemetryDestinations.<a href="https://pkg.go.dev/github.com/anthropics/anthropic-sdk-go/v2#BetaOrganizationTelemetryDestinationService.Update">Update</a>(ctx <a href="https://pkg.go.dev/context">context</a>.<a href="https://pkg.go.dev/context#Context">Context</a>, destinationID <a href="https://pkg.go.dev/builtin#string">string</a>, params <a href="https://pkg.go.dev/github.com/anthropics/anthropic-sdk-go/v2">anthropic</a>.<a href="https://pkg.go.dev/github.com/anthropics/anthropic-sdk-go/v2#BetaOrganizationTelemetryDestinationUpdateParams">BetaOrganizationTelemetryDestinationUpdateParams</a>) (\*<a href="https://pkg.go.dev/github.com/anthropics/anthropic-sdk-go/v2">anthropic</a>.<a href="https://pkg.go.dev/github.com/anthropics/anthropic-sdk-go/v2#BetaTelemetryDestination">BetaTelemetryDestination</a>, <a href="https://pkg.go.dev/builtin#error">error</a>)</code>
- <code title="get /v1/organizations/telemetry_destinations">client.Beta.Organization.TelemetryDestinations.<a href="https://pkg.go.dev/github.com/anthropics/anthropic-sdk-go/v2#BetaOrganizationTelemetryDestinationService.List">List</a>(ctx <a href="https://pkg.go.dev/context">context</a>.<a href="https://pkg.go.dev/context#Context">Context</a>, params <a href="https://pkg.go.dev/github.com/anthropics/anthropic-sdk-go/v2">anthropic</a>.<a href="https://pkg.go.dev/github.com/anthropics/anthropic-sdk-go/v2#BetaOrganizationTelemetryDestinationListParams">BetaOrganizationTelemetryDestinationListParams</a>) (\*<a href="https://pkg.go.dev/github.com/anthropics/anthropic-sdk-go/v2/packages/pagination">pagination</a>.<a href="https://pkg.go.dev/github.com/anthropics/anthropic-sdk-go/v2/packages/pagination#PageCursor">PageCursor</a>[<a href="https://pkg.go.dev/github.com/anthropics/anthropic-sdk-go/v2">anthropic</a>.<a href="https://pkg.go.dev/github.com/anthropics/anthropic-sdk-go/v2#BetaTelemetryDestination">BetaTelemetryDestination</a>], <a href="https://pkg.go.dev/builtin#error">error</a>)</code>
- <code title="delete /v1/organizations/telemetry_destinations/{destination_id}">client.Beta.Organization.TelemetryDestinations.<a href="https://pkg.go.dev/github.com/anthropics/anthropic-sdk-go/v2#BetaOrganizationTelemetryDestinationService.Delete">Delete</a>(ctx <a href="https://pkg.go.dev/context">context</a>.<a href="https://pkg.go.dev/context#Context">Context</a>, destinationID <a href="https://pkg.go.dev/builtin#string">string</a>, body <a href="https://pkg.go.dev/github.com/anthropics/anthropic-sdk-go/v2">anthropic</a>.<a href="https://pkg.go.dev/github.com/anthropics/anthropic-sdk-go/v2#BetaOrganizationTelemetryDestinationDeleteParams">BetaOrganizationTelemetryDestinationDeleteParams</a>) (\*<a href="https://pkg.go.dev/github.com/anthropics/anthropic-sdk-go/v2">anthropic</a>.<a href="https://pkg.go.dev/github.com/anthropics/anthropic-sdk-go/v2#BetaDeletedTelemetryDestination">BetaDeletedTelemetryDestination</a>, <a href="https://pkg.go.dev/builtin#error">error</a>)</code>
- <code title="post /v1/organizations/telemetry_destinations/{destination_id}/test">client.Beta.Organization.TelemetryDestinations.<a href="https://pkg.go.dev/github.com/anthropics/anthropic-sdk-go/v2#BetaOrganizationTelemetryDestinationService.Test">Test</a>(ctx <a href="https://pkg.go.dev/context">context</a>.<a href="https://pkg.go.dev/context#Context">Context</a>, destinationID <a href="https://pkg.go.dev/builtin#string">string</a>, body <a href="https://pkg.go.dev/github.com/anthropics/anthropic-sdk-go/v2">anthropic</a>.<a href="https://pkg.go.dev/github.com/anthropics/anthropic-sdk-go/v2#BetaOrganizationTelemetryDestinationTestParams">BetaOrganizationTelemetryDestinationTestParams</a>) (\*<a href="https://pkg.go.dev/github.com/anthropics/anthropic-sdk-go/v2">anthropic</a>.<a href="https://pkg.go.dev/github.com/anthropics/anthropic-sdk-go/v2#BetaTelemetryDestinationTestResponse">BetaTelemetryDestinationTestResponse</a>, <a href="https://pkg.go.dev/builtin#error">error</a>)</code>
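
The routes above can be summarized as a lookup from SDK method name to HTTP verb and path, which may help when reading request logs or writing a test server. This is a minimal sketch: the verbs and paths come from the method list, while `destinationRoute` is a hypothetical helper (not part of the SDK), and escaping the ID with `url.PathEscape` is an assumption.

```go
package main

import (
	"fmt"
	"net/http"
	"net/url"
)

const destinationsPath = "/v1/organizations/telemetry_destinations"

// destinationRoute is a hypothetical helper, not an SDK function. It returns
// the HTTP verb and path listed for a TelemetryDestinations method.
// destinationID is ignored for New and List, which target the collection.
func destinationRoute(method, destinationID string) (verb, path string, err error) {
	// Assumption: the ID is escaped as a single path segment.
	item := destinationsPath + "/" + url.PathEscape(destinationID)

	switch method {
	case "New":
		return http.MethodPost, destinationsPath, nil
	case "List":
		return http.MethodGet, destinationsPath, nil
	case "Get":
		return http.MethodGet, item, nil
	case "Update":
		return http.MethodPost, item, nil
	case "Delete":
		return http.MethodDelete, item, nil
	case "Test":
		return http.MethodPost, item + "/test", nil
	}
	return "", "", fmt.Errorf("unknown method %q", method)
}
```

`Update` is a `POST` to the item path rather than a `PUT` or `PATCH`, so `New`, `Update`, and `Test` differ only by path.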

#### Workspaces

Response Types:

- <a href="https://pkg.go.dev/github.com/anthropics/anthropic-sdk-go/v2">anthropic</a>.<a href="https://pkg.go.dev/github.com/anthropics/anthropic-sdk-go/v2#BetaDeletedTelemetryDestinationWorkspace">BetaDeletedTelemetryDestinationWorkspace</a>
- <a href="https://pkg.go.dev/github.com/anthropics/anthropic-sdk-go/v2">anthropic</a>.<a href="https://pkg.go.dev/github.com/anthropics/anthropic-sdk-go/v2#BetaTelemetryDestinationWorkspace">BetaTelemetryDestinationWorkspace</a>

Methods:

- <code title="get /v1/organizations/telemetry_destinations/{destination_id}/workspaces">client.Beta.Organization.TelemetryDestinations.Workspaces.<a href="https://pkg.go.dev/github.com/anthropics/anthropic-sdk-go/v2#BetaOrganizationTelemetryDestinationWorkspaceService.List">List</a>(ctx <a href="https://pkg.go.dev/context">context</a>.<a href="https://pkg.go.dev/context#Context">Context</a>, destinationID <a href="https://pkg.go.dev/builtin#string">string</a>, params <a href="https://pkg.go.dev/github.com/anthropics/anthropic-sdk-go/v2">anthropic</a>.<a href="https://pkg.go.dev/github.com/anthropics/anthropic-sdk-go/v2#BetaOrganizationTelemetryDestinationWorkspaceListParams">BetaOrganizationTelemetryDestinationWorkspaceListParams</a>) (\*<a href="https://pkg.go.dev/github.com/anthropics/anthropic-sdk-go/v2/packages/pagination">pagination</a>.<a href="https://pkg.go.dev/github.com/anthropics/anthropic-sdk-go/v2/packages/pagination#PageCursor">PageCursor</a>[<a href="https://pkg.go.dev/github.com/anthropics/anthropic-sdk-go/v2">anthropic</a>.<a href="https://pkg.go.dev/github.com/anthropics/anthropic-sdk-go/v2#BetaTelemetryDestinationWorkspace">BetaTelemetryDestinationWorkspace</a>], <a href="https://pkg.go.dev/builtin#error">error</a>)</code>
- <code title="post /v1/organizations/telemetry_destinations/{destination_id}/workspaces/{workspace_id}">client.Beta.Organization.TelemetryDestinations.Workspaces.<a href="https://pkg.go.dev/github.com/anthropics/anthropic-sdk-go/v2#BetaOrganizationTelemetryDestinationWorkspaceService.Add">Add</a>(ctx <a href="https://pkg.go.dev/context">context</a>.<a href="https://pkg.go.dev/context#Context">Context</a>, workspaceID <a href="https://pkg.go.dev/builtin#string">string</a>, params <a href="https://pkg.go.dev/github.com/anthropics/anthropic-sdk-go/v2">anthropic</a>.<a href="https://pkg.go.dev/github.com/anthropics/anthropic-sdk-go/v2#BetaOrganizationTelemetryDestinationWorkspaceAddParams">BetaOrganizationTelemetryDestinationWorkspaceAddParams</a>) (\*<a href="https://pkg.go.dev/github.com/anthropics/anthropic-sdk-go/v2">anthropic</a>.<a href="https://pkg.go.dev/github.com/anthropics/anthropic-sdk-go/v2#BetaTelemetryDestinationWorkspace">BetaTelemetryDestinationWorkspace</a>, <a href="https://pkg.go.dev/builtin#error">error</a>)</code>
- <code title="delete /v1/organizations/telemetry_destinations/{destination_id}/workspaces/{workspace_id}">client.Beta.Organization.TelemetryDestinations.Workspaces.<a href="https://pkg.go.dev/github.com/anthropics/anthropic-sdk-go/v2#BetaOrganizationTelemetryDestinationWorkspaceService.Remove">Remove</a>(ctx <a href="https://pkg.go.dev/context">context</a>.<a href="https://pkg.go.dev/context#Context">Context</a>, workspaceID <a href="https://pkg.go.dev/builtin#string">string</a>, params <a href="https://pkg.go.dev/github.com/anthropics/anthropic-sdk-go/v2">anthropic</a>.<a href="https://pkg.go.dev/github.com/anthropics/anthropic-sdk-go/v2#BetaOrganizationTelemetryDestinationWorkspaceRemoveParams">BetaOrganizationTelemetryDestinationWorkspaceRemoveParams</a>) (\*<a href="https://pkg.go.dev/github.com/anthropics/anthropic-sdk-go/v2">anthropic</a>.<a href="https://pkg.go.dev/github.com/anthropics/anthropic-sdk-go/v2#BetaDeletedTelemetryDestinationWorkspace">BetaDeletedTelemetryDestinationWorkspace</a>, <a href="https://pkg.go.dev/builtin#error">error</a>)</code>
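
The `Add` and `Remove` routes contain two path parameters, but only `workspaceID` is a positional argument, so the destination ID presumably travels in the params struct. The sketch below shows how the two values would combine into one path under that assumption. `workspaceParams`, its `DestinationID` field, and `workspacePath` are hypothetical stand-ins; check the linked params types for the actual field name.

```go
package main

import (
	"errors"
	"net/url"
)

// workspaceParams is a hypothetical stand-in for the Add/Remove params types.
type workspaceParams struct {
	// Assumption: the SDK params struct carries the parent destination ID.
	DestinationID string
}

// workspacePath is a hypothetical helper that builds the path shared by Add
// (POST) and Remove (DELETE). It rejects empty IDs, which would otherwise
// produce a malformed path.
func workspacePath(workspaceID string, params workspaceParams) (string, error) {
	if params.DestinationID == "" || workspaceID == "" {
		return "", errors.New("destination ID and workspace ID are both required")
	}
	return "/v1/organizations/telemetry_destinations/" +
		url.PathEscape(params.DestinationID) +
		"/workspaces/" + url.PathEscape(workspaceID), nil
}
```

`List` is different: its route has a single path parameter, so it takes `destinationID` positionally.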

### Webhooks

Response Types:

- <a href="https://pkg.go.dev/github.com/anthropics/anthropic-sdk-go/v2">anthropic</a>.<a href="https://pkg.go.dev/github.com/anthropics/anthropic-sdk-go/v2#BetaDeletedOrganizationWebhookEndpoint">BetaDeletedOrganizationWebhookEndpoint</a>
- <a href="https://pkg.go.dev/github.com/anthropics/anthropic-sdk-go/v2">anthropic</a>.<a href="https://pkg.go.dev/github.com/anthropics/anthropic-sdk-go/v2#BetaNewOrganizationWebhookEndpoint">BetaNewOrganizationWebhookEndpoint</a>
- <a href="https://pkg.go.dev/github.com/anthropics/anthropic-sdk-go/v2">anthropic</a>.<a href="https://pkg.go.dev/github.com/anthropics/anthropic-sdk-go/v2#BetaOrganizationWebhookEndpoint">BetaOrganizationWebhookEndpoint</a>
- <a href="https://pkg.go.dev/github.com/anthropics/anthropic-sdk-go/v2">anthropic</a>.<a href="https://pkg.go.dev/github.com/anthropics/anthropic-sdk-go/v2#BetaOrganizationWebhookEndpointSigningSecret">BetaOrganizationWebhookEndpointSigningSecret</a>
- <a href="https://pkg.go.dev/github.com/anthropics/anthropic-sdk-go/v2">anthropic</a>.<a href="https://pkg.go.dev/github.com/anthropics/anthropic-sdk-go/v2#BetaOrganizationWebhookEndpointState">BetaOrganizationWebhookEndpointState</a>

Methods:

- <code title="post /v1/organizations/webhooks">client.Beta.Organization.Webhooks.<a href="https://pkg.go.dev/github.com/anthropics/anthropic-sdk-go/v2#BetaOrganizationWebhookService.New">New</a>(ctx <a href="https://pkg.go.dev/context">context</a>.<a href="https://pkg.go.dev/context#Context">Context</a>, params <a href="https://pkg.go.dev/github.com/anthropics/anthropic-sdk-go/v2">anthropic</a>.<a href="https://pkg.go.dev/github.com/anthropics/anthropic-sdk-go/v2#BetaOrganizationWebhookNewParams">BetaOrganizationWebhookNewParams</a>) (\*<a href="https://pkg.go.dev/github.com/anthropics/anthropic-sdk-go/v2">anthropic</a>.<a href="https://pkg.go.dev/github.com/anthropics/anthropic-sdk-go/v2#BetaNewOrganizationWebhookEndpoint">BetaNewOrganizationWebhookEndpoint</a>, <a href="https://pkg.go.dev/builtin#error">error</a>)</code>
- <code title="get /v1/organizations/webhooks/{webhook_endpoint_id}">client.Beta.Organization.Webhooks.<a href="https://pkg.go.dev/github.com/anthropics/anthropic-sdk-go/v2#BetaOrganizationWebhookService.Get">Get</a>(ctx <a href="https://pkg.go.dev/context">context</a>.<a href="https://pkg.go.dev/context#Context">Context</a>, webhookEndpointID <a href="https://pkg.go.dev/builtin#string">string</a>, query <a href="https://pkg.go.dev/github.com/anthropics/anthropic-sdk-go/v2">anthropic</a>.<a href="https://pkg.go.dev/github.com/anthropics/anthropic-sdk-go/v2#BetaOrganizationWebhookGetParams">BetaOrganizationWebhookGetParams</a>) (\*<a href="https://pkg.go.dev/github.com/anthropics/anthropic-sdk-go/v2">anthropic</a>.<a href="https://pkg.go.dev/github.com/anthropics/anthropic-sdk-go/v2#BetaOrganizationWebhookEndpoint">BetaOrganizationWebhookEndpoint</a>, <a href="https://pkg.go.dev/builtin#error">error</a>)</code>
- <code title="post /v1/organizations/webhooks/{webhook_endpoint_id}">client.Beta.Organization.Webhooks.<a href="https://pkg.go.dev/github.com/anthropics/anthropic-sdk-go/v2#BetaOrganizationWebhookService.Update">Update</a>(ctx <a href="https://pkg.go.dev/context">context</a>.<a href="https://pkg.go.dev/context#Context">Context</a>, webhookEndpointID <a href="https://pkg.go.dev/builtin#string">string</a>, params <a href="https://pkg.go.dev/github.com/anthropics/anthropic-sdk-go/v2">anthropic</a>.<a href="https://pkg.go.dev/github.com/anthropics/anthropic-sdk-go/v2#BetaOrganizationWebhookUpdateParams">BetaOrganizationWebhookUpdateParams</a>) (\*<a href="https://pkg.go.dev/github.com/anthropics/anthropic-sdk-go/v2">anthropic</a>.<a href="https://pkg.go.dev/github.com/anthropics/anthropic-sdk-go/v2#BetaOrganizationWebhookEndpoint">BetaOrganizationWebhookEndpoint</a>, <a href="https://pkg.go.dev/builtin#error">error</a>)</code>
- <code title="get /v1/organizations/webhooks">client.Beta.Organization.Webhooks.<a href="https://pkg.go.dev/github.com/anthropics/anthropic-sdk-go/v2#BetaOrganizationWebhookService.List">List</a>(ctx <a href="https://pkg.go.dev/context">context</a>.<a href="https://pkg.go.dev/context#Context">Context</a>, params <a href="https://pkg.go.dev/github.com/anthropics/anthropic-sdk-go/v2">anthropic</a>.<a href="https://pkg.go.dev/github.com/anthropics/anthropic-sdk-go/v2#BetaOrganizationWebhookListParams">BetaOrganizationWebhookListParams</a>) (\*<a href="https://pkg.go.dev/github.com/anthropics/anthropic-sdk-go/v2/packages/pagination">pagination</a>.<a href="https://pkg.go.dev/github.com/anthropics/anthropic-sdk-go/v2/packages/pagination#Page">Page</a>[<a href="https://pkg.go.dev/github.com/anthropics/anthropic-sdk-go/v2">anthropic</a>.<a href="https://pkg.go.dev/github.com/anthropics/anthropic-sdk-go/v2#BetaOrganizationWebhookEndpoint">BetaOrganizationWebhookEndpoint</a>], <a href="https://pkg.go.dev/builtin#error">error</a>)</code>
- <code title="delete /v1/organizations/webhooks/{webhook_endpoint_id}">client.Beta.Organization.Webhooks.<a href="https://pkg.go.dev/github.com/anthropics/anthropic-sdk-go/v2#BetaOrganizationWebhookService.Delete">Delete</a>(ctx <a href="https://pkg.go.dev/context">context</a>.<a href="https://pkg.go.dev/context#Context">Context</a>, webhookEndpointID <a href="https://pkg.go.dev/builtin#string">string</a>, body <a href="https://pkg.go.dev/github.com/anthropics/anthropic-sdk-go/v2">anthropic</a>.<a href="https://pkg.go.dev/github.com/anthropics/anthropic-sdk-go/v2#BetaOrganizationWebhookDeleteParams">BetaOrganizationWebhookDeleteParams</a>) (\*<a href="https://pkg.go.dev/github.com/anthropics/anthropic-sdk-go/v2">anthropic</a>.<a href="https://pkg.go.dev/github.com/anthropics/anthropic-sdk-go/v2#BetaDeletedOrganizationWebhookEndpoint">BetaDeletedOrganizationWebhookEndpoint</a>, <a href="https://pkg.go.dev/builtin#error">error</a>)</code>
- <code title="post /v1/organizations/webhooks/{webhook_endpoint_id}/regenerate_signing_secret">client.Beta.Organization.Webhooks.<a href="https://pkg.go.dev/github.com/anthropics/anthropic-sdk-go/v2#BetaOrganizationWebhookService.RegenerateSigningSecret">RegenerateSigningSecret</a>(ctx <a href="https://pkg.go.dev/context">context</a>.<a href="https://pkg.go.dev/context#Context">Context</a>, webhookEndpointID <a href="https://pkg.go.dev/builtin#string">string</a>, body <a href="https://pkg.go.dev/github.com/anthropics/anthropic-sdk-go/v2">anthropic</a>.<a href="https://pkg.go.dev/github.com/anthropics/anthropic-sdk-go/v2#BetaOrganizationWebhookRegenerateSigningSecretParams">BetaOrganizationWebhookRegenerateSigningSecretParams</a>) (\*<a href="https://pkg.go.dev/github.com/anthropics/anthropic-sdk-go/v2">anthropic</a>.<a href="https://pkg.go.dev/github.com/anthropics/anthropic-sdk-go/v2#BetaOrganizationWebhookEndpointSigningSecret">BetaOrganizationWebhookEndpointSigningSecret</a>, <a href="https://pkg.go.dev/builtin#error">error</a>)</code>
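
`RegenerateSigningSecret` returns its own response type, so a caller would typically persist the result right away. The sketch below separates "regeneration failed" from "regenerated but not saved". `rotateSecret`, `errSecretNotStored`, and both callbacks are hypothetical names introduced for illustration.

```go
package main

import (
	"errors"
	"fmt"
)

// errSecretNotStored (hypothetical) marks the case where a new secret was
// issued but could not be saved.
var errSecretNotStored = errors.New("new signing secret was not stored")

// rotateSecret is a hypothetical helper, not an SDK function. It requests a
// new secret and passes it to store; store is not called if regenerate fails.
func rotateSecret[S any](regenerate func() (*S, error), store func(*S) error) error {
	secret, err := regenerate()
	if err != nil {
		return fmt.Errorf("regenerate signing secret: %w", err)
	}
	if err := store(secret); err != nil {
		// Callers can detect this case with errors.Is.
		return fmt.Errorf("%w: %v", errSecretNotStored, err)
	}
	return nil
}
```

With the SDK, `regenerate` would be a closure around `client.Beta.Organization.Webhooks.RegenerateSigningSecret(ctx, webhookEndpointID, body)`, making `S` the `BetaOrganizationWebhookEndpointSigningSecret` type.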

### Apps

#### ProjectTagKeys

Response Types:

- <a href="https://pkg.go.dev/github.com/anthropics/anthropic-sdk-go/v2">anthropic</a>.<a href="https://pkg.go.dev/github.com/anthropics/anthropic-sdk-go/v2#BetaProjectTagKey">BetaProjectTagKey</a>
- <a href="https://pkg.go.dev/github.com/anthropics/anthropic-sdk-go/v2">anthropic</a>.<a href="https://pkg.go.dev/github.com/anthropics/anthropic-sdk-go/v2#BetaTagKeyArchivedErrorDetails">BetaTagKeyArchivedErrorDetails</a>
- <a href="https://pkg.go.dev/github.com/anthropics/anthropic-sdk-go/v2">anthropic</a>.<a href="https://pkg.go.dev/github.com/anthropics/anthropic-sdk-go/v2#BetaTagKeyNotListErrorDetails">BetaTagKeyNotListErrorDetails</a>
- <a href="https://pkg.go.dev/github.com/anthropics/anthropic-sdk-go/v2">anthropic</a>.<a href="https://pkg.go.dev/github.com/anthropics/anthropic-sdk-go/v2#BetaTagValueArchivedErrorDetails">BetaTagValueArchivedErrorDetails</a>
- <a href="https://pkg.go.dev/github.com/anthropics/anthropic-sdk-go/v2">anthropic</a>.<a href="https://pkg.go.dev/github.com/anthropics/anthropic-sdk-go/v2#BetaTagValueNotOnListErrorDetails">BetaTagValueNotOnListErrorDetails</a>
- <a href="https://pkg.go.dev/github.com/anthropics/anthropic-sdk-go/v2">anthropic</a>.<a href="https://pkg.go.dev/github.com/anthropics/anthropic-sdk-go/v2#BetaTooManyListedTagValuesErrorDetails">BetaTooManyListedTagValuesErrorDetails</a>
- <a href="https://pkg.go.dev/github.com/anthropics/anthropic-sdk-go/v2">anthropic</a>.<a href="https://pkg.go.dev/github.com/anthropics/anthropic-sdk-go/v2#BetaTooManyUnlistedTagValuesErrorDetails">BetaTooManyUnlistedTagValuesErrorDetails</a>
- <a href="https://pkg.go.dev/github.com/anthropics/anthropic-sdk-go/v2">anthropic</a>.<a href="https://pkg.go.dev/github.com/anthropics/anthropic-sdk-go/v2#BetaUnknownTagKeyErrorDetails">BetaUnknownTagKeyErrorDetails</a>

Methods:

- <code title="get /v1/organizations/apps/project_tag_keys/{project_tag_key_id}">client.Beta.Organization.Apps.ProjectTagKeys.<a href="https://pkg.go.dev/github.com/anthropics/anthropic-sdk-go/v2#BetaOrganizationAppProjectTagKeyService.Get">Get</a>(ctx <a href="https://pkg.go.dev/context">context</a>.<a href="https://pkg.go.dev/context#Context">Context</a>, projectTagKeyID <a href="https://pkg.go.dev/builtin#string">string</a>, query <a href="https://pkg.go.dev/github.com/anthropics/anthropic-sdk-go/v2">anthropic</a>.<a href="https://pkg.go.dev/github.com/anthropics/anthropic-sdk-go/v2#BetaOrganizationAppProjectTagKeyGetParams">BetaOrganizationAppProjectTagKeyGetParams</a>) (\*<a href="https://pkg.go.dev/github.com/anthropics/anthropic-sdk-go/v2">anthropic</a>.<a href="https://pkg.go.dev/github.com/anthropics/anthropic-sdk-go/v2#BetaProjectTagKey">BetaProjectTagKey</a>, <a href="https://pkg.go.dev/builtin#error">error</a>)</code>
- <code title="get /v1/organizations/apps/project_tag_keys">client.Beta.Organization.Apps.ProjectTagKeys.<a href="https://pkg.go.dev/github.com/anthropics/anthropic-sdk-go/v2#BetaOrganizationAppProjectTagKeyService.List">List</a>(ctx <a href="https://pkg.go.dev/context">context</a>.<a href="https://pkg.go.dev/context#Context">Context</a>, params <a href="https://pkg.go.dev/github.com/anthropics/anthropic-sdk-go/v2">anthropic</a>.<a href="https://pkg.go.dev/github.com/anthropics/anthropic-sdk-go/v2#BetaOrganizationAppProjectTagKeyListParams">BetaOrganizationAppProjectTagKeyListParams</a>) (\*<a href="https://pkg.go.dev/github.com/anthropics/anthropic-sdk-go/v2/packages/pagination">pagination</a>.<a href="https://pkg.go.dev/github.com/anthropics/anthropic-sdk-go/v2/packages/pagination#PageCursor">PageCursor</a>[<a href="https://pkg.go.dev/github.com/anthropics/anthropic-sdk-go/v2">anthropic</a>.<a href="https://pkg.go.dev/github.com/anthropics/anthropic-sdk-go/v2#BetaProjectTagKey">BetaProjectTagKey</a>], <a href="https://pkg.go.dev/builtin#error">error</a>)</code>
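
`List` returns one `PageCursor` page at a time, so reading every tag key means following the cursor until it runs out. This is a minimal sketch of cursor pagination, assuming each page exposes its items and an opaque next-page token that is empty on the last page. `cursorPage`, its fields, and `collectAll` are hypothetical stand-ins for the `pagination` package types.

```go
package main

import "fmt"

// cursorPage is a hypothetical stand-in for pagination.PageCursor.
type cursorPage[T any] struct {
	Data     []T    // items on this page
	NextPage string // assumption: empty when no further page exists
}

// collectAll (hypothetical) calls fetch with an empty cursor first, then with
// each returned cursor, and concatenates the items in order.
func collectAll[T any](fetch func(cursor string) (*cursorPage[T], error)) ([]T, error) {
	var all []T
	cursor := ""
	for {
		page, err := fetch(cursor)
		if err != nil {
			return nil, fmt.Errorf("fetch page %q: %w", cursor, err)
		}
		all = append(all, page.Data...)
		if page.NextPage == "" {
			return all, nil
		}
		cursor = page.NextPage
	}
}
```

Prefer the SDK's own paging helpers where the linked `pagination` package provides them; the loop only illustrates the mechanism.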

##### Values

Response Types:

- <a href="https://pkg.go.dev/github.com/anthropics/anthropic-sdk-go/v2">anthropic</a>.<a href="https://pkg.go.dev/github.com/anthropics/anthropic-sdk-go/v2#BetaProjectTagValue">BetaProjectTagValue</a>

Methods:

- <code title="post /v1/organizations/apps/project_tag_keys/{project_tag_key_id}/values">client.Beta.Organization.Apps.ProjectTagKeys.Values.<a href="https://pkg.go.dev/github.com/anthropics/anthropic-sdk-go/v2#BetaOrganizationAppProjectTagKeyValueService.New">New</a>(ctx <a href="https://pkg.go.dev/context">context</a>.<a href="https://pkg.go.dev/context#Context">Context</a>, projectTagKeyID <a href="https://pkg.go.dev/builtin#string">string</a>, params <a href="https://pkg.go.dev/github.com/anthropics/anthropic-sdk-go/v2">anthropic</a>.<a href="https://pkg.go.dev/github.com/anthropics/anthropic-sdk-go/v2#BetaOrganizationAppProjectTagKeyValueNewParams">BetaOrganizationAppProjectTagKeyValueNewParams</a>) (\*<a href="https://pkg.go.dev/github.com/anthropics/anthropic-sdk-go/v2">anthropic</a>.<a href="https://pkg.go.dev/github.com/anthropics/anthropic-sdk-go/v2#BetaProjectTagValue">BetaProjectTagValue</a>, <a href="https://pkg.go.dev/builtin#error">error</a>)</code>
- <code title="get /v1/organizations/apps/project_tag_keys/{project_tag_key_id}/values">client.Beta.Organization.Apps.ProjectTagKeys.Values.<a href="https://pkg.go.dev/github.com/anthropics/anthropic-sdk-go/v2#BetaOrganizationAppProjectTagKeyValueService.List">List</a>(ctx <a href="https://pkg.go.dev/context">context</a>.<a href="https://pkg.go.dev/context#Context">Context</a>, projectTagKeyID <a href="https://pkg.go.dev/builtin#string">string</a>, params <a href="https://pkg.go.dev/github.com/anthropics/anthropic-sdk-go/v2">anthropic</a>.<a href="https://pkg.go.dev/github.com/anthropics/anthropic-sdk-go/v2#BetaOrganizationAppProjectTagKeyValueListParams">BetaOrganizationAppProjectTagKeyValueListParams</a>) (\*<a href="https://pkg.go.dev/github.com/anthropics/anthropic-sdk-go/v2/packages/pagination">pagination</a>.<a href="https://pkg.go.dev/github.com/anthropics/anthropic-sdk-go/v2/packages/pagination#PageCursor">PageCursor</a>[<a href="https://pkg.go.dev/github.com/anthropics/anthropic-sdk-go/v2">anthropic</a>.<a href="https://pkg.go.dev/github.com/anthropics/anthropic-sdk-go/v2#BetaProjectTagValue">BetaProjectTagValue</a>], <a href="https://pkg.go.dev/builtin#error">error</a>)</code>
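
This resource lists only `New` and `List`, so one plausible way to make setup scripts repeatable is to list the values first and create a value only when it is missing. The sketch assumes a tag value can be identified by a plain string; `ensureValue` and its callbacks are hypothetical and would wrap the two SDK calls for a fixed `projectTagKeyID`.

```go
package main

import "fmt"

// ensureValue is a hypothetical helper, not an SDK function. It creates want
// only if list does not already return it, and reports whether it created it.
// Assumption: list returns every value, across all pages, as a string.
func ensureValue(want string, list func() ([]string, error), create func(string) error) (bool, error) {
	existing, err := list()
	if err != nil {
		return false, fmt.Errorf("list values: %w", err)
	}
	for _, v := range existing {
		if v == want {
			return false, nil
		}
	}
	if err := create(want); err != nil {
		return false, fmt.Errorf("create value %q: %w", want, err)
	}
	return true, nil
}
```

The list and create steps are not atomic, so two concurrent callers can both attempt to create the same value.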

#### Projects

##### Tags

Response Types:

- <a href="https://pkg.go.dev/github.com/anthropics/anthropic-sdk-go/v2">anthropic</a>.<a href="https://pkg.go.dev/github.com/anthropics/anthropic-sdk-go/v2#BetaProjectTags">BetaProjectTags</a>

Methods:

- <code title="get /v1/organizations/apps/projects/{claude_project_id}/tags">client.Beta.Organization.Apps.Projects.Tags.<a href="https://pkg.go.dev/github.com/anthropics/anthropic-sdk-go/v2#BetaOrganizationAppProjectTagService.Get">Get</a>(ctx <a href="https://pkg.go.dev/context">context</a>.<a href="https://pkg.go.dev/context#Context">Context</a>, claudeProjectID <a href="https://pkg.go.dev/builtin#string">string</a>, query <a href="https://pkg.go.dev/github.com/anthropics/anthropic-sdk-go/v2">anthropic</a>.<a href="https://pkg.go.dev/github.com/anthropics/anthropic-sdk-go/v2#BetaOrganizationAppProjectTagGetParams">BetaOrganizationAppProjectTagGetParams</a>) (\*<a href="https://pkg.go.dev/github.com/anthropics/anthropic-sdk-go/v2">anthropic</a>.<a href="https://pkg.go.dev/github.com/anthropics/anthropic-sdk-go/v2#BetaProjectTags">BetaProjectTags</a>, <a href="https://pkg.go.dev/builtin#error">error</a>)</code>
- <code title="post /v1/organizations/apps/projects/{claude_project_id}/tags">client.Beta.Organization.Apps.Projects.Tags.<a href="https://pkg.go.dev/github.com/anthropics/anthropic-sdk-go/v2#BetaOrganizationAppProjectTagService.Update">Update</a>(ctx <a href="https://pkg.go.dev/context">context</a>.<a href="https://pkg.go.dev/context#Context">Context</a>, claudeProjectID <a href="https://pkg.go.dev/builtin#string">string</a>, params <a href="https://pkg.go.dev/github.com/anthropics/anthropic-sdk-go/v2">anthropic</a>.<a href="https://pkg.go.dev/github.com/anthropics/anthropic-sdk-go/v2#BetaOrganizationAppProjectTagUpdateParams">BetaOrganizationAppProjectTagUpdateParams</a>) (\*<a href="https://pkg.go.dev/github.com/anthropics/anthropic-sdk-go/v2">anthropic</a>.<a href="https://pkg.go.dev/github.com/anthropics/anthropic-sdk-go/v2#BetaProjectTags">BetaProjectTags</a>, <a href="https://pkg.go.dev/builtin#error">error</a>)</code>
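
`Get` and `Update` share one path and both return `BetaProjectTags`. Tags are a string-to-string map, and `Update` removes a tag when its key is sent with a null value, so the sketch below sends only the key it sets. `setTag` and its callbacks are hypothetical.

```go
package main

import "fmt"

// setTag is a hypothetical helper, not an SDK function. It reads the current
// tags and sends only the key it changes.
func setTag(key, value string, get func() (map[string]string, error), update func(map[string]string) error) error {
	current, err := get()
	if err != nil {
		return fmt.Errorf("get tags: %w", err)
	}
	// Skip the write when the tag already has the requested value.
	if v, ok := current[key]; ok && v == value {
		return nil
	}
	if err := update(map[string]string{key: value}); err != nil {
		return fmt.Errorf("update tags: %w", err)
	}
	return nil
}
```

The write can overwrite a change another client made to the same tag between the two calls.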

### ClaudeCode

#### ManagedSettings

Response Types:

- <a href="https://pkg.go.dev/github.com/anthropics/anthropic-sdk-go/v2">anthropic</a>.<a href="https://pkg.go.dev/github.com/anthropics/anthropic-sdk-go/v2#BetaCMEKFeatureUnsupportedErrorDetails">BetaCMEKFeatureUnsupportedErrorDetails</a>
- <a href="https://pkg.go.dev/github.com/anthropics/anthropic-sdk-go/v2">anthropic</a>.<a href="https://pkg.go.dev/github.com/anthropics/anthropic-sdk-go/v2#BetaRBACGroupManagedSettingsNotFoundErrorDetails">BetaRBACGroupManagedSettingsNotFoundErrorDetails</a>
- <a href="https://pkg.go.dev/github.com/anthropics/anthropic-sdk-go/v2">anthropic</a>.<a href="https://pkg.go.dev/github.com/anthropics/anthropic-sdk-go/v2#BetaRBACGroupOrderLimitExceededErrorDetails">BetaRBACGroupOrderLimitExceededErrorDetails</a>
- <a href="https://pkg.go.dev/github.com/anthropics/anthropic-sdk-go/v2">anthropic</a>.<a href="https://pkg.go.dev/github.com/anthropics/anthropic-sdk-go/v2#BetaSettingsDocumentLimitExceededErrorDetails">BetaSettingsDocumentLimitExceededErrorDetails</a>
- <a href="https://pkg.go.dev/github.com/anthropics/anthropic-sdk-go/v2">anthropic</a>.<a href="https://pkg.go.dev/github.com/anthropics/anthropic-sdk-go/v2#BetaSettingsHistoryLimitExceededErrorDetails">BetaSettingsHistoryLimitExceededErrorDetails</a>

##### Configuration

Params Types:

- <a href="https://pkg.go.dev/github.com/anthropics/anthropic-sdk-go/v2">anthropic</a>.<a href="https://pkg.go.dev/github.com/anthropics/anthropic-sdk-go/v2#BetaClaudeCodeManagedSettingsModeParamUnion">BetaClaudeCodeManagedSettingsModeParamUnion</a>
- <a href="https://pkg.go.dev/github.com/anthropics/anthropic-sdk-go/v2">anthropic</a>.<a href="https://pkg.go.dev/github.com/anthropics/anthropic-sdk-go/v2#BetaClaudeCodeManagedSettingsOrganizationModeParam">BetaClaudeCodeManagedSettingsOrganizationModeParam</a>
- <a href="https://pkg.go.dev/github.com/anthropics/anthropic-sdk-go/v2">anthropic</a>.<a href="https://pkg.go.dev/github.com/anthropics/anthropic-sdk-go/v2#BetaClaudeCodeManagedSettingsRBACGroupsModeParam">BetaClaudeCodeManagedSettingsRBACGroupsModeParam</a>

Response Types:

- <a href="https://pkg.go.dev/github.com/anthropics/anthropic-sdk-go/v2">anthropic</a>.<a href="https://pkg.go.dev/github.com/anthropics/anthropic-sdk-go/v2#BetaClaudeCodeManagedSettingsConfiguration">BetaClaudeCodeManagedSettingsConfiguration</a>
- <a href="https://pkg.go.dev/github.com/anthropics/anthropic-sdk-go/v2">anthropic</a>.<a href="https://pkg.go.dev/github.com/anthropics/anthropic-sdk-go/v2#BetaClaudeCodeManagedSettingsModeUnion">BetaClaudeCodeManagedSettingsModeUnion</a>
- <a href="https://pkg.go.dev/github.com/anthropics/anthropic-sdk-go/v2">anthropic</a>.<a href="https://pkg.go.dev/github.com/anthropics/anthropic-sdk-go/v2#BetaClaudeCodeManagedSettingsOrganizationMode">BetaClaudeCodeManagedSettingsOrganizationMode</a>
- <a href="https://pkg.go.dev/github.com/anthropics/anthropic-sdk-go/v2">anthropic</a>.<a href="https://pkg.go.dev/github.com/anthropics/anthropic-sdk-go/v2#BetaClaudeCodeManagedSettingsRBACGroupsMode">BetaClaudeCodeManagedSettingsRBACGroupsMode</a>

Methods:

- <code title="get /v1/organizations/claude_code/managed_settings/configuration">client.Beta.Organization.ClaudeCode.ManagedSettings.Configuration.<a href="https://pkg.go.dev/github.com/anthropics/anthropic-sdk-go/v2#BetaOrganizationClaudeCodeManagedSettingConfigurationService.Get">Get</a>(ctx <a href="https://pkg.go.dev/context">context</a>.<a href="https://pkg.go.dev/context#Context">Context</a>, query <a href="https://pkg.go.dev/github.com/anthropics/anthropic-sdk-go/v2">anthropic</a>.<a href="https://pkg.go.dev/github.com/anthropics/anthropic-sdk-go/v2#BetaOrganizationClaudeCodeManagedSettingConfigurationGetParams">BetaOrganizationClaudeCodeManagedSettingConfigurationGetParams</a>) (\*<a href="https://pkg.go.dev/github.com/anthropics/anthropic-sdk-go/v2">anthropic</a>.<a href="https://pkg.go.dev/github.com/anthropics/anthropic-sdk-go/v2#BetaClaudeCodeManagedSettingsConfiguration">BetaClaudeCodeManagedSettingsConfiguration</a>, <a href="https://pkg.go.dev/builtin#error">error</a>)</code>
- <code title="post /v1/organizations/claude_code/managed_settings/configuration">client.Beta.Organization.ClaudeCode.ManagedSettings.Configuration.<a href="https://pkg.go.dev/github.com/anthropics/anthropic-sdk-go/v2#BetaOrganizationClaudeCodeManagedSettingConfigurationService.Update">Update</a>(ctx <a href="https://pkg.go.dev/context">context</a>.<a href="https://pkg.go.dev/context#Context">Context</a>, params <a href="https://pkg.go.dev/github.com/anthropics/anthropic-sdk-go/v2">anthropic</a>.<a href="https://pkg.go.dev/github.com/anthropics/anthropic-sdk-go/v2#BetaOrganizationClaudeCodeManagedSettingConfigurationUpdateParams">BetaOrganizationClaudeCodeManagedSettingConfigurationUpdateParams</a>) (\*<a href="https://pkg.go.dev/github.com/anthropics/anthropic-sdk-go/v2">anthropic</a>.<a href="https://pkg.go.dev/github.com/anthropics/anthropic-sdk-go/v2#BetaClaudeCodeManagedSettingsConfiguration">BetaClaudeCodeManagedSettingsConfiguration</a>, <a href="https://pkg.go.dev/builtin#error">error</a>)</code>
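
The params types list a mode union alongside an organization mode and an RBAC groups mode. Assuming those two modes are the union's variants and exactly one should be set per `Update`, a caller-side check could look like the sketch below. `modeUnion`, `organizationMode`, `rbacGroupsMode`, their fields, and the returned labels are hypothetical stand-ins, not the SDK's names.

```go
package main

import "errors"

// organizationMode and rbacGroupsMode are hypothetical, field-less stand-ins
// for the two mode param types.
type organizationMode struct{}
type rbacGroupsMode struct{}

// modeUnion is a hypothetical stand-in for the mode param union, with one
// pointer per variant. Assumption: exactly one pointer should be non-nil.
type modeUnion struct {
	Organization *organizationMode
	RBACGroups   *rbacGroupsMode
}

// variant returns an illustrative label for the variant that is set, or an
// error when neither or both are set.
func (m modeUnion) variant() (string, error) {
	switch {
	case m.Organization != nil && m.RBACGroups != nil:
		return "", errors.New("only one mode may be set")
	case m.Organization != nil:
		return "organization", nil
	case m.RBACGroups != nil:
		return "rbac groups", nil
	}
	return "", errors.New("a mode must be set")
}
```

Neither `Get` nor `Update` takes an ID argument, because the route has no path parameters.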

##### RBACGroups

Response Types:

- <a href="https://pkg.go.dev/github.com/anthropics/anthropic-sdk-go/v2">anthropic</a>.<a href="https://pkg.go.dev/github.com/anthropics/anthropic-sdk-go/v2#BetaClaudeCodeRBACGroupManagedSettings">BetaClaudeCodeRBACGroupManagedSettings</a>
- <a href="https://pkg.go.dev/github.com/anthropics/anthropic-sdk-go/v2">anthropic</a>.<a href="https://pkg.go.dev/github.com/anthropics/anthropic-sdk-go/v2#BetaClaudeCodeRBACGroupManagedSettingsSummary">BetaClaudeCodeRBACGroupManagedSettingsSummary</a>
- <a href="https://pkg.go.dev/github.com/anthropics/anthropic-sdk-go/v2">anthropic</a>.<a href="https://pkg.go.dev/github.com/anthropics/anthropic-sdk-go/v2#BetaClaudeCodeRBACGroupStatusUnion">BetaClaudeCodeRBACGroupStatusUnion</a>
- <a href="https://pkg.go.dev/github.com/anthropics/anthropic-sdk-go/v2">anthropic</a>.<a href="https://pkg.go.dev/github.com/anthropics/anthropic-sdk-go/v2#BetaClaudeCodeRBACGroupStatusActive">BetaClaudeCodeRBACGroupStatusActive</a>
- <a href="https://pkg.go.dev/github.com/anthropics/anthropic-sdk-go/v2">anthropic</a>.<a href="https://pkg.go.dev/github.com/anthropics/anthropic-sdk-go/v2#BetaClaudeCodeRBACGroupStatusDeleted">BetaClaudeCodeRBACGroupStatusDeleted</a>
- <a href="https://pkg.go.dev/github.com/anthropics/anthropic-sdk-go/v2">anthropic</a>.<a href="https://pkg.go.dev/github.com/anthropics/anthropic-sdk-go/v2#BetaClaudeCodeRBACGroupStatusUnknown">BetaClaudeCodeRBACGroupStatusUnknown</a>
- <a href="https://pkg.go.dev/github.com/anthropics/anthropic-sdk-go/v2">anthropic</a>.<a href="https://pkg.go.dev/github.com/anthropics/anthropic-sdk-go/v2#BetaDeletedClaudeCodeRBACGroupManagedSettings">BetaDeletedClaudeCodeRBACGroupManagedSettings</a>
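
A group is reported as active, deleted, or unknown, as the status types above show. As a sketch, a cleanup job might select only groups explicitly marked deleted and leave everything else alone. `groupStatus`, `groupSummary`, their fields, and `staleGroupIDs` are hypothetical stand-ins for the SDK types.

```go
package main

// groupStatus is a hypothetical stand-in for the status union's variants.
type groupStatus int

const (
	statusUnknown groupStatus = iota // zero value, so unset means unknown
	statusActive
	statusDeleted
)

// groupSummary is a hypothetical stand-in for the settings summary type.
type groupSummary struct {
	RBACGroupID     string
	RBACGroupStatus groupStatus
}

// staleGroupIDs returns the IDs of groups whose status is deleted, in input
// order. Active and unknown groups are skipped.
func staleGroupIDs(groups []groupSummary) []string {
	var ids []string
	for _, g := range groups {
		if g.RBACGroupStatus == statusDeleted {
			ids = append(ids, g.RBACGroupID)
		}
	}
	return ids
}
```

Matching on the deleted status, rather than on "not active", avoids removing settings for a group whose state could not be determined.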

Methods:

- <code title="get /v1/organizations/claude_code/managed_settings/rbac_groups/{rbac_group_id}">client.Beta.Organization.ClaudeCode.ManagedSettings.RBACGroups.<a href="https://pkg.go.dev/github.com/anthropics/anthropic-sdk-go/v2#BetaOrganizationClaudeCodeManagedSettingRBACGroupService.Get">Get</a>(ctx <a href="https://pkg.go.dev/context">context</a>.<a href="https://pkg.go.dev/context#Context">Context</a>, rbacGroupID <a href="https://pkg.go.dev/builtin#string">string</a>, query <a href="https://pkg.go.dev/github.com/anthropics/anthropic-sdk-go/v2">anthropic</a>.<a href="https://pkg.go.dev/github.com/anthropics/anthropic-sdk-go/v2#BetaOrganizationClaudeCodeManagedSettingRBACGroupGetParams">BetaOrganizationClaudeCodeManagedSettingRBACGroupGetParams</a>) (\*<a href="https://pkg.go.dev/github.com/anthropics/anthropic-sdk-go/v2">anthropic</a>.<a href="https://pkg.go.dev/github.com/anthropics/anthropic-sdk-go/v2#BetaClaudeCodeRBACGroupManagedSettings">BetaClaudeCodeRBACGroupManagedSettings</a>, <a href="https://pkg.go.dev/builtin#error">error</a>)</code>
- <code title="get /v1/organizations/claude_code/managed_settings/rbac_groups">client.Beta.Organization.ClaudeCode.ManagedSettings.RBACGroups.<a href="https://pkg.go.dev/github.com/anthropics/anthropic-sdk-go/v2#BetaOrganizationClaudeCodeManagedSettingRBACGroupService.List">List</a>(ctx <a href="https://pkg.go.dev/context">context</a>.<a href="https://pkg.go.dev/context#Context">Context</a>, params <a href="https://pkg.go.dev/github.com/anthropics/anthropic-sdk-go/v2">anthropic</a>.<a href="https://pkg.go.dev/github.com/anthropics/anthropic-sdk-go/v2#BetaOrganizationClaudeCodeManagedSettingRBACGroupListParams">BetaOrganizationClaudeCodeManagedSettingRBACGroupListParams</a>) (\*<a href="https://pkg.go.dev/github.com/anthropics/anthropic-sdk-go/v2/packages/pagination">pagination</a>.<a href="https://pkg.go.dev/github.com/anthropics/anthropic-sdk-go/v2/packages/pagination#PageCursor">PageCursor</a>[<a href="https://pkg.go.dev/github.com/anthropics/anthropic-sdk-go/v2">anthropic</a>.<a href="https://pkg.go.dev/github.com/anthropics/anthropic-sdk-go/v2#BetaClaudeCodeRBACGroupManagedSettingsSummary">BetaClaudeCodeRBACGroupManagedSettingsSummary</a>], <a href="https://pkg.go.dev/builtin#error">error</a>)</code>
- <code title="delete /v1/organizations/claude_code/managed_settings/rbac_groups/{rbac_group_id}">client.Beta.Organization.ClaudeCode.ManagedSettings.RBACGroups.<a href="https://pkg.go.dev/github.com/anthropics/anthropic-sdk-go/v2#BetaOrganizationClaudeCodeManagedSettingRBACGroupService.Delete">Delete</a>(ctx <a href="https://pkg.go.dev/context">context</a>.<a href="https://pkg.go.dev/context#Context">Context</a>, rbacGroupID <a href="https://pkg.go.dev/builtin#string">string</a>, body <a href="https://pkg.go.dev/github.com/anthropics/anthropic-sdk-go/v2">anthropic</a>.<a href="https://pkg.go.dev/github.com/anthropics/anthropic-sdk-go/v2#BetaOrganizationClaudeCodeManagedSettingRBACGroupDeleteParams">BetaOrganizationClaudeCodeManagedSettingRBACGroupDeleteParams</a>) (\*<a href="https://pkg.go.dev/github.com/anthropics/anthropic-sdk-go/v2">anthropic</a>.<a href="https://pkg.go.dev/github.com/anthropics/anthropic-sdk-go/v2#BetaDeletedClaudeCodeRBACGroupManagedSettings">BetaDeletedClaudeCodeRBACGroupManagedSettings</a>, <a href="https://pkg.go.dev/builtin#error">error</a>)</code>
- <code title="post /v1/organizations/claude_code/managed_settings/rbac_groups/{rbac_group_id}">client.Beta.Organization.ClaudeCode.ManagedSettings.RBACGroups.<a href="https://pkg.go.dev/github.com/anthropics/anthropic-sdk-go/v2#BetaOrganizationClaudeCodeManagedSettingRBACGroupService.Set">Set</a>(ctx <a href="https://pkg.go.dev/context">context</a>.<a href="https://pkg.go.dev/context#Context">Context</a>, rbacGroupID <a href="https://pkg.go.dev/builtin#string">string</a>, params <a href="https://pkg.go.dev/github.com/anthropics/anthropic-sdk-go/v2">anthropic</a>.<a href="https://pkg.go.dev/github.com/anthropics/anthropic-sdk-go/v2#BetaOrganizationClaudeCodeManagedSettingRBACGroupSetParams">BetaOrganizationClaudeCodeManagedSettingRBACGroupSetParams</a>) (\*<a href="https://pkg.go.dev/github.com/anthropics/anthropic-sdk-go/v2">anthropic</a>.<a href="https://pkg.go.dev/github.com/anthropics/anthropic-sdk-go/v2#BetaClaudeCodeRBACGroupManagedSettings">BetaClaudeCodeRBACGroupManagedSettings</a>, <a href="https://pkg.go.dev/builtin#error">error</a>)</code>

##### RBACGroupDefault

Response Types:

- <a href="https://pkg.go.dev/github.com/anthropics/anthropic-sdk-go/v2">anthropic</a>.<a href="https://pkg.go.dev/github.com/anthropics/anthropic-sdk-go/v2#BetaClaudeCodeRBACGroupDefaultManagedSettings">BetaClaudeCodeRBACGroupDefaultManagedSettings</a>

Methods:

- <code title="get /v1/organizations/claude_code/managed_settings/rbac_group_default">client.Beta.Organization.ClaudeCode.ManagedSettings.RBACGroupDefault.<a href="https://pkg.go.dev/github.com/anthropics/anthropic-sdk-go/v2#BetaOrganizationClaudeCodeManagedSettingRBACGroupDefaultService.Get">Get</a>(ctx <a href="https://pkg.go.dev/context">context</a>.<a href="https://pkg.go.dev/context#Context">Context</a>, query <a href="https://pkg.go.dev/github.com/anthropics/anthropic-sdk-go/v2">anthropic</a>.<a href="https://pkg.go.dev/github.com/anthropics/anthropic-sdk-go/v2#BetaOrganizationClaudeCodeManagedSettingRBACGroupDefaultGetParams">BetaOrganizationClaudeCodeManagedSettingRBACGroupDefaultGetParams</a>) (\*<a href="https://pkg.go.dev/github.com/anthropics/anthropic-sdk-go/v2">anthropic</a>.<a href="https://pkg.go.dev/github.com/anthropics/anthropic-sdk-go/v2#BetaClaudeCodeRBACGroupDefaultManagedSettings">BetaClaudeCodeRBACGroupDefaultManagedSettings</a>, <a href="https://pkg.go.dev/builtin#error">error</a>)</code>
- <code title="post /v1/organizations/claude_code/managed_settings/rbac_group_default">client.Beta.Organization.ClaudeCode.ManagedSettings.RBACGroupDefault.<a href="https://pkg.go.dev/github.com/anthropics/anthropic-sdk-go/v2#BetaOrganizationClaudeCodeManagedSettingRBACGroupDefaultService.Update">Update</a>(ctx <a href="https://pkg.go.dev/context">context</a>.<a href="https://pkg.go.dev/context#Context">Context</a>, params <a href="https://pkg.go.dev/github.com/anthropics/anthropic-sdk-go/v2">anthropic</a>.<a href="https://pkg.go.dev/github.com/anthropics/anthropic-sdk-go/v2#BetaOrganizationClaudeCodeManagedSettingRBACGroupDefaultUpdateParams">BetaOrganizationClaudeCodeManagedSettingRBACGroupDefaultUpdateParams</a>) (\*<a href="https://pkg.go.dev/github.com/anthropics/anthropic-sdk-go/v2">anthropic</a>.<a href="https://pkg.go.dev/github.com/anthropics/anthropic-sdk-go/v2#BetaClaudeCodeRBACGroupDefaultManagedSettings">BetaClaudeCodeRBACGroupDefaultManagedSettings</a>, <a href="https://pkg.go.dev/builtin#error">error</a>)</code>
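
`RBACGroups.Get` addresses one group by ID, while `RBACGroupDefault.Get` reads a single resource with no ID in its path. The following is a minimal sketch of that difference at the HTTP level, using only the standard library rather than the SDK. The paths come from the method entries above. The sample value and the `newSettingsRequest` helper are for illustration, and the authentication and `anthropic-version` headers that a sent request needs are not shown.

```go
package main

import (
	"fmt"
	"net/http"
	"net/url"
)

const (
	// The Claude API host.
	baseURL = "https://api.anthropic.com"
	// Path prefix shared by the per-group and default routes.
	settingsPath = "/v1/organizations/claude_code/managed_settings"
)

// newSettingsRequest is a hypothetical helper. It builds (but does not send)
// a GET request for one group's settings, or for the default settings when
// rbacGroupID is empty.
func newSettingsRequest(rbacGroupID string) (*http.Request, error) {
	path := settingsPath + "/rbac_group_default"
	if rbacGroupID != "" {
		// Escape the ID so that it stays a single path segment.
		path = settingsPath + "/rbac_groups/" + url.PathEscape(rbacGroupID)
	}
	req, err := http.NewRequest(http.MethodGet, baseURL+path, nil)
	if err != nil {
		return nil, err
	}
	return req, nil
}

func main() {
	// Hypothetical group ID; the empty ID selects the default route.
	for _, id := range []string{"example-group", ""} {
		req, err := newSettingsRequest(id)
		if err != nil {
			panic(err)
		}
		fmt.Println(req.Method, req.URL.Path)
	}
}
```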

### ClaudeTag

Params Types:

- <a href="https://pkg.go.dev/github.com/anthropics/anthropic-sdk-go/v2">anthropic</a>.<a href="https://pkg.go.dev/github.com/anthropics/anthropic-sdk-go/v2#BetaClaudeTagGuestPolicyUnionParam">BetaClaudeTagGuestPolicyUnionParam</a>
- <a href="https://pkg.go.dev/github.com/anthropics/anthropic-sdk-go/v2">anthropic</a>.<a href="https://pkg.go.dev/github.com/anthropics/anthropic-sdk-go/v2#BetaClaudeTagGuestPolicyAllowParam">BetaClaudeTagGuestPolicyAllowParam</a>
- <a href="https://pkg.go.dev/github.com/anthropics/anthropic-sdk-go/v2">anthropic</a>.<a href="https://pkg.go.dev/github.com/anthropics/anthropic-sdk-go/v2#BetaClaudeTagGuestPolicyChannelOnlyParam">BetaClaudeTagGuestPolicyChannelOnlyParam</a>
- <a href="https://pkg.go.dev/github.com/anthropics/anthropic-sdk-go/v2">anthropic</a>.<a href="https://pkg.go.dev/github.com/anthropics/anthropic-sdk-go/v2#BetaClaudeTagGuestPolicyRestrictParam">BetaClaudeTagGuestPolicyRestrictParam</a>
- <a href="https://pkg.go.dev/github.com/anthropics/anthropic-sdk-go/v2">anthropic</a>.<a href="https://pkg.go.dev/github.com/anthropics/anthropic-sdk-go/v2#BetaClaudeTagReplyModeUnionParam">BetaClaudeTagReplyModeUnionParam</a>
- <a href="https://pkg.go.dev/github.com/anthropics/anthropic-sdk-go/v2">anthropic</a>.<a href="https://pkg.go.dev/github.com/anthropics/anthropic-sdk-go/v2#BetaClaudeTagReplyModeAlwaysAwakeParam">BetaClaudeTagReplyModeAlwaysAwakeParam</a>
- <a href="https://pkg.go.dev/github.com/anthropics/anthropic-sdk-go/v2">anthropic</a>.<a href="https://pkg.go.dev/github.com/anthropics/anthropic-sdk-go/v2#BetaClaudeTagReplyModeAutomaticParam">BetaClaudeTagReplyModeAutomaticParam</a>
- <a href="https://pkg.go.dev/github.com/anthropics/anthropic-sdk-go/v2">anthropic</a>.<a href="https://pkg.go.dev/github.com/anthropics/anthropic-sdk-go/v2#BetaClaudeTagReplyModeMentionOnlyParam">BetaClaudeTagReplyModeMentionOnlyParam</a>
- <a href="https://pkg.go.dev/github.com/anthropics/anthropic-sdk-go/v2">anthropic</a>.<a href="https://pkg.go.dev/github.com/anthropics/anthropic-sdk-go/v2#BetaClaudeTagReplyModeThreadParam">BetaClaudeTagReplyModeThreadParam</a>
- <a href="https://pkg.go.dev/github.com/anthropics/anthropic-sdk-go/v2">anthropic</a>.<a href="https://pkg.go.dev/github.com/anthropics/anthropic-sdk-go/v2#BetaClaudeTagSettingsCreateParam">BetaClaudeTagSettingsCreateParam</a>
- <a href="https://pkg.go.dev/github.com/anthropics/anthropic-sdk-go/v2">anthropic</a>.<a href="https://pkg.go.dev/github.com/anthropics/anthropic-sdk-go/v2#BetaClaudeTagSettingsUpdateParam">BetaClaudeTagSettingsUpdateParam</a>
- <a href="https://pkg.go.dev/github.com/anthropics/anthropic-sdk-go/v2">anthropic</a>.<a href="https://pkg.go.dev/github.com/anthropics/anthropic-sdk-go/v2#BetaClaudeTagSlackChannelIdentifiersParam">BetaClaudeTagSlackChannelIdentifiersParam</a>

Response Types:

- <a href="https://pkg.go.dev/github.com/anthropics/anthropic-sdk-go/v2">anthropic</a>.<a href="https://pkg.go.dev/github.com/anthropics/anthropic-sdk-go/v2#BetaAPIKeyScopeMissingErrorDetails">BetaAPIKeyScopeMissingErrorDetails</a>
- <a href="https://pkg.go.dev/github.com/anthropics/anthropic-sdk-go/v2">anthropic</a>.<a href="https://pkg.go.dev/github.com/anthropics/anthropic-sdk-go/v2#BetaBundleAttachmentNotSupportedErrorDetails">BetaBundleAttachmentNotSupportedErrorDetails</a>
- <a href="https://pkg.go.dev/github.com/anthropics/anthropic-sdk-go/v2">anthropic</a>.<a href="https://pkg.go.dev/github.com/anthropics/anthropic-sdk-go/v2#BetaBundleLimitExceededErrorDetails">BetaBundleLimitExceededErrorDetails</a>
- <a href="https://pkg.go.dev/github.com/anthropics/anthropic-sdk-go/v2">anthropic</a>.<a href="https://pkg.go.dev/github.com/anthropics/anthropic-sdk-go/v2#BetaBundleOnCallErrorDetails">BetaBundleOnCallErrorDetails</a>
- <a href="https://pkg.go.dev/github.com/anthropics/anthropic-sdk-go/v2">anthropic</a>.<a href="https://pkg.go.dev/github.com/anthropics/anthropic-sdk-go/v2#BetaClaudeTagCredentialsNotEnabledErrorDetails">BetaClaudeTagCredentialsNotEnabledErrorDetails</a>
- <a href="https://pkg.go.dev/github.com/anthropics/anthropic-sdk-go/v2">anthropic</a>.<a href="https://pkg.go.dev/github.com/anthropics/anthropic-sdk-go/v2#BetaClaudeTagDefaultSettingSource">BetaClaudeTagDefaultSettingSource</a>
- <a href="https://pkg.go.dev/github.com/anthropics/anthropic-sdk-go/v2">anthropic</a>.<a href="https://pkg.go.dev/github.com/anthropics/anthropic-sdk-go/v2#BetaClaudeTagGuestPolicyUnion">BetaClaudeTagGuestPolicyUnion</a>
- <a href="https://pkg.go.dev/github.com/anthropics/anthropic-sdk-go/v2">anthropic</a>.<a href="https://pkg.go.dev/github.com/anthropics/anthropic-sdk-go/v2#BetaClaudeTagGuestPolicyAllow">BetaClaudeTagGuestPolicyAllow</a>
- <a href="https://pkg.go.dev/github.com/anthropics/anthropic-sdk-go/v2">anthropic</a>.<a href="https://pkg.go.dev/github.com/anthropics/anthropic-sdk-go/v2#BetaClaudeTagGuestPolicyChannelOnly">BetaClaudeTagGuestPolicyChannelOnly</a>
- <a href="https://pkg.go.dev/github.com/anthropics/anthropic-sdk-go/v2">anthropic</a>.<a href="https://pkg.go.dev/github.com/anthropics/anthropic-sdk-go/v2#BetaClaudeTagGuestPolicyRestrict">BetaClaudeTagGuestPolicyRestrict</a>
- <a href="https://pkg.go.dev/github.com/anthropics/anthropic-sdk-go/v2">anthropic</a>.<a href="https://pkg.go.dev/github.com/anthropics/anthropic-sdk-go/v2#BetaClaudeTagReplyModeUnion">BetaClaudeTagReplyModeUnion</a>
- <a href="https://pkg.go.dev/github.com/anthropics/anthropic-sdk-go/v2">anthropic</a>.<a href="https://pkg.go.dev/github.com/anthropics/anthropic-sdk-go/v2#BetaClaudeTagReplyModeAlwaysAwake">BetaClaudeTagReplyModeAlwaysAwake</a>
- <a href="https://pkg.go.dev/github.com/anthropics/anthropic-sdk-go/v2">anthropic</a>.<a href="https://pkg.go.dev/github.com/anthropics/anthropic-sdk-go/v2#BetaClaudeTagReplyModeAutomatic">BetaClaudeTagReplyModeAutomatic</a>
- <a href="https://pkg.go.dev/github.com/anthropics/anthropic-sdk-go/v2">anthropic</a>.<a href="https://pkg.go.dev/github.com/anthropics/anthropic-sdk-go/v2#BetaClaudeTagReplyModeMentionOnly">BetaClaudeTagReplyModeMentionOnly</a>
- <a href="https://pkg.go.dev/github.com/anthropics/anthropic-sdk-go/v2">anthropic</a>.<a href="https://pkg.go.dev/github.com/anthropics/anthropic-sdk-go/v2#BetaClaudeTagReplyModeThread">BetaClaudeTagReplyModeThread</a>
- <a href="https://pkg.go.dev/github.com/anthropics/anthropic-sdk-go/v2">anthropic</a>.<a href="https://pkg.go.dev/github.com/anthropics/anthropic-sdk-go/v2#BetaClaudeTagSettingSourceUnion">BetaClaudeTagSettingSourceUnion</a>
- <a href="https://pkg.go.dev/github.com/anthropics/anthropic-sdk-go/v2">anthropic</a>.<a href="https://pkg.go.dev/github.com/anthropics/anthropic-sdk-go/v2#BetaClaudeTagSettingSources">BetaClaudeTagSettingSources</a>
- <a href="https://pkg.go.dev/github.com/anthropics/anthropic-sdk-go/v2">anthropic</a>.<a href="https://pkg.go.dev/github.com/anthropics/anthropic-sdk-go/v2#BetaClaudeTagSettings">BetaClaudeTagSettings</a>
- <a href="https://pkg.go.dev/github.com/anthropics/anthropic-sdk-go/v2">anthropic</a>.<a href="https://pkg.go.dev/github.com/anthropics/anthropic-sdk-go/v2#BetaClaudeTagSlackChannelIdentifiers">BetaClaudeTagSlackChannelIdentifiers</a>
- <a href="https://pkg.go.dev/github.com/anthropics/anthropic-sdk-go/v2">anthropic</a>.<a href="https://pkg.go.dev/github.com/anthropics/anthropic-sdk-go/v2#BetaClaudeTagSlackChannelSettingSource">BetaClaudeTagSlackChannelSettingSource</a>
- <a href="https://pkg.go.dev/github.com/anthropics/anthropic-sdk-go/v2">anthropic</a>.<a href="https://pkg.go.dev/github.com/anthropics/anthropic-sdk-go/v2#BetaClaudeTagSlackDefaultSettingSource">BetaClaudeTagSlackDefaultSettingSource</a>
- <a href="https://pkg.go.dev/github.com/anthropics/anthropic-sdk-go/v2">anthropic</a>.<a href="https://pkg.go.dev/github.com/anthropics/anthropic-sdk-go/v2#BetaClaudeTagSlackGridChannelSettingSource">BetaClaudeTagSlackGridChannelSettingSource</a>
- <a href="https://pkg.go.dev/github.com/anthropics/anthropic-sdk-go/v2">anthropic</a>.<a href="https://pkg.go.dev/github.com/anthropics/anthropic-sdk-go/v2#BetaClaudeTagSlackParentChannelSettingSource">BetaClaudeTagSlackParentChannelSettingSource</a>
- <a href="https://pkg.go.dev/github.com/anthropics/anthropic-sdk-go/v2">anthropic</a>.<a href="https://pkg.go.dev/github.com/anthropics/anthropic-sdk-go/v2#BetaClaudeTagSlackWorkspaceIdentifiers">BetaClaudeTagSlackWorkspaceIdentifiers</a>
- <a href="https://pkg.go.dev/github.com/anthropics/anthropic-sdk-go/v2">anthropic</a>.<a href="https://pkg.go.dev/github.com/anthropics/anthropic-sdk-go/v2#BetaClaudeTagSlackWorkspaceSettingSource">BetaClaudeTagSlackWorkspaceSettingSource</a>
- <a href="https://pkg.go.dev/github.com/anthropics/anthropic-sdk-go/v2">anthropic</a>.<a href="https://pkg.go.dev/github.com/anthropics/anthropic-sdk-go/v2#BetaClaudeTagWritesNotEnabledErrorDetails">BetaClaudeTagWritesNotEnabledErrorDetails</a>
- <a href="https://pkg.go.dev/github.com/anthropics/anthropic-sdk-go/v2">anthropic</a>.<a href="https://pkg.go.dev/github.com/anthropics/anthropic-sdk-go/v2#BetaComplianceConfigurationRestrictedErrorDetails">BetaComplianceConfigurationRestrictedErrorDetails</a>
- <a href="https://pkg.go.dev/github.com/anthropics/anthropic-sdk-go/v2">anthropic</a>.<a href="https://pkg.go.dev/github.com/anthropics/anthropic-sdk-go/v2#BetaDomainAlreadyExistsErrorDetails">BetaDomainAlreadyExistsErrorDetails</a>
- <a href="https://pkg.go.dev/github.com/anthropics/anthropic-sdk-go/v2">anthropic</a>.<a href="https://pkg.go.dev/github.com/anthropics/anthropic-sdk-go/v2#BetaDomainLimitExceededErrorDetails">BetaDomainLimitExceededErrorDetails</a>
- <a href="https://pkg.go.dev/github.com/anthropics/anthropic-sdk-go/v2">anthropic</a>.<a href="https://pkg.go.dev/github.com/anthropics/anthropic-sdk-go/v2#BetaDomainReadOnlyErrorDetails">BetaDomainReadOnlyErrorDetails</a>
- <a href="https://pkg.go.dev/github.com/anthropics/anthropic-sdk-go/v2">anthropic</a>.<a href="https://pkg.go.dev/github.com/anthropics/anthropic-sdk-go/v2#BetaOrganizationLevelScopedAPIKeyRequiredErrorDetails">BetaOrganizationLevelScopedAPIKeyRequiredErrorDetails</a>
- <a href="https://pkg.go.dev/github.com/anthropics/anthropic-sdk-go/v2">anthropic</a>.<a href="https://pkg.go.dev/github.com/anthropics/anthropic-sdk-go/v2#BetaPluginLimitExceededErrorDetails">BetaPluginLimitExceededErrorDetails</a>
- <a href="https://pkg.go.dev/github.com/anthropics/anthropic-sdk-go/v2">anthropic</a>.<a href="https://pkg.go.dev/github.com/anthropics/anthropic-sdk-go/v2#BetaPluginNotAvailableErrorDetails">BetaPluginNotAvailableErrorDetails</a>
- <a href="https://pkg.go.dev/github.com/anthropics/anthropic-sdk-go/v2">anthropic</a>.<a href="https://pkg.go.dev/github.com/anthropics/anthropic-sdk-go/v2#BetaRepositoryLimitExceededErrorDetails">BetaRepositoryLimitExceededErrorDetails</a>
- <a href="https://pkg.go.dev/github.com/anthropics/anthropic-sdk-go/v2">anthropic</a>.<a href="https://pkg.go.dev/github.com/anthropics/anthropic-sdk-go/v2#BetaRepositoryNotAvailableErrorDetails">BetaRepositoryNotAvailableErrorDetails</a>
- <a href="https://pkg.go.dev/github.com/anthropics/anthropic-sdk-go/v2">anthropic</a>.<a href="https://pkg.go.dev/github.com/anthropics/anthropic-sdk-go/v2#BetaRepositoryReadOnlyErrorDetails">BetaRepositoryReadOnlyErrorDetails</a>
- <a href="https://pkg.go.dev/github.com/anthropics/anthropic-sdk-go/v2">anthropic</a>.<a href="https://pkg.go.dev/github.com/anthropics/anthropic-sdk-go/v2#BetaRepositoryRenamedErrorDetails">BetaRepositoryRenamedErrorDetails</a>
- <a href="https://pkg.go.dev/github.com/anthropics/anthropic-sdk-go/v2">anthropic</a>.<a href="https://pkg.go.dev/github.com/anthropics/anthropic-sdk-go/v2#BetaRepositoryWritableErrorDetails">BetaRepositoryWritableErrorDetails</a>
- <a href="https://pkg.go.dev/github.com/anthropics/anthropic-sdk-go/v2">anthropic</a>.<a href="https://pkg.go.dev/github.com/anthropics/anthropic-sdk-go/v2#BetaSlackChannelSetUpEnvironmentNotFoundErrorDetails">BetaSlackChannelSetUpEnvironmentNotFoundErrorDetails</a>
- <a href="https://pkg.go.dev/github.com/anthropics/anthropic-sdk-go/v2">anthropic</a>.<a href="https://pkg.go.dev/github.com/anthropics/anthropic-sdk-go/v2#BetaSlackChannelSetUpSettingsConflictErrorDetails">BetaSlackChannelSetUpSettingsConflictErrorDetails</a>
- <a href="https://pkg.go.dev/github.com/anthropics/anthropic-sdk-go/v2">anthropic</a>.<a href="https://pkg.go.dev/github.com/anthropics/anthropic-sdk-go/v2#BetaSlackChannelSetUpSettingsRefusedErrorDetails">BetaSlackChannelSetUpSettingsRefusedErrorDetails</a>

#### SlackChannels

Response Types:

- <a href="https://pkg.go.dev/github.com/anthropics/anthropic-sdk-go/v2">anthropic</a>.<a href="https://pkg.go.dev/github.com/anthropics/anthropic-sdk-go/v2#BetaClaudeTagDeletedSlackChannel">BetaClaudeTagDeletedSlackChannel</a>
- <a href="https://pkg.go.dev/github.com/anthropics/anthropic-sdk-go/v2">anthropic</a>.<a href="https://pkg.go.dev/github.com/anthropics/anthropic-sdk-go/v2#BetaClaudeTagSlackChannel">BetaClaudeTagSlackChannel</a>

Methods:

- <code title="post /v1/organizations/claude_tag/slack_channels">client.Beta.Organization.ClaudeTag.SlackChannels.<a href="https://pkg.go.dev/github.com/anthropics/anthropic-sdk-go/v2#BetaOrganizationClaudeTagSlackChannelService.New">New</a>(ctx <a href="https://pkg.go.dev/context">context</a>.<a href="https://pkg.go.dev/context#Context">Context</a>, params <a href="https://pkg.go.dev/github.com/anthropics/anthropic-sdk-go/v2">anthropic</a>.<a href="https://pkg.go.dev/github.com/anthropics/anthropic-sdk-go/v2#BetaOrganizationClaudeTagSlackChannelNewParams">BetaOrganizationClaudeTagSlackChannelNewParams</a>) (\*<a href="https://pkg.go.dev/github.com/anthropics/anthropic-sdk-go/v2">anthropic</a>.<a href="https://pkg.go.dev/github.com/anthropics/anthropic-sdk-go/v2#BetaClaudeTagSlackChannel">BetaClaudeTagSlackChannel</a>, <a href="https://pkg.go.dev/builtin#error">error</a>)</code>
- <code title="get /v1/organizations/claude_tag/slack_channels/{id}">client.Beta.Organization.ClaudeTag.SlackChannels.<a href="https://pkg.go.dev/github.com/anthropics/anthropic-sdk-go/v2#BetaOrganizationClaudeTagSlackChannelService.Get">Get</a>(ctx <a href="https://pkg.go.dev/context">context</a>.<a href="https://pkg.go.dev/context#Context">Context</a>, id <a href="https://pkg.go.dev/builtin#string">string</a>, params <a href="https://pkg.go.dev/github.com/anthropics/anthropic-sdk-go/v2">anthropic</a>.<a href="https://pkg.go.dev/github.com/anthropics/anthropic-sdk-go/v2#BetaOrganizationClaudeTagSlackChannelGetParams">BetaOrganizationClaudeTagSlackChannelGetParams</a>) (\*<a href="https://pkg.go.dev/github.com/anthropics/anthropic-sdk-go/v2">anthropic</a>.<a href="https://pkg.go.dev/github.com/anthropics/anthropic-sdk-go/v2#BetaClaudeTagSlackChannel">BetaClaudeTagSlackChannel</a>, <a href="https://pkg.go.dev/builtin#error">error</a>)</code>
- <code title="post /v1/organizations/claude_tag/slack_channels/{id}">client.Beta.Organization.ClaudeTag.SlackChannels.<a href="https://pkg.go.dev/github.com/anthropics/anthropic-sdk-go/v2#BetaOrganizationClaudeTagSlackChannelService.Update">Update</a>(ctx <a href="https://pkg.go.dev/context">context</a>.<a href="https://pkg.go.dev/context#Context">Context</a>, id <a href="https://pkg.go.dev/builtin#string">string</a>, params <a href="https://pkg.go.dev/github.com/anthropics/anthropic-sdk-go/v2">anthropic</a>.<a href="https://pkg.go.dev/github.com/anthropics/anthropic-sdk-go/v2#BetaOrganizationClaudeTagSlackChannelUpdateParams">BetaOrganizationClaudeTagSlackChannelUpdateParams</a>) (\*<a href="https://pkg.go.dev/github.com/anthropics/anthropic-sdk-go/v2">anthropic</a>.<a href="https://pkg.go.dev/github.com/anthropics/anthropic-sdk-go/v2#BetaClaudeTagSlackChannel">BetaClaudeTagSlackChannel</a>, <a href="https://pkg.go.dev/builtin#error">error</a>)</code>
- <code title="get /v1/organizations/claude_tag/slack_channels">client.Beta.Organization.ClaudeTag.SlackChannels.<a href="https://pkg.go.dev/github.com/anthropics/anthropic-sdk-go/v2#BetaOrganizationClaudeTagSlackChannelService.List">List</a>(ctx <a href="https://pkg.go.dev/context">context</a>.<a href="https://pkg.go.dev/context#Context">Context</a>, params <a href="https://pkg.go.dev/github.com/anthropics/anthropic-sdk-go/v2">anthropic</a>.<a href="https://pkg.go.dev/github.com/anthropics/anthropic-sdk-go/v2#BetaOrganizationClaudeTagSlackChannelListParams">BetaOrganizationClaudeTagSlackChannelListParams</a>) (\*<a href="https://pkg.go.dev/github.com/anthropics/anthropic-sdk-go/v2/packages/pagination">pagination</a>.<a href="https://pkg.go.dev/github.com/anthropics/anthropic-sdk-go/v2/packages/pagination#PageCursor">PageCursor</a>[<a href="https://pkg.go.dev/github.com/anthropics/anthropic-sdk-go/v2">anthropic</a>.<a href="https://pkg.go.dev/github.com/anthropics/anthropic-sdk-go/v2#BetaClaudeTagSlackChannel">BetaClaudeTagSlackChannel</a>], <a href="https://pkg.go.dev/builtin#error">error</a>)</code>
- <code title="delete /v1/organizations/claude_tag/slack_channels/{id}">client.Beta.Organization.ClaudeTag.SlackChannels.<a href="https://pkg.go.dev/github.com/anthropics/anthropic-sdk-go/v2#BetaOrganizationClaudeTagSlackChannelService.Delete">Delete</a>(ctx <a href="https://pkg.go.dev/context">context</a>.<a href="https://pkg.go.dev/context#Context">Context</a>, id <a href="https://pkg.go.dev/builtin#string">string</a>, body <a href="https://pkg.go.dev/github.com/anthropics/anthropic-sdk-go/v2">anthropic</a>.<a href="https://pkg.go.dev/github.com/anthropics/anthropic-sdk-go/v2#BetaOrganizationClaudeTagSlackChannelDeleteParams">BetaOrganizationClaudeTagSlackChannelDeleteParams</a>) (\*<a href="https://pkg.go.dev/github.com/anthropics/anthropic-sdk-go/v2">anthropic</a>.<a href="https://pkg.go.dev/github.com/anthropics/anthropic-sdk-go/v2#BetaClaudeTagDeletedSlackChannel">BetaClaudeTagDeletedSlackChannel</a>, <a href="https://pkg.go.dev/builtin#error">error</a>)</code>
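
`List` returns a `PageCursor`, so a full listing can span several requests. The following is a minimal sketch of cursor pagination against the list route above, written with the standard library and canned responses instead of the SDK. The `data` and `next_page` response fields, the `page` query parameter, the sample IDs, and the `cursorPage`, `listAll`, and `fakeFetch` names are assumptions for illustration.

```go
package main

import (
	"encoding/json"
	"fmt"
	"net/url"
)

const channelsPath = "/v1/organizations/claude_tag/slack_channels"

// cursorPage is a hypothetical stand-in for one page of results.
// Assumption: the JSON field names below.
type cursorPage struct {
	Data     []json.RawMessage `json:"data"`
	NextPage string            `json:"next_page"`
}

// listAll is a hypothetical helper that follows cursors until a page has
// none, and returns the items from every page in order.
func listAll(path string, fetch func(string) ([]byte, error)) ([]json.RawMessage, error) {
	var items []json.RawMessage
	target := path
	for {
		body, err := fetch(target)
		if err != nil {
			return nil, err
		}
		var page cursorPage // a null or missing cursor leaves NextPage empty
		if err := json.Unmarshal(body, &page); err != nil {
			return nil, err
		}
		items = append(items, page.Data...)
		if page.NextPage == "" {
			return items, nil
		}
		// Assumption: the cursor is sent back as the "page" query parameter.
		target = path + "?page=" + url.QueryEscape(page.NextPage)
	}
}

// fakeFetch serves two hypothetical pages in place of a network call.
func fakeFetch(target string) ([]byte, error) {
	pages := map[string]string{
		channelsPath:              `{"data":[{"id":"a"},{"id":"b"}],"next_page":"p2"}`,
		channelsPath + "?page=p2": `{"data":[{"id":"c"}],"next_page":null}`,
	}
	body, ok := pages[target]
	if !ok {
		return nil, fmt.Errorf("no page for %s", target)
	}
	return []byte(body), nil
}

func main() {
	items, err := listAll(channelsPath, fakeFetch)
	if err != nil {
		panic(err)
	}
	fmt.Println(len(items)) // prints 3
}
```

The other `List` methods in this section also return a `PageCursor`, so the same loop should carry over with a different path.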

#### SlackWorkspaces

Response Types:

- <a href="https://pkg.go.dev/github.com/anthropics/anthropic-sdk-go/v2">anthropic</a>.<a href="https://pkg.go.dev/github.com/anthropics/anthropic-sdk-go/v2#BetaClaudeTagSlackWorkspace">BetaClaudeTagSlackWorkspace</a>

Methods:

- <code title="get /v1/organizations/claude_tag/slack_workspaces/{id}">client.Beta.Organization.ClaudeTag.SlackWorkspaces.<a href="https://pkg.go.dev/github.com/anthropics/anthropic-sdk-go/v2#BetaOrganizationClaudeTagSlackWorkspaceService.Get">Get</a>(ctx <a href="https://pkg.go.dev/context">context</a>.<a href="https://pkg.go.dev/context#Context">Context</a>, id <a href="https://pkg.go.dev/builtin#string">string</a>, params <a href="https://pkg.go.dev/github.com/anthropics/anthropic-sdk-go/v2">anthropic</a>.<a href="https://pkg.go.dev/github.com/anthropics/anthropic-sdk-go/v2#BetaOrganizationClaudeTagSlackWorkspaceGetParams">BetaOrganizationClaudeTagSlackWorkspaceGetParams</a>) (\*<a href="https://pkg.go.dev/github.com/anthropics/anthropic-sdk-go/v2">anthropic</a>.<a href="https://pkg.go.dev/github.com/anthropics/anthropic-sdk-go/v2#BetaClaudeTagSlackWorkspace">BetaClaudeTagSlackWorkspace</a>, <a href="https://pkg.go.dev/builtin#error">error</a>)</code>
- <code title="post /v1/organizations/claude_tag/slack_workspaces/{id}">client.Beta.Organization.ClaudeTag.SlackWorkspaces.<a href="https://pkg.go.dev/github.com/anthropics/anthropic-sdk-go/v2#BetaOrganizationClaudeTagSlackWorkspaceService.Update">Update</a>(ctx <a href="https://pkg.go.dev/context">context</a>.<a href="https://pkg.go.dev/context#Context">Context</a>, id <a href="https://pkg.go.dev/builtin#string">string</a>, params <a href="https://pkg.go.dev/github.com/anthropics/anthropic-sdk-go/v2">anthropic</a>.<a href="https://pkg.go.dev/github.com/anthropics/anthropic-sdk-go/v2#BetaOrganizationClaudeTagSlackWorkspaceUpdateParams">BetaOrganizationClaudeTagSlackWorkspaceUpdateParams</a>) (\*<a href="https://pkg.go.dev/github.com/anthropics/anthropic-sdk-go/v2">anthropic</a>.<a href="https://pkg.go.dev/github.com/anthropics/anthropic-sdk-go/v2#BetaClaudeTagSlackWorkspace">BetaClaudeTagSlackWorkspace</a>, <a href="https://pkg.go.dev/builtin#error">error</a>)</code>
- <code title="get /v1/organizations/claude_tag/slack_workspaces">client.Beta.Organization.ClaudeTag.SlackWorkspaces.<a href="https://pkg.go.dev/github.com/anthropics/anthropic-sdk-go/v2#BetaOrganizationClaudeTagSlackWorkspaceService.List">List</a>(ctx <a href="https://pkg.go.dev/context">context</a>.<a href="https://pkg.go.dev/context#Context">Context</a>, params <a href="https://pkg.go.dev/github.com/anthropics/anthropic-sdk-go/v2">anthropic</a>.<a href="https://pkg.go.dev/github.com/anthropics/anthropic-sdk-go/v2#BetaOrganizationClaudeTagSlackWorkspaceListParams">BetaOrganizationClaudeTagSlackWorkspaceListParams</a>) (\*<a href="https://pkg.go.dev/github.com/anthropics/anthropic-sdk-go/v2/packages/pagination">pagination</a>.<a href="https://pkg.go.dev/github.com/anthropics/anthropic-sdk-go/v2/packages/pagination#PageCursor">PageCursor</a>[<a href="https://pkg.go.dev/github.com/anthropics/anthropic-sdk-go/v2">anthropic</a>.<a href="https://pkg.go.dev/github.com/anthropics/anthropic-sdk-go/v2#BetaClaudeTagSlackWorkspace">BetaClaudeTagSlackWorkspace</a>], <a href="https://pkg.go.dev/builtin#error">error</a>)</code>

#### Bundles

Response Types:

- <a href="https://pkg.go.dev/github.com/anthropics/anthropic-sdk-go/v2">anthropic</a>.<a href="https://pkg.go.dev/github.com/anthropics/anthropic-sdk-go/v2#BetaClaudeTagBundle">BetaClaudeTagBundle</a>

Methods:

- <code title="post /v1/organizations/claude_tag/bundles">client.Beta.Organization.ClaudeTag.Bundles.<a href="https://pkg.go.dev/github.com/anthropics/anthropic-sdk-go/v2#BetaOrganizationClaudeTagBundleService.New">New</a>(ctx <a href="https://pkg.go.dev/context">context</a>.<a href="https://pkg.go.dev/context#Context">Context</a>, params <a href="https://pkg.go.dev/github.com/anthropics/anthropic-sdk-go/v2">anthropic</a>.<a href="https://pkg.go.dev/github.com/anthropics/anthropic-sdk-go/v2#BetaOrganizationClaudeTagBundleNewParams">BetaOrganizationClaudeTagBundleNewParams</a>) (\*<a href="https://pkg.go.dev/github.com/anthropics/anthropic-sdk-go/v2">anthropic</a>.<a href="https://pkg.go.dev/github.com/anthropics/anthropic-sdk-go/v2#BetaClaudeTagBundle">BetaClaudeTagBundle</a>, <a href="https://pkg.go.dev/builtin#error">error</a>)</code>
- <code title="get /v1/organizations/claude_tag/bundles/{bundle_id}">client.Beta.Organization.ClaudeTag.Bundles.<a href="https://pkg.go.dev/github.com/anthropics/anthropic-sdk-go/v2#BetaOrganizationClaudeTagBundleService.Get">Get</a>(ctx <a href="https://pkg.go.dev/context">context</a>.<a href="https://pkg.go.dev/context#Context">Context</a>, bundleID <a href="https://pkg.go.dev/builtin#string">string</a>, query <a href="https://pkg.go.dev/github.com/anthropics/anthropic-sdk-go/v2">anthropic</a>.<a href="https://pkg.go.dev/github.com/anthropics/anthropic-sdk-go/v2#BetaOrganizationClaudeTagBundleGetParams">BetaOrganizationClaudeTagBundleGetParams</a>) (\*<a href="https://pkg.go.dev/github.com/anthropics/anthropic-sdk-go/v2">anthropic</a>.<a href="https://pkg.go.dev/github.com/anthropics/anthropic-sdk-go/v2#BetaClaudeTagBundle">BetaClaudeTagBundle</a>, <a href="https://pkg.go.dev/builtin#error">error</a>)</code>
- <code title="post /v1/organizations/claude_tag/bundles/{bundle_id}">client.Beta.Organization.ClaudeTag.Bundles.<a href="https://pkg.go.dev/github.com/anthropics/anthropic-sdk-go/v2#BetaOrganizationClaudeTagBundleService.Update">Update</a>(ctx <a href="https://pkg.go.dev/context">context</a>.<a href="https://pkg.go.dev/context#Context">Context</a>, bundleID <a href="https://pkg.go.dev/builtin#string">string</a>, params <a href="https://pkg.go.dev/github.com/anthropics/anthropic-sdk-go/v2">anthropic</a>.<a href="https://pkg.go.dev/github.com/anthropics/anthropic-sdk-go/v2#BetaOrganizationClaudeTagBundleUpdateParams">BetaOrganizationClaudeTagBundleUpdateParams</a>) (\*<a href="https://pkg.go.dev/github.com/anthropics/anthropic-sdk-go/v2">anthropic</a>.<a href="https://pkg.go.dev/github.com/anthropics/anthropic-sdk-go/v2#BetaClaudeTagBundle">BetaClaudeTagBundle</a>, <a href="https://pkg.go.dev/builtin#error">error</a>)</code>
- <code title="get /v1/organizations/claude_tag/bundles">client.Beta.Organization.ClaudeTag.Bundles.<a href="https://pkg.go.dev/github.com/anthropics/anthropic-sdk-go/v2#BetaOrganizationClaudeTagBundleService.List">List</a>(ctx <a href="https://pkg.go.dev/context">context</a>.<a href="https://pkg.go.dev/context#Context">Context</a>, params <a href="https://pkg.go.dev/github.com/anthropics/anthropic-sdk-go/v2">anthropic</a>.<a href="https://pkg.go.dev/github.com/anthropics/anthropic-sdk-go/v2#BetaOrganizationClaudeTagBundleListParams">BetaOrganizationClaudeTagBundleListParams</a>) (\*<a href="https://pkg.go.dev/github.com/anthropics/anthropic-sdk-go/v2/packages/pagination">pagination</a>.<a href="https://pkg.go.dev/github.com/anthropics/anthropic-sdk-go/v2/packages/pagination#PageCursor">PageCursor</a>[<a href="https://pkg.go.dev/github.com/anthropics/anthropic-sdk-go/v2">anthropic</a>.<a href="https://pkg.go.dev/github.com/anthropics/anthropic-sdk-go/v2#BetaClaudeTagBundle">BetaClaudeTagBundle</a>], <a href="https://pkg.go.dev/builtin#error">error</a>)</code>

##### Plugins

Response Types:

- <a href="https://pkg.go.dev/github.com/anthropics/anthropic-sdk-go/v2">anthropic</a>.<a href="https://pkg.go.dev/github.com/anthropics/anthropic-sdk-go/v2#BetaClaudeTagBundlePlugins">BetaClaudeTagBundlePlugins</a>

Methods:

- <code title="get /v1/organizations/claude_tag/bundles/{bundle_id}/plugins">client.Beta.Organization.ClaudeTag.Bundles.Plugins.<a href="https://pkg.go.dev/github.com/anthropics/anthropic-sdk-go/v2#BetaOrganizationClaudeTagBundlePluginService.Get">Get</a>(ctx <a href="https://pkg.go.dev/context">context</a>.<a href="https://pkg.go.dev/context#Context">Context</a>, bundleID <a href="https://pkg.go.dev/builtin#string">string</a>, query <a href="https://pkg.go.dev/github.com/anthropics/anthropic-sdk-go/v2">anthropic</a>.<a href="https://pkg.go.dev/github.com/anthropics/anthropic-sdk-go/v2#BetaOrganizationClaudeTagBundlePluginGetParams">BetaOrganizationClaudeTagBundlePluginGetParams</a>) (\*<a href="https://pkg.go.dev/github.com/anthropics/anthropic-sdk-go/v2">anthropic</a>.<a href="https://pkg.go.dev/github.com/anthropics/anthropic-sdk-go/v2#BetaClaudeTagBundlePlugins">BetaClaudeTagBundlePlugins</a>, <a href="https://pkg.go.dev/builtin#error">error</a>)</code>
- <code title="post /v1/organizations/claude_tag/bundles/{bundle_id}/plugins">client.Beta.Organization.ClaudeTag.Bundles.Plugins.<a href="https://pkg.go.dev/github.com/anthropics/anthropic-sdk-go/v2#BetaOrganizationClaudeTagBundlePluginService.Update">Update</a>(ctx <a href="https://pkg.go.dev/context">context</a>.<a href="https://pkg.go.dev/context#Context">Context</a>, bundleID <a href="https://pkg.go.dev/builtin#string">string</a>, params <a href="https://pkg.go.dev/github.com/anthropics/anthropic-sdk-go/v2">anthropic</a>.<a href="https://pkg.go.dev/github.com/anthropics/anthropic-sdk-go/v2#BetaOrganizationClaudeTagBundlePluginUpdateParams">BetaOrganizationClaudeTagBundlePluginUpdateParams</a>) (\*<a href="https://pkg.go.dev/github.com/anthropics/anthropic-sdk-go/v2">anthropic</a>.<a href="https://pkg.go.dev/github.com/anthropics/anthropic-sdk-go/v2#BetaClaudeTagBundlePlugins">BetaClaudeTagBundlePlugins</a>, <a href="https://pkg.go.dev/builtin#error">error</a>)</code>

##### Repositories

Response Types:

- <a href="https://pkg.go.dev/github.com/anthropics/anthropic-sdk-go/v2">anthropic</a>.<a href="https://pkg.go.dev/github.com/anthropics/anthropic-sdk-go/v2#BetaClaudeTagBundleRepositories">BetaClaudeTagBundleRepositories</a>

Methods:

- <code title="get /v1/organizations/claude_tag/bundles/{bundle_id}/repositories">client.Beta.Organization.ClaudeTag.Bundles.Repositories.<a href="https://pkg.go.dev/github.com/anthropics/anthropic-sdk-go/v2#BetaOrganizationClaudeTagBundleRepositoryService.Get">Get</a>(ctx <a href="https://pkg.go.dev/context">context</a>.<a href="https://pkg.go.dev/context#Context">Context</a>, bundleID <a href="https://pkg.go.dev/builtin#string">string</a>, query <a href="https://pkg.go.dev/github.com/anthropics/anthropic-sdk-go/v2">anthropic</a>.<a href="https://pkg.go.dev/github.com/anthropics/anthropic-sdk-go/v2#BetaOrganizationClaudeTagBundleRepositoryGetParams">BetaOrganizationClaudeTagBundleRepositoryGetParams</a>) (\*<a href="https://pkg.go.dev/github.com/anthropics/anthropic-sdk-go/v2">anthropic</a>.<a href="https://pkg.go.dev/github.com/anthropics/anthropic-sdk-go/v2#BetaClaudeTagBundleRepositories">BetaClaudeTagBundleRepositories</a>, <a href="https://pkg.go.dev/builtin#error">error</a>)</code>
- <code title="post /v1/organizations/claude_tag/bundles/{bundle_id}/repositories">client.Beta.Organization.ClaudeTag.Bundles.Repositories.<a href="https://pkg.go.dev/github.com/anthropics/anthropic-sdk-go/v2#BetaOrganizationClaudeTagBundleRepositoryService.Update">Update</a>(ctx <a href="https://pkg.go.dev/context">context</a>.<a href="https://pkg.go.dev/context#Context">Context</a>, bundleID <a href="https://pkg.go.dev/builtin#string">string</a>, params <a href="https://pkg.go.dev/github.com/anthropics/anthropic-sdk-go/v2">anthropic</a>.<a href="https://pkg.go.dev/github.com/anthropics/anthropic-sdk-go/v2#BetaOrganizationClaudeTagBundleRepositoryUpdateParams">BetaOrganizationClaudeTagBundleRepositoryUpdateParams</a>) (\*<a href="https://pkg.go.dev/github.com/anthropics/anthropic-sdk-go/v2">anthropic</a>.<a href="https://pkg.go.dev/github.com/anthropics/anthropic-sdk-go/v2#BetaClaudeTagBundleRepositories">BetaClaudeTagBundleRepositories</a>, <a href="https://pkg.go.dev/builtin#error">error</a>)</code>
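
Both methods return the same `BetaClaudeTagBundleRepositories` type, which suggests a read, modify, write pattern. The sketch below mirrors the two signatures with local stand-in types that carry the `Repositories` field, plus an in-memory service. `Update` replaces the `Repositories` list with the one that is sent.

```go
package main

import (
	"context"
	"fmt"
)

// Hypothetical stand-ins for the SDK response and params types.
type repos struct{ Repositories []string }
type getParams struct{}
type updateParams struct{ Repositories []string }

// repoService mirrors the argument order of the Get and Update signatures.
type repoService interface {
	Get(ctx context.Context, bundleID string, query getParams) (*repos, error)
	Update(ctx context.Context, bundleID string, params updateParams) (*repos, error)
}

// addRepo reads the current list and writes it back with name appended.
// Update replaces the full list rather than merging into it.
func addRepo(ctx context.Context, svc repoService, bundleID, name string) (*repos, error) {
	current, err := svc.Get(ctx, bundleID, getParams{})
	if err != nil {
		return nil, fmt.Errorf("get repositories: %w", err)
	}
	for _, n := range current.Repositories {
		if n == name {
			return current, nil // already present, skip the write
		}
	}
	// Copy before appending so the response slice is left untouched.
	next := append(append([]string{}, current.Repositories...), name)
	updated, err := svc.Update(ctx, bundleID, updateParams{Repositories: next})
	if err != nil {
		return nil, fmt.Errorf("update repositories: %w", err)
	}
	return updated, nil
}

// fakeService is a hypothetical in-memory implementation keyed by bundle ID.
type fakeService map[string][]string

func (f fakeService) Get(_ context.Context, id string, _ getParams) (*repos, error) {
	return &repos{Repositories: f[id]}, nil
}

func (f fakeService) Update(_ context.Context, id string, p updateParams) (*repos, error) {
	f[id] = p.Repositories
	return &repos{Repositories: p.Repositories}, nil
}

func main() {
	svc := fakeService{"bundle_123": {"acme/api"}} // placeholder data
	out, err := addRepo(context.Background(), svc, "bundle_123", "acme/web")
	if err != nil {
		panic(err)
	}
	fmt.Println(out.Repositories) // [acme/api acme/web]
}
```

The two calls in this sketch are not atomic, so a concurrent writer could be overwritten between the read and the write.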

##### Credentials

Params Types:

- <a href="https://pkg.go.dev/github.com/anthropics/anthropic-sdk-go/v2">anthropic</a>.<a href="https://pkg.go.dev/github.com/anthropics/anthropic-sdk-go/v2#BetaClaudeTagBundleCredentialAuthParamUnion">BetaClaudeTagBundleCredentialAuthParamUnion</a>
- <a href="https://pkg.go.dev/github.com/anthropics/anthropic-sdk-go/v2">anthropic</a>.<a href="https://pkg.go.dev/github.com/anthropics/anthropic-sdk-go/v2#BetaClaudeTagBundleCredentialAuthUpdateUnionParam">BetaClaudeTagBundleCredentialAuthUpdateUnionParam</a>
- <a href="https://pkg.go.dev/github.com/anthropics/anthropic-sdk-go/v2">anthropic</a>.<a href="https://pkg.go.dev/github.com/anthropics/anthropic-sdk-go/v2#BetaClaudeTagBundleCredentialBasicAuthParam">BetaClaudeTagBundleCredentialBasicAuthParam</a>
- <a href="https://pkg.go.dev/github.com/anthropics/anthropic-sdk-go/v2">anthropic</a>.<a href="https://pkg.go.dev/github.com/anthropics/anthropic-sdk-go/v2#BetaClaudeTagBundleCredentialBearerAuthParam">BetaClaudeTagBundleCredentialBearerAuthParam</a>
- <a href="https://pkg.go.dev/github.com/anthropics/anthropic-sdk-go/v2">anthropic</a>.<a href="https://pkg.go.dev/github.com/anthropics/anthropic-sdk-go/v2#BetaClaudeTagBundleCredentialGCPServiceAccountKeyAuthParam">BetaClaudeTagBundleCredentialGCPServiceAccountKeyAuthParam</a>
- <a href="https://pkg.go.dev/github.com/anthropics/anthropic-sdk-go/v2">anthropic</a>.<a href="https://pkg.go.dev/github.com/anthropics/anthropic-sdk-go/v2#BetaClaudeTagBundleCredentialGCPServiceAccountKeyAuthUpdateParam">BetaClaudeTagBundleCredentialGCPServiceAccountKeyAuthUpdateParam</a>
- <a href="https://pkg.go.dev/github.com/anthropics/anthropic-sdk-go/v2">anthropic</a>.<a href="https://pkg.go.dev/github.com/anthropics/anthropic-sdk-go/v2#BetaClaudeTagBundleCredentialHeaderParam">BetaClaudeTagBundleCredentialHeaderParam</a>
- <a href="https://pkg.go.dev/github.com/anthropics/anthropic-sdk-go/v2">anthropic</a>.<a href="https://pkg.go.dev/github.com/anthropics/anthropic-sdk-go/v2#BetaClaudeTagBundleCredentialOAuth2JWTBearerAuthParam">BetaClaudeTagBundleCredentialOAuth2JWTBearerAuthParam</a>
- <a href="https://pkg.go.dev/github.com/anthropics/anthropic-sdk-go/v2">anthropic</a>.<a href="https://pkg.go.dev/github.com/anthropics/anthropic-sdk-go/v2#BetaClaudeTagBundleCredentialOAuth2JWTBearerAuthUpdateParam">BetaClaudeTagBundleCredentialOAuth2JWTBearerAuthUpdateParam</a>

Response Types:

- <a href="https://pkg.go.dev/github.com/anthropics/anthropic-sdk-go/v2">anthropic</a>.<a href="https://pkg.go.dev/github.com/anthropics/anthropic-sdk-go/v2#BetaClaudeTagBundleCredential">BetaClaudeTagBundleCredential</a>
- <a href="https://pkg.go.dev/github.com/anthropics/anthropic-sdk-go/v2">anthropic</a>.<a href="https://pkg.go.dev/github.com/anthropics/anthropic-sdk-go/v2#BetaClaudeTagBundleCredentialAnthropicOIDCAuth">BetaClaudeTagBundleCredentialAnthropicOIDCAuth</a>
- <a href="https://pkg.go.dev/github.com/anthropics/anthropic-sdk-go/v2">anthropic</a>.<a href="https://pkg.go.dev/github.com/anthropics/anthropic-sdk-go/v2#BetaClaudeTagBundleCredentialAuthUnion">BetaClaudeTagBundleCredentialAuthUnion</a>
- <a href="https://pkg.go.dev/github.com/anthropics/anthropic-sdk-go/v2">anthropic</a>.<a href="https://pkg.go.dev/github.com/anthropics/anthropic-sdk-go/v2#BetaClaudeTagBundleCredentialAWSSigV4Auth">BetaClaudeTagBundleCredentialAWSSigV4Auth</a>
- <a href="https://pkg.go.dev/github.com/anthropics/anthropic-sdk-go/v2">anthropic</a>.<a href="https://pkg.go.dev/github.com/anthropics/anthropic-sdk-go/v2#BetaClaudeTagBundleCredentialBasicAuth">BetaClaudeTagBundleCredentialBasicAuth</a>
- <a href="https://pkg.go.dev/github.com/anthropics/anthropic-sdk-go/v2">anthropic</a>.<a href="https://pkg.go.dev/github.com/anthropics/anthropic-sdk-go/v2#BetaClaudeTagBundleCredentialBearerAuth">BetaClaudeTagBundleCredentialBearerAuth</a>
- <a href="https://pkg.go.dev/github.com/anthropics/anthropic-sdk-go/v2">anthropic</a>.<a href="https://pkg.go.dev/github.com/anthropics/anthropic-sdk-go/v2#BetaClaudeTagBundleCredentialBodyParamAuthResp">BetaClaudeTagBundleCredentialBodyParamAuthResp</a>
- <a href="https://pkg.go.dev/github.com/anthropics/anthropic-sdk-go/v2">anthropic</a>.<a href="https://pkg.go.dev/github.com/anthropics/anthropic-sdk-go/v2#BetaClaudeTagBundleCredentialGCPIAPAuth">BetaClaudeTagBundleCredentialGCPIAPAuth</a>
- <a href="https://pkg.go.dev/github.com/anthropics/anthropic-sdk-go/v2">anthropic</a>.<a href="https://pkg.go.dev/github.com/anthropics/anthropic-sdk-go/v2#BetaClaudeTagBundleCredentialGCPServiceAccountKeyAuth">BetaClaudeTagBundleCredentialGCPServiceAccountKeyAuth</a>
- <a href="https://pkg.go.dev/github.com/anthropics/anthropic-sdk-go/v2">anthropic</a>.<a href="https://pkg.go.dev/github.com/anthropics/anthropic-sdk-go/v2#BetaClaudeTagBundleCredentialHeader">BetaClaudeTagBundleCredentialHeader</a>
- <a href="https://pkg.go.dev/github.com/anthropics/anthropic-sdk-go/v2">anthropic</a>.<a href="https://pkg.go.dev/github.com/anthropics/anthropic-sdk-go/v2#BetaClaudeTagBundleCredentialMCPOAuthAuth">BetaClaudeTagBundleCredentialMCPOAuthAuth</a>
- <a href="https://pkg.go.dev/github.com/anthropics/anthropic-sdk-go/v2">anthropic</a>.<a href="https://pkg.go.dev/github.com/anthropics/anthropic-sdk-go/v2#BetaClaudeTagBundleCredentialOAuth2AuthorizationCodeAuth">BetaClaudeTagBundleCredentialOAuth2AuthorizationCodeAuth</a>
- <a href="https://pkg.go.dev/github.com/anthropics/anthropic-sdk-go/v2">anthropic</a>.<a href="https://pkg.go.dev/github.com/anthropics/anthropic-sdk-go/v2#BetaClaudeTagBundleCredentialOAuth2ClientCredentialsAuth">BetaClaudeTagBundleCredentialOAuth2ClientCredentialsAuth</a>
- <a href="https://pkg.go.dev/github.com/anthropics/anthropic-sdk-go/v2">anthropic</a>.<a href="https://pkg.go.dev/github.com/anthropics/anthropic-sdk-go/v2#BetaClaudeTagBundleCredentialOAuth2JWTBearerAuth">BetaClaudeTagBundleCredentialOAuth2JWTBearerAuth</a>
- <a href="https://pkg.go.dev/github.com/anthropics/anthropic-sdk-go/v2">anthropic</a>.<a href="https://pkg.go.dev/github.com/anthropics/anthropic-sdk-go/v2#BetaClaudeTagDeletedBundleCredential">BetaClaudeTagDeletedBundleCredential</a>

Methods:

- <code title="post /v1/organizations/claude_tag/bundles/{bundle_id}/credentials">client.Beta.Organization.ClaudeTag.Bundles.Credentials.<a href="https://pkg.go.dev/github.com/anthropics/anthropic-sdk-go/v2#BetaOrganizationClaudeTagBundleCredentialService.New">New</a>(ctx <a href="https://pkg.go.dev/context">context</a>.<a href="https://pkg.go.dev/context#Context">Context</a>, bundleID <a href="https://pkg.go.dev/builtin#string">string</a>, params <a href="https://pkg.go.dev/github.com/anthropics/anthropic-sdk-go/v2">anthropic</a>.<a href="https://pkg.go.dev/github.com/anthropics/anthropic-sdk-go/v2#BetaOrganizationClaudeTagBundleCredentialNewParams">BetaOrganizationClaudeTagBundleCredentialNewParams</a>) (\*<a href="https://pkg.go.dev/github.com/anthropics/anthropic-sdk-go/v2">anthropic</a>.<a href="https://pkg.go.dev/github.com/anthropics/anthropic-sdk-go/v2#BetaClaudeTagBundleCredential">BetaClaudeTagBundleCredential</a>, <a href="https://pkg.go.dev/builtin#error">error</a>)</code>
- <code title="get /v1/organizations/claude_tag/bundles/{bundle_id}/credentials/{credential_id}">client.Beta.Organization.ClaudeTag.Bundles.Credentials.<a href="https://pkg.go.dev/github.com/anthropics/anthropic-sdk-go/v2#BetaOrganizationClaudeTagBundleCredentialService.Get">Get</a>(ctx <a href="https://pkg.go.dev/context">context</a>.<a href="https://pkg.go.dev/context#Context">Context</a>, credentialID <a href="https://pkg.go.dev/builtin#string">string</a>, params <a href="https://pkg.go.dev/github.com/anthropics/anthropic-sdk-go/v2">anthropic</a>.<a href="https://pkg.go.dev/github.com/anthropics/anthropic-sdk-go/v2#BetaOrganizationClaudeTagBundleCredentialGetParams">BetaOrganizationClaudeTagBundleCredentialGetParams</a>) (\*<a href="https://pkg.go.dev/github.com/anthropics/anthropic-sdk-go/v2">anthropic</a>.<a href="https://pkg.go.dev/github.com/anthropics/anthropic-sdk-go/v2#BetaClaudeTagBundleCredential">BetaClaudeTagBundleCredential</a>, <a href="https://pkg.go.dev/builtin#error">error</a>)</code>
- <code title="post /v1/organizations/claude_tag/bundles/{bundle_id}/credentials/{credential_id}">client.Beta.Organization.ClaudeTag.Bundles.Credentials.<a href="https://pkg.go.dev/github.com/anthropics/anthropic-sdk-go/v2#BetaOrganizationClaudeTagBundleCredentialService.Update">Update</a>(ctx <a href="https://pkg.go.dev/context">context</a>.<a href="https://pkg.go.dev/context#Context">Context</a>, credentialID <a href="https://pkg.go.dev/builtin#string">string</a>, params <a href="https://pkg.go.dev/github.com/anthropics/anthropic-sdk-go/v2">anthropic</a>.<a href="https://pkg.go.dev/github.com/anthropics/anthropic-sdk-go/v2#BetaOrganizationClaudeTagBundleCredentialUpdateParams">BetaOrganizationClaudeTagBundleCredentialUpdateParams</a>) (\*<a href="https://pkg.go.dev/github.com/anthropics/anthropic-sdk-go/v2">anthropic</a>.<a href="https://pkg.go.dev/github.com/anthropics/anthropic-sdk-go/v2#BetaClaudeTagBundleCredential">BetaClaudeTagBundleCredential</a>, <a href="https://pkg.go.dev/builtin#error">error</a>)</code>
- <code title="get /v1/organizations/claude_tag/bundles/{bundle_id}/credentials">client.Beta.Organization.ClaudeTag.Bundles.Credentials.<a href="https://pkg.go.dev/github.com/anthropics/anthropic-sdk-go/v2#BetaOrganizationClaudeTagBundleCredentialService.List">List</a>(ctx <a href="https://pkg.go.dev/context">context</a>.<a href="https://pkg.go.dev/context#Context">Context</a>, bundleID <a href="https://pkg.go.dev/builtin#string">string</a>, params <a href="https://pkg.go.dev/github.com/anthropics/anthropic-sdk-go/v2">anthropic</a>.<a href="https://pkg.go.dev/github.com/anthropics/anthropic-sdk-go/v2#BetaOrganizationClaudeTagBundleCredentialListParams">BetaOrganizationClaudeTagBundleCredentialListParams</a>) (\*<a href="https://pkg.go.dev/github.com/anthropics/anthropic-sdk-go/v2/packages/pagination">pagination</a>.<a href="https://pkg.go.dev/github.com/anthropics/anthropic-sdk-go/v2/packages/pagination#PageCursor">PageCursor</a>[<a href="https://pkg.go.dev/github.com/anthropics/anthropic-sdk-go/v2">anthropic</a>.<a href="https://pkg.go.dev/github.com/anthropics/anthropic-sdk-go/v2#BetaClaudeTagBundleCredential">BetaClaudeTagBundleCredential</a>], <a href="https://pkg.go.dev/builtin#error">error</a>)</code>
- <code title="delete /v1/organizations/claude_tag/bundles/{bundle_id}/credentials/{credential_id}">client.Beta.Organization.ClaudeTag.Bundles.Credentials.<a href="https://pkg.go.dev/github.com/anthropics/anthropic-sdk-go/v2#BetaOrganizationClaudeTagBundleCredentialService.Delete">Delete</a>(ctx <a href="https://pkg.go.dev/context">context</a>.<a href="https://pkg.go.dev/context#Context">Context</a>, credentialID <a href="https://pkg.go.dev/builtin#string">string</a>, params <a href="https://pkg.go.dev/github.com/anthropics/anthropic-sdk-go/v2">anthropic</a>.<a href="https://pkg.go.dev/github.com/anthropics/anthropic-sdk-go/v2#BetaOrganizationClaudeTagBundleCredentialDeleteParams">BetaOrganizationClaudeTagBundleCredentialDeleteParams</a>) (\*<a href="https://pkg.go.dev/github.com/anthropics/anthropic-sdk-go/v2">anthropic</a>.<a href="https://pkg.go.dev/github.com/anthropics/anthropic-sdk-go/v2#BetaClaudeTagDeletedBundleCredential">BetaClaudeTagDeletedBundleCredential</a>, <a href="https://pkg.go.dev/builtin#error">error</a>)</code>
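
`New` and `List` take `bundleID` as a positional argument, while `Get`, `Update`, and `Delete` take only `credentialID` even though their routes also contain `{bundle_id}`. The bundle ID therefore presumably travels in the params struct. This minimal sketch shows how the two route shapes could be assembled; the `BundleID` field name, the helper functions, and the IDs are assumptions.

```go
package main

import (
	"errors"
	"fmt"
	"net/url"
)

// credentialItemParams is a hypothetical stand-in for the Get, Update, and
// Delete params types. The BundleID field name is an assumption.
type credentialItemParams struct {
	BundleID string
}

// collectionPath (hypothetical) builds the route used by New and List.
func collectionPath(bundleID string) string {
	return "/v1/organizations/claude_tag/bundles/" + url.PathEscape(bundleID) + "/credentials"
}

// itemPath (hypothetical) builds the route used by Get, Update, and Delete.
// Both IDs are required because both appear in the path.
func itemPath(credentialID string, params credentialItemParams) (string, error) {
	if params.BundleID == "" {
		return "", errors.New("missing bundle ID")
	}
	if credentialID == "" {
		return "", errors.New("missing credential ID")
	}
	return collectionPath(params.BundleID) + "/" + url.PathEscape(credentialID), nil
}

func main() {
	fmt.Println(collectionPath("bundle_123"))
	// /v1/organizations/claude_tag/bundles/bundle_123/credentials

	path, err := itemPath("cred_456", credentialItemParams{BundleID: "bundle_123"})
	if err != nil {
		panic(err)
	}
	fmt.Println(path)
	// /v1/organizations/claude_tag/bundles/bundle_123/credentials/cred_456
}
```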

##### Domains

Params Types:

- <a href="https://pkg.go.dev/github.com/anthropics/anthropic-sdk-go/v2">anthropic</a>.<a href="https://pkg.go.dev/github.com/anthropics/anthropic-sdk-go/v2#BetaClaudeTagBundleDomainActionUnionParam">BetaClaudeTagBundleDomainActionUnionParam</a>
- <a href="https://pkg.go.dev/github.com/anthropics/anthropic-sdk-go/v2">anthropic</a>.<a href="https://pkg.go.dev/github.com/anthropics/anthropic-sdk-go/v2#BetaClaudeTagBundleDomainAllowParam">BetaClaudeTagBundleDomainAllowParam</a>
- <a href="https://pkg.go.dev/github.com/anthropics/anthropic-sdk-go/v2">anthropic</a>.<a href="https://pkg.go.dev/github.com/anthropics/anthropic-sdk-go/v2#BetaClaudeTagBundleDomainBlockParam">BetaClaudeTagBundleDomainBlockParam</a>
- <a href="https://pkg.go.dev/github.com/anthropics/anthropic-sdk-go/v2">anthropic</a>.<a href="https://pkg.go.dev/github.com/anthropics/anthropic-sdk-go/v2#BetaClaudeTagBundleDomainMatchParam">BetaClaudeTagBundleDomainMatchParam</a>
- <a href="https://pkg.go.dev/github.com/anthropics/anthropic-sdk-go/v2">anthropic</a>.<a href="https://pkg.go.dev/github.com/anthropics/anthropic-sdk-go/v2#BetaClaudeTagBundleDomainMatchUpdateParam">BetaClaudeTagBundleDomainMatchUpdateParam</a>
- <a href="https://pkg.go.dev/github.com/anthropics/anthropic-sdk-go/v2">anthropic</a>.<a href="https://pkg.go.dev/github.com/anthropics/anthropic-sdk-go/v2#BetaClaudeTagBundleDomainMethod">BetaClaudeTagBundleDomainMethod</a>

Response Types:

- <a href="https://pkg.go.dev/github.com/anthropics/anthropic-sdk-go/v2">anthropic</a>.<a href="https://pkg.go.dev/github.com/anthropics/anthropic-sdk-go/v2#BetaClaudeTagBundleDomain">BetaClaudeTagBundleDomain</a>
- <a href="https://pkg.go.dev/github.com/anthropics/anthropic-sdk-go/v2">anthropic</a>.<a href="https://pkg.go.dev/github.com/anthropics/anthropic-sdk-go/v2#BetaClaudeTagBundleDomainActionUnion">BetaClaudeTagBundleDomainActionUnion</a>
- <a href="https://pkg.go.dev/github.com/anthropics/anthropic-sdk-go/v2">anthropic</a>.<a href="https://pkg.go.dev/github.com/anthropics/anthropic-sdk-go/v2#BetaClaudeTagBundleDomainAllow">BetaClaudeTagBundleDomainAllow</a>
- <a href="https://pkg.go.dev/github.com/anthropics/anthropic-sdk-go/v2">anthropic</a>.<a href="https://pkg.go.dev/github.com/anthropics/anthropic-sdk-go/v2#BetaClaudeTagBundleDomainBlock">BetaClaudeTagBundleDomainBlock</a>
- <a href="https://pkg.go.dev/github.com/anthropics/anthropic-sdk-go/v2">anthropic</a>.<a href="https://pkg.go.dev/github.com/anthropics/anthropic-sdk-go/v2#BetaClaudeTagBundleDomainMatch">BetaClaudeTagBundleDomainMatch</a>
- <a href="https://pkg.go.dev/github.com/anthropics/anthropic-sdk-go/v2">anthropic</a>.<a href="https://pkg.go.dev/github.com/anthropics/anthropic-sdk-go/v2#BetaClaudeTagBundleDomainMethod">BetaClaudeTagBundleDomainMethod</a>
- <a href="https://pkg.go.dev/github.com/anthropics/anthropic-sdk-go/v2">anthropic</a>.<a href="https://pkg.go.dev/github.com/anthropics/anthropic-sdk-go/v2#BetaClaudeTagDeletedBundleDomain">BetaClaudeTagDeletedBundleDomain</a>

Methods:

- <code title="post /v1/organizations/claude_tag/bundles/{bundle_id}/domains">client.Beta.Organization.ClaudeTag.Bundles.Domains.<a href="https://pkg.go.dev/github.com/anthropics/anthropic-sdk-go/v2#BetaOrganizationClaudeTagBundleDomainService.New">New</a>(ctx <a href="https://pkg.go.dev/context">context</a>.<a href="https://pkg.go.dev/context#Context">Context</a>, bundleID <a href="https://pkg.go.dev/builtin#string">string</a>, params <a href="https://pkg.go.dev/github.com/anthropics/anthropic-sdk-go/v2">anthropic</a>.<a href="https://pkg.go.dev/github.com/anthropics/anthropic-sdk-go/v2#BetaOrganizationClaudeTagBundleDomainNewParams">BetaOrganizationClaudeTagBundleDomainNewParams</a>) (\*<a href="https://pkg.go.dev/github.com/anthropics/anthropic-sdk-go/v2">anthropic</a>.<a href="https://pkg.go.dev/github.com/anthropics/anthropic-sdk-go/v2#BetaClaudeTagBundleDomain">BetaClaudeTagBundleDomain</a>, <a href="https://pkg.go.dev/builtin#error">error</a>)</code>
- <code title="get /v1/organizations/claude_tag/bundles/{bundle_id}/domains/{domain_id}">client.Beta.Organization.ClaudeTag.Bundles.Domains.<a href="https://pkg.go.dev/github.com/anthropics/anthropic-sdk-go/v2#BetaOrganizationClaudeTagBundleDomainService.Get">Get</a>(ctx <a href="https://pkg.go.dev/context">context</a>.<a href="https://pkg.go.dev/context#Context">Context</a>, domainID <a href="https://pkg.go.dev/builtin#string">string</a>, params <a href="https://pkg.go.dev/github.com/anthropics/anthropic-sdk-go/v2">anthropic</a>.<a href="https://pkg.go.dev/github.com/anthropics/anthropic-sdk-go/v2#BetaOrganizationClaudeTagBundleDomainGetParams">BetaOrganizationClaudeTagBundleDomainGetParams</a>) (\*<a href="https://pkg.go.dev/github.com/anthropics/anthropic-sdk-go/v2">anthropic</a>.<a href="https://pkg.go.dev/github.com/anthropics/anthropic-sdk-go/v2#BetaClaudeTagBundleDomain">BetaClaudeTagBundleDomain</a>, <a href="https://pkg.go.dev/builtin#error">error</a>)</code>
- <code title="post /v1/organizations/claude_tag/bundles/{bundle_id}/domains/{domain_id}">client.Beta.Organization.ClaudeTag.Bundles.Domains.<a href="https://pkg.go.dev/github.com/anthropics/anthropic-sdk-go/v2#BetaOrganizationClaudeTagBundleDomainService.Update">Update</a>(ctx <a href="https://pkg.go.dev/context">context</a>.<a href="https://pkg.go.dev/context#Context">Context</a>, domainID <a href="https://pkg.go.dev/builtin#string">string</a>, params <a href="https://pkg.go.dev/github.com/anthropics/anthropic-sdk-go/v2">anthropic</a>.<a href="https://pkg.go.dev/github.com/anthropics/anthropic-sdk-go/v2#BetaOrganizationClaudeTagBundleDomainUpdateParams">BetaOrganizationClaudeTagBundleDomainUpdateParams</a>) (\*<a href="https://pkg.go.dev/github.com/anthropics/anthropic-sdk-go/v2">anthropic</a>.<a href="https://pkg.go.dev/github.com/anthropics/anthropic-sdk-go/v2#BetaClaudeTagBundleDomain">BetaClaudeTagBundleDomain</a>, <a href="https://pkg.go.dev/builtin#error">error</a>)</code>
- <code title="get /v1/organizations/claude_tag/bundles/{bundle_id}/domains">client.Beta.Organization.ClaudeTag.Bundles.Domains.<a href="https://pkg.go.dev/github.com/anthropics/anthropic-sdk-go/v2#BetaOrganizationClaudeTagBundleDomainService.List">List</a>(ctx <a href="https://pkg.go.dev/context">context</a>.<a href="https://pkg.go.dev/context#Context">Context</a>, bundleID <a href="https://pkg.go.dev/builtin#string">string</a>, params <a href="https://pkg.go.dev/github.com/anthropics/anthropic-sdk-go/v2">anthropic</a>.<a href="https://pkg.go.dev/github.com/anthropics/anthropic-sdk-go/v2#BetaOrganizationClaudeTagBundleDomainListParams">BetaOrganizationClaudeTagBundleDomainListParams</a>) (\*<a href="https://pkg.go.dev/github.com/anthropics/anthropic-sdk-go/v2/packages/pagination">pagination</a>.<a href="https://pkg.go.dev/github.com/anthropics/anthropic-sdk-go/v2/packages/pagination#PageCursor">PageCursor</a>[<a href="https://pkg.go.dev/github.com/anthropics/anthropic-sdk-go/v2">anthropic</a>.<a href="https://pkg.go.dev/github.com/anthropics/anthropic-sdk-go/v2#BetaClaudeTagBundleDomain">BetaClaudeTagBundleDomain</a>], <a href="https://pkg.go.dev/builtin#error">error</a>)</code>
- <code title="delete /v1/organizations/claude_tag/bundles/{bundle_id}/domains/{domain_id}">client.Beta.Organization.ClaudeTag.Bundles.Domains.<a href="https://pkg.go.dev/github.com/anthropics/anthropic-sdk-go/v2#BetaOrganizationClaudeTagBundleDomainService.Delete">Delete</a>(ctx <a href="https://pkg.go.dev/context">context</a>.<a href="https://pkg.go.dev/context#Context">Context</a>, domainID <a href="https://pkg.go.dev/builtin#string">string</a>, params <a href="https://pkg.go.dev/github.com/anthropics/anthropic-sdk-go/v2">anthropic</a>.<a href="https://pkg.go.dev/github.com/anthropics/anthropic-sdk-go/v2#BetaOrganizationClaudeTagBundleDomainDeleteParams">BetaOrganizationClaudeTagBundleDomainDeleteParams</a>) (\*<a href="https://pkg.go.dev/github.com/anthropics/anthropic-sdk-go/v2">anthropic</a>.<a href="https://pkg.go.dev/github.com/anthropics/anthropic-sdk-go/v2#BetaClaudeTagDeletedBundleDomain">BetaClaudeTagDeletedBundleDomain</a>, <a href="https://pkg.go.dev/builtin#error">error</a>)</code>
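
`List` returns a `PageCursor` rather than a plain slice, so one call may cover only part of the results. The sketch below drains a cursor page by page using a local stand-in. It assumes the page exposes a `Data` slice and a `GetNextPage` method that returns `nil` after the last page; confirm those names in the `pagination` package. The `domain` type and `collect` helper are hypothetical.

```go
package main

import "fmt"

// domain is a hypothetical stand-in for BetaClaudeTagBundleDomain.
type domain struct{ ID string }

// pageCursor is a hypothetical stand-in for pagination.PageCursor[T].
// Assumption: Data holds the items on the current page.
type pageCursor[T any] struct {
	Data []T
	next *pageCursor[T]
}

// GetNextPage returns nil when no pages remain (assumed behavior).
func (p *pageCursor[T]) GetNextPage() (*pageCursor[T], error) {
	return p.next, nil
}

// collect walks every page and gathers the items in order.
func collect[T any](page *pageCursor[T]) ([]T, error) {
	var all []T
	for page != nil {
		all = append(all, page.Data...)
		next, err := page.GetNextPage()
		if err != nil {
			return nil, fmt.Errorf("next page: %w", err)
		}
		page = next
	}
	return all, nil
}

func main() {
	// Two linked pages of placeholder data.
	second := &pageCursor[domain]{Data: []domain{{"dom_3"}}}
	first := &pageCursor[domain]{Data: []domain{{"dom_1"}, {"dom_2"}}, next: second}

	all, err := collect(first)
	if err != nil {
		panic(err)
	}
	fmt.Println(all) // [{dom_1} {dom_2} {dom_3}]
}
```

For large result sets, handling each page inside the loop avoids holding every item in memory.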

##### Targets

Params Types:

- <a href="https://pkg.go.dev/github.com/anthropics/anthropic-sdk-go/v2">anthropic</a>.<a href="https://pkg.go.dev/github.com/anthropics/anthropic-sdk-go/v2#BetaClaudeTagBundleTargetCreateUnionParam">BetaClaudeTagBundleTargetCreateUnionParam</a>
- <a href="https://pkg.go.dev/github.com/anthropics/anthropic-sdk-go/v2">anthropic</a>.<a href="https://pkg.go.dev/github.com/anthropics/anthropic-sdk-go/v2#BetaClaudeTagSlackChannelBundleTargetCreateParam">BetaClaudeTagSlackChannelBundleTargetCreateParam</a>
- <a href="https://pkg.go.dev/github.com/anthropics/anthropic-sdk-go/v2">anthropic</a>.<a href="https://pkg.go.dev/github.com/anthropics/anthropic-sdk-go/v2#BetaClaudeTagSlackWorkspaceBundleTargetCreateParam">BetaClaudeTagSlackWorkspaceBundleTargetCreateParam</a>

Response Types:

- <a href="https://pkg.go.dev/github.com/anthropics/anthropic-sdk-go/v2">anthropic</a>.<a href="https://pkg.go.dev/github.com/anthropics/anthropic-sdk-go/v2#BetaClaudeTagBundleTargetUnion">BetaClaudeTagBundleTargetUnion</a>
- <a href="https://pkg.go.dev/github.com/anthropics/anthropic-sdk-go/v2">anthropic</a>.<a href="https://pkg.go.dev/github.com/anthropics/anthropic-sdk-go/v2#BetaClaudeTagDeletedBundleTarget">BetaClaudeTagDeletedBundleTarget</a>
- <a href="https://pkg.go.dev/github.com/anthropics/anthropic-sdk-go/v2">anthropic</a>.<a href="https://pkg.go.dev/github.com/anthropics/anthropic-sdk-go/v2#BetaClaudeTagSlackChannelBundleTarget">BetaClaudeTagSlackChannelBundleTarget</a>
- <a href="https://pkg.go.dev/github.com/anthropics/anthropic-sdk-go/v2">anthropic</a>.<a href="https://pkg.go.dev/github.com/anthropics/anthropic-sdk-go/v2#BetaClaudeTagSlackWorkspaceBundleTarget">BetaClaudeTagSlackWorkspaceBundleTarget</a>

Methods:

- <code title="post /v1/organizations/claude_tag/bundles/{bundle_id}/targets">client.Beta.Organization.ClaudeTag.Bundles.Targets.<a href="https://pkg.go.dev/github.com/anthropics/anthropic-sdk-go/v2#BetaOrganizationClaudeTagBundleTargetService.New">New</a>(ctx <a href="https://pkg.go.dev/context">context</a>.<a href="https://pkg.go.dev/context#Context">Context</a>, bundleID <a href="https://pkg.go.dev/builtin#string">string</a>, params <a href="https://pkg.go.dev/github.com/anthropics/anthropic-sdk-go/v2">anthropic</a>.<a href="https://pkg.go.dev/github.com/anthropics/anthropic-sdk-go/v2#BetaOrganizationClaudeTagBundleTargetNewParams">BetaOrganizationClaudeTagBundleTargetNewParams</a>) (\*<a href="https://pkg.go.dev/github.com/anthropics/anthropic-sdk-go/v2">anthropic</a>.<a href="https://pkg.go.dev/github.com/anthropics/anthropic-sdk-go/v2#BetaClaudeTagBundleTargetUnion">BetaClaudeTagBundleTargetUnion</a>, <a href="https://pkg.go.dev/builtin#error">error</a>)</code>
- <code title="get /v1/organizations/claude_tag/bundles/{bundle_id}/targets/{target_id}">client.Beta.Organization.ClaudeTag.Bundles.Targets.<a href="https://pkg.go.dev/github.com/anthropics/anthropic-sdk-go/v2#BetaOrganizationClaudeTagBundleTargetService.Get">Get</a>(ctx <a href="https://pkg.go.dev/context">context</a>.<a href="https://pkg.go.dev/context#Context">Context</a>, targetID <a href="https://pkg.go.dev/builtin#string">string</a>, params <a href="https://pkg.go.dev/github.com/anthropics/anthropic-sdk-go/v2">anthropic</a>.<a href="https://pkg.go.dev/github.com/anthropics/anthropic-sdk-go/v2#BetaOrganizationClaudeTagBundleTargetGetParams">BetaOrganizationClaudeTagBundleTargetGetParams</a>) (\*<a href="https://pkg.go.dev/github.com/anthropics/anthropic-sdk-go/v2">anthropic</a>.<a href="https://pkg.go.dev/github.com/anthropics/anthropic-sdk-go/v2#BetaClaudeTagBundleTargetUnion">BetaClaudeTagBundleTargetUnion</a>, <a href="https://pkg.go.dev/builtin#error">error</a>)</code>
- <code title="get /v1/organizations/claude_tag/bundles/{bundle_id}/targets">client.Beta.Organization.ClaudeTag.Bundles.Targets.<a href="https://pkg.go.dev/github.com/anthropics/anthropic-sdk-go/v2#BetaOrganizationClaudeTagBundleTargetService.List">List</a>(ctx <a href="https://pkg.go.dev/context">context</a>.<a href="https://pkg.go.dev/context#Context">Context</a>, bundleID <a href="https://pkg.go.dev/builtin#string">string</a>, params <a href="https://pkg.go.dev/github.com/anthropics/anthropic-sdk-go/v2">anthropic</a>.<a href="https://pkg.go.dev/github.com/anthropics/anthropic-sdk-go/v2#BetaOrganizationClaudeTagBundleTargetListParams">BetaOrganizationClaudeTagBundleTargetListParams</a>) (\*<a href="https://pkg.go.dev/github.com/anthropics/anthropic-sdk-go/v2/packages/pagination">pagination</a>.<a href="https://pkg.go.dev/github.com/anthropics/anthropic-sdk-go/v2/packages/pagination#PageCursor">PageCursor</a>[<a href="https://pkg.go.dev/github.com/anthropics/anthropic-sdk-go/v2">anthropic</a>.<a href="https://pkg.go.dev/github.com/anthropics/anthropic-sdk-go/v2#BetaClaudeTagBundleTargetUnion">BetaClaudeTagBundleTargetUnion</a>], <a href="https://pkg.go.dev/builtin#error">error</a>)</code>
- <code title="delete /v1/organizations/claude_tag/bundles/{bundle_id}/targets/{target_id}">client.Beta.Organization.ClaudeTag.Bundles.Targets.<a href="https://pkg.go.dev/github.com/anthropics/anthropic-sdk-go/v2#BetaOrganizationClaudeTagBundleTargetService.Delete">Delete</a>(ctx <a href="https://pkg.go.dev/context">context</a>.<a href="https://pkg.go.dev/context#Context">Context</a>, targetID <a href="https://pkg.go.dev/builtin#string">string</a>, params <a href="https://pkg.go.dev/github.com/anthropics/anthropic-sdk-go/v2">anthropic</a>.<a href="https://pkg.go.dev/github.com/anthropics/anthropic-sdk-go/v2#BetaOrganizationClaudeTagBundleTargetDeleteParams">BetaOrganizationClaudeTagBundleTargetDeleteParams</a>) (\*<a href="https://pkg.go.dev/github.com/anthropics/anthropic-sdk-go/v2">anthropic</a>.<a href="https://pkg.go.dev/github.com/anthropics/anthropic-sdk-go/v2#BetaClaudeTagDeletedBundleTarget">BetaClaudeTagDeletedBundleTarget</a>, <a href="https://pkg.go.dev/builtin#error">error</a>)</code>
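
`New` and `Get` return `BetaClaudeTagBundleTargetUnion`, and `List` returns a `PageCursor` of it. The union holds either a Slack channel target or a Slack workspace target, so callers can branch on the variant. This is a minimal sketch of discriminated-union decoding with local types, not the SDK's own decoder. The `type` field is `slack_channel` or `slack_workspace`, and `id` is the Bundle Target's identifier, which starts with `btgt_`.

```go
package main

import (
	"encoding/json"
	"fmt"
)

// Local stand-ins for the two target variants.
type slackChannelTarget struct {
	ID string `json:"id"`
}
type slackWorkspaceTarget struct {
	ID string `json:"id"`
}

// decodeTarget reads the "type" discriminator, then decodes the
// payload into the matching variant.
func decodeTarget(raw []byte) (any, error) {
	var probe struct {
		Type string `json:"type"`
	}
	if err := json.Unmarshal(raw, &probe); err != nil {
		return nil, err
	}
	switch probe.Type {
	case "slack_channel":
		var t slackChannelTarget
		err := json.Unmarshal(raw, &t)
		return t, err
	case "slack_workspace":
		var t slackWorkspaceTarget
		err := json.Unmarshal(raw, &t)
		return t, err
	default:
		return nil, fmt.Errorf("unknown target type %q", probe.Type)
	}
}

// describe branches on the concrete variant with a type switch.
func describe(target any) string {
	switch t := target.(type) {
	case slackChannelTarget:
		return "channel target " + t.ID
	case slackWorkspaceTarget:
		return "workspace target " + t.ID
	default:
		return "unknown"
	}
}

func main() {
	target, err := decodeTarget([]byte(`{"type":"slack_channel","id":"btgt_1"}`))
	if err != nil {
		panic(err)
	}
	fmt.Println(describe(target)) // channel target btgt_1
}
```

The `default` branches make an unrecognized variant visible instead of silently misreading it.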

## Bedrock

### Agents

Params Types:

- <a href="https://pkg.go.dev/github.com/anthropics/anthropic-sdk-go/v2">anthropic</a>.<a href="https://pkg.go.dev/github.com/anthropics/anthropic-sdk-go/v2#BetaManagedAgentsAWSAgentCoreGatewayMCPServerParams">BetaManagedAgentsAWSAgentCoreGatewayMCPServerParams</a>
- <a href="https://pkg.go.dev/github.com/anthropics/anthropic-sdk-go/v2">anthropic</a>.<a href="https://pkg.go.dev/github.com/anthropics/anthropic-sdk-go/v2#BetaManagedAgentsBedrockAgentToolParamsUnion">BetaManagedAgentsBedrockAgentToolParamsUnion</a>
- <a href="https://pkg.go.dev/github.com/anthropics/anthropic-sdk-go/v2">anthropic</a>.<a href="https://pkg.go.dev/github.com/anthropics/anthropic-sdk-go/v2#BetaManagedAgentsBedrockExecutionIdentityParamsUnion">BetaManagedAgentsBedrockExecutionIdentityParamsUnion</a>
- <a href="https://pkg.go.dev/github.com/anthropics/anthropic-sdk-go/v2">anthropic</a>.<a href="https://pkg.go.dev/github.com/anthropics/anthropic-sdk-go/v2#BetaManagedAgentsBedrockModelConfigParams">BetaManagedAgentsBedrockModelConfigParams</a>
- <a href="https://pkg.go.dev/github.com/anthropics/anthropic-sdk-go/v2">anthropic</a>.<a href="https://pkg.go.dev/github.com/anthropics/anthropic-sdk-go/v2#BetaManagedAgentsBedrockMultiagentCoordinatorParams">BetaManagedAgentsBedrockMultiagentCoordinatorParams</a>
- <a href="https://pkg.go.dev/github.com/anthropics/anthropic-sdk-go/v2">anthropic</a>.<a href="https://pkg.go.dev/github.com/anthropics/anthropic-sdk-go/v2#BetaManagedAgentsBedrockMultiagentParamsUnion">BetaManagedAgentsBedrockMultiagentParamsUnion</a>
- <a href="https://pkg.go.dev/github.com/anthropics/anthropic-sdk-go/v2">anthropic</a>.<a href="https://pkg.go.dev/github.com/anthropics/anthropic-sdk-go/v2#BetaManagedAgentsBedrockMultiagentRosterEntryParamsUnion">BetaManagedAgentsBedrockMultiagentRosterEntryParamsUnion</a>
- <a href="https://pkg.go.dev/github.com/anthropics/anthropic-sdk-go/v2">anthropic</a>.<a href="https://pkg.go.dev/github.com/anthropics/anthropic-sdk-go/v2#BetaManagedAgentsGatewayMCPServerParamsUnion">BetaManagedAgentsGatewayMCPServerParamsUnion</a>
- <a href="https://pkg.go.dev/github.com/anthropics/anthropic-sdk-go/v2">anthropic</a>.<a href="https://pkg.go.dev/github.com/anthropics/anthropic-sdk-go/v2#BetaManagedAgentsMemoryToolConfigParams">BetaManagedAgentsMemoryToolConfigParams</a>
- <a href="https://pkg.go.dev/github.com/anthropics/anthropic-sdk-go/v2">anthropic</a>.<a href="https://pkg.go.dev/github.com/anthropics/anthropic-sdk-go/v2#BetaManagedAgentsMemoryToolName">BetaManagedAgentsMemoryToolName</a>
- <a href="https://pkg.go.dev/github.com/anthropics/anthropic-sdk-go/v2">anthropic</a>.<a href="https://pkg.go.dev/github.com/anthropics/anthropic-sdk-go/v2#BetaManagedAgentsMemoryToolset20261030Params">BetaManagedAgentsMemoryToolset20261030Params</a>
- <a href="https://pkg.go.dev/github.com/anthropics/anthropic-sdk-go/v2">anthropic</a>.<a href="https://pkg.go.dev/github.com/anthropics/anthropic-sdk-go/v2#BetaManagedAgentsS3MountSkillParams">BetaManagedAgentsS3MountSkillParams</a>
- <a href="https://pkg.go.dev/github.com/anthropics/anthropic-sdk-go/v2">anthropic</a>.<a href="https://pkg.go.dev/github.com/anthropics/anthropic-sdk-go/v2#BetaManagedAgentsSandboxPathSkillParams">BetaManagedAgentsSandboxPathSkillParams</a>
- <a href="https://pkg.go.dev/github.com/anthropics/anthropic-sdk-go/v2">anthropic</a>.<a href="https://pkg.go.dev/github.com/anthropics/anthropic-sdk-go/v2#BetaManagedAgentsSandboxSkillParamsUnion">BetaManagedAgentsSandboxSkillParamsUnion</a>

Response Types:

- <a href="https://pkg.go.dev/github.com/anthropics/anthropic-sdk-go/v2">anthropic</a>.<a href="https://pkg.go.dev/github.com/anthropics/anthropic-sdk-go/v2#BetaManagedAgentsAWSAgentCoreGatewayMCPServer">BetaManagedAgentsAWSAgentCoreGatewayMCPServer</a>
- <a href="https://pkg.go.dev/github.com/anthropics/anthropic-sdk-go/v2">anthropic</a>.<a href="https://pkg.go.dev/github.com/anthropics/anthropic-sdk-go/v2#BetaManagedAgentsBedrockAgent">BetaManagedAgentsBedrockAgent</a>
- <a href="https://pkg.go.dev/github.com/anthropics/anthropic-sdk-go/v2">anthropic</a>.<a href="https://pkg.go.dev/github.com/anthropics/anthropic-sdk-go/v2#BetaManagedAgentsBedrockAgentListItem">BetaManagedAgentsBedrockAgentListItem</a>
- <a href="https://pkg.go.dev/github.com/anthropics/anthropic-sdk-go/v2">anthropic</a>.<a href="https://pkg.go.dev/github.com/anthropics/anthropic-sdk-go/v2#BetaManagedAgentsBedrockAgentListItemModel">BetaManagedAgentsBedrockAgentListItemModel</a>
- <a href="https://pkg.go.dev/github.com/anthropics/anthropic-sdk-go/v2">anthropic</a>.<a href="https://pkg.go.dev/github.com/anthropics/anthropic-sdk-go/v2#BetaManagedAgentsBedrockAgentToolUnion">BetaManagedAgentsBedrockAgentToolUnion</a>
- <a href="https://pkg.go.dev/github.com/anthropics/anthropic-sdk-go/v2">anthropic</a>.<a href="https://pkg.go.dev/github.com/anthropics/anthropic-sdk-go/v2#BetaManagedAgentsBedrockExecutionIdentityUnion">BetaManagedAgentsBedrockExecutionIdentityUnion</a>
- <a href="https://pkg.go.dev/github.com/anthropics/anthropic-sdk-go/v2">anthropic</a>.<a href="https://pkg.go.dev/github.com/anthropics/anthropic-sdk-go/v2#BetaManagedAgentsBedrockMultiagentUnion">BetaManagedAgentsBedrockMultiagentUnion</a>
- <a href="https://pkg.go.dev/github.com/anthropics/anthropic-sdk-go/v2">anthropic</a>.<a href="https://pkg.go.dev/github.com/anthropics/anthropic-sdk-go/v2#BetaManagedAgentsBedrockMultiagentCoordinator">BetaManagedAgentsBedrockMultiagentCoordinator</a>
- <a href="https://pkg.go.dev/github.com/anthropics/anthropic-sdk-go/v2">anthropic</a>.<a href="https://pkg.go.dev/github.com/anthropics/anthropic-sdk-go/v2#BetaManagedAgentsBedrockMultiagentRosterEntryUnion">BetaManagedAgentsBedrockMultiagentRosterEntryUnion</a>
- <a href="https://pkg.go.dev/github.com/anthropics/anthropic-sdk-go/v2">anthropic</a>.<a href="https://pkg.go.dev/github.com/anthropics/anthropic-sdk-go/v2#BetaManagedAgentsCallerIdentityUnion">BetaManagedAgentsCallerIdentityUnion</a>
- <a href="https://pkg.go.dev/github.com/anthropics/anthropic-sdk-go/v2">anthropic</a>.<a href="https://pkg.go.dev/github.com/anthropics/anthropic-sdk-go/v2#BetaManagedAgentsGatewayMCPServerUnion">BetaManagedAgentsGatewayMCPServerUnion</a>
- <a href="https://pkg.go.dev/github.com/anthropics/anthropic-sdk-go/v2">anthropic</a>.<a href="https://pkg.go.dev/github.com/anthropics/anthropic-sdk-go/v2#BetaManagedAgentsIAMUserActor">BetaManagedAgentsIAMUserActor</a>
- <a href="https://pkg.go.dev/github.com/anthropics/anthropic-sdk-go/v2">anthropic</a>.<a href="https://pkg.go.dev/github.com/anthropics/anthropic-sdk-go/v2#BetaManagedAgentsMemoryToolConfig">BetaManagedAgentsMemoryToolConfig</a>
- <a href="https://pkg.go.dev/github.com/anthropics/anthropic-sdk-go/v2">anthropic</a>.<a href="https://pkg.go.dev/github.com/anthropics/anthropic-sdk-go/v2#BetaManagedAgentsMemoryToolName">BetaManagedAgentsMemoryToolName</a>
- <a href="https://pkg.go.dev/github.com/anthropics/anthropic-sdk-go/v2">anthropic</a>.<a href="https://pkg.go.dev/github.com/anthropics/anthropic-sdk-go/v2#BetaManagedAgentsMemoryToolset20261030">BetaManagedAgentsMemoryToolset20261030</a>
- <a href="https://pkg.go.dev/github.com/anthropics/anthropic-sdk-go/v2">anthropic</a>.<a href="https://pkg.go.dev/github.com/anthropics/anthropic-sdk-go/v2#BetaManagedAgentsPersonActor">BetaManagedAgentsPersonActor</a>
- <a href="https://pkg.go.dev/github.com/anthropics/anthropic-sdk-go/v2">anthropic</a>.<a href="https://pkg.go.dev/github.com/anthropics/anthropic-sdk-go/v2#BetaManagedAgentsRoleActor">BetaManagedAgentsRoleActor</a>
- <a href="https://pkg.go.dev/github.com/anthropics/anthropic-sdk-go/v2">anthropic</a>.<a href="https://pkg.go.dev/github.com/anthropics/anthropic-sdk-go/v2#BetaManagedAgentsRootUserActor">BetaManagedAgentsRootUserActor</a>
- <a href="https://pkg.go.dev/github.com/anthropics/anthropic-sdk-go/v2">anthropic</a>.<a href="https://pkg.go.dev/github.com/anthropics/anthropic-sdk-go/v2#BetaManagedAgentsS3MountSkill">BetaManagedAgentsS3MountSkill</a>
- <a href="https://pkg.go.dev/github.com/anthropics/anthropic-sdk-go/v2">anthropic</a>.<a href="https://pkg.go.dev/github.com/anthropics/anthropic-sdk-go/v2#BetaManagedAgentsSandboxPathSkill">BetaManagedAgentsSandboxPathSkill</a>
- <a href="https://pkg.go.dev/github.com/anthropics/anthropic-sdk-go/v2">anthropic</a>.<a href="https://pkg.go.dev/github.com/anthropics/anthropic-sdk-go/v2#BetaManagedAgentsSandboxSkillUnion">BetaManagedAgentsSandboxSkillUnion</a>

Methods:

- <code title="post /v1/agents">client.Beta.Bedrock.Agents.<a href="https://pkg.go.dev/github.com/anthropics/anthropic-sdk-go/v2#BetaBedrockAgentService.New">New</a>(ctx <a href="https://pkg.go.dev/context">context</a>.<a href="https://pkg.go.dev/context#Context">Context</a>, params <a href="https://pkg.go.dev/github.com/anthropics/anthropic-sdk-go/v2">anthropic</a>.<a href="https://pkg.go.dev/github.com/anthropics/anthropic-sdk-go/v2#BetaBedrockAgentNewParams">BetaBedrockAgentNewParams</a>) (\*<a href="https://pkg.go.dev/github.com/anthropics/anthropic-sdk-go/v2">anthropic</a>.<a href="https://pkg.go.dev/github.com/anthropics/anthropic-sdk-go/v2#BetaManagedAgentsBedrockAgent">BetaManagedAgentsBedrockAgent</a>, <a href="https://pkg.go.dev/builtin#error">error</a>)</code>
- <code title="get /v1/agents/{agent_id}">client.Beta.Bedrock.Agents.<a href="https://pkg.go.dev/github.com/anthropics/anthropic-sdk-go/v2#BetaBedrockAgentService.Get">Get</a>(ctx <a href="https://pkg.go.dev/context">context</a>.<a href="https://pkg.go.dev/context#Context">Context</a>, agentID <a href="https://pkg.go.dev/builtin#string">string</a>, params <a href="https://pkg.go.dev/github.com/anthropics/anthropic-sdk-go/v2">anthropic</a>.<a href="https://pkg.go.dev/github.com/anthropics/anthropic-sdk-go/v2#BetaBedrockAgentGetParams">BetaBedrockAgentGetParams</a>) (\*<a href="https://pkg.go.dev/github.com/anthropics/anthropic-sdk-go/v2">anthropic</a>.<a href="https://pkg.go.dev/github.com/anthropics/anthropic-sdk-go/v2#BetaManagedAgentsBedrockAgent">BetaManagedAgentsBedrockAgent</a>, <a href="https://pkg.go.dev/builtin#error">error</a>)</code>
- <code title="post /v1/agents/{agent_id}">client.Beta.Bedrock.Agents.<a href="https://pkg.go.dev/github.com/anthropics/anthropic-sdk-go/v2#BetaBedrockAgentService.Update">Update</a>(ctx <a href="https://pkg.go.dev/context">context</a>.<a href="https://pkg.go.dev/context#Context">Context</a>, agentID <a href="https://pkg.go.dev/builtin#string">string</a>, params <a href="https://pkg.go.dev/github.com/anthropics/anthropic-sdk-go/v2">anthropic</a>.<a href="https://pkg.go.dev/github.com/anthropics/anthropic-sdk-go/v2#BetaBedrockAgentUpdateParams">BetaBedrockAgentUpdateParams</a>) (\*<a href="https://pkg.go.dev/github.com/anthropics/anthropic-sdk-go/v2">anthropic</a>.<a href="https://pkg.go.dev/github.com/anthropics/anthropic-sdk-go/v2#BetaManagedAgentsBedrockAgent">BetaManagedAgentsBedrockAgent</a>, <a href="https://pkg.go.dev/builtin#error">error</a>)</code>
- <code title="get /v1/agents">client.Beta.Bedrock.Agents.<a href="https://pkg.go.dev/github.com/anthropics/anthropic-sdk-go/v2#BetaBedrockAgentService.List">List</a>(ctx <a href="https://pkg.go.dev/context">context</a>.<a href="https://pkg.go.dev/context#Context">Context</a>, params <a href="https://pkg.go.dev/github.com/anthropics/anthropic-sdk-go/v2">anthropic</a>.<a href="https://pkg.go.dev/github.com/anthropics/anthropic-sdk-go/v2#BetaBedrockAgentListParams">BetaBedrockAgentListParams</a>) (\*<a href="https://pkg.go.dev/github.com/anthropics/anthropic-sdk-go/v2/packages/pagination">pagination</a>.<a href="https://pkg.go.dev/github.com/anthropics/anthropic-sdk-go/v2/packages/pagination#PageCursor">PageCursor</a>[<a href="https://pkg.go.dev/github.com/anthropics/anthropic-sdk-go/v2">anthropic</a>.<a href="https://pkg.go.dev/github.com/anthropics/anthropic-sdk-go/v2#BetaManagedAgentsBedrockAgentListItem">BetaManagedAgentsBedrockAgentListItem</a>], <a href="https://pkg.go.dev/builtin#error">error</a>)</code>
- <code title="post /v1/agents/{agent_id}/archive">client.Beta.Bedrock.Agents.<a href="https://pkg.go.dev/github.com/anthropics/anthropic-sdk-go/v2#BetaBedrockAgentService.Archive">Archive</a>(ctx <a href="https://pkg.go.dev/context">context</a>.<a href="https://pkg.go.dev/context#Context">Context</a>, agentID <a href="https://pkg.go.dev/builtin#string">string</a>, body <a href="https://pkg.go.dev/github.com/anthropics/anthropic-sdk-go/v2">anthropic</a>.<a href="https://pkg.go.dev/github.com/anthropics/anthropic-sdk-go/v2#BetaBedrockAgentArchiveParams">BetaBedrockAgentArchiveParams</a>) (\*<a href="https://pkg.go.dev/github.com/anthropics/anthropic-sdk-go/v2">anthropic</a>.<a href="https://pkg.go.dev/github.com/anthropics/anthropic-sdk-go/v2#BetaManagedAgentsBedrockAgent">BetaManagedAgentsBedrockAgent</a>, <a href="https://pkg.go.dev/builtin#error">error</a>)</code>
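
Several agent methods share a path and differ only by HTTP verb, which matters when stubbing or logging these calls. This minimal sketch collects the verb and path pairs listed for the methods above. The `route` type, the `agentRoutes` helper, the sample ID, and the use of `url.PathEscape` are assumptions for illustration and are not part of the SDK.

```go
package main

import (
	"fmt"
	"net/http"
	"net/url"
)

// route is a hypothetical verb and path pair, not an SDK type.
type route struct {
	Method string
	Path   string
}

func (r route) String() string {
	return fmt.Sprintf("%s %s", r.Method, r.Path)
}

// agentRoutes is a hypothetical helper that maps each Agents method name to
// the route listed for it. Escaping the ID is an assumption made here so
// that it always stays a single path segment.
func agentRoutes(agentID string) map[string]route {
	item := "/v1/agents/" + url.PathEscape(agentID)
	return map[string]route{
		"New":     {Method: http.MethodPost, Path: "/v1/agents"},
		"Get":     {Method: http.MethodGet, Path: item},
		"Update":  {Method: http.MethodPost, Path: item},
		"List":    {Method: http.MethodGet, Path: "/v1/agents"},
		"Archive": {Method: http.MethodPost, Path: item + "/archive"},
	}
}

func main() {
	routes := agentRoutes("example-agent") // hypothetical ID
	// Iterate over a fixed slice because map order is not deterministic.
	for _, name := range []string{"New", "Get", "Update", "List", "Archive"} {
		fmt.Printf("%-7s %s\n", name, routes[name])
	}
}
```

`New` and `List` both use `/v1/agents`, and `Get` and `Update` both use `/v1/agents/{agent_id}`, so a stub server has to match on the verb as well as the path.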

#### Versions

Methods:

- <code title="get /v1/agents/{agent_id}/versions">client.Beta.Bedrock.Agents.Versions.<a href="https://pkg.go.dev/github.com/anthropics/anthropic-sdk-go/v2#BetaBedrockAgentVersionService.List">List</a>(ctx <a href="https://pkg.go.dev/context">context</a>.<a href="https://pkg.go.dev/context#Context">Context</a>, agentID <a href="https://pkg.go.dev/builtin#string">string</a>, params <a href="https://pkg.go.dev/github.com/anthropics/anthropic-sdk-go/v2">anthropic</a>.<a href="https://pkg.go.dev/github.com/anthropics/anthropic-sdk-go/v2#BetaBedrockAgentVersionListParams">BetaBedrockAgentVersionListParams</a>) (\*<a href="https://pkg.go.dev/github.com/anthropics/anthropic-sdk-go/v2/packages/pagination">pagination</a>.<a href="https://pkg.go.dev/github.com/anthropics/anthropic-sdk-go/v2/packages/pagination#PageCursor">PageCursor</a>[<a href="https://pkg.go.dev/github.com/anthropics/anthropic-sdk-go/v2">anthropic</a>.<a href="https://pkg.go.dev/github.com/anthropics/anthropic-sdk-go/v2#BetaManagedAgentsBedrockAgentListItem">BetaManagedAgentsBedrockAgentListItem</a>], <a href="https://pkg.go.dev/builtin#error">error</a>)</code>
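
`List` returns a `pagination.PageCursor`, so reading every version may take more than one request. This sketch shows the general cursor loop, assuming each page yields its items plus an opaque cursor that is empty on the last page. The `collectAll` and `fakeVersions` functions, the fetch signature, and the sample data are hypothetical; the real accessors on `PageCursor` are documented in the `pagination` package.

```go
package main

import (
	"context"
	"fmt"
)

// collectAll is a hypothetical helper that drains a cursor-paginated listing.
// Assumption: fetch returns an empty next cursor on the last page.
func collectAll[T any](
	ctx context.Context,
	fetch func(ctx context.Context, cursor string) ([]T, string, error),
) ([]T, error) {
	var all []T
	cursor := "" // an empty cursor requests the first page
	for {
		// Stop early if the caller cancelled or the deadline passed.
		if err := ctx.Err(); err != nil {
			return nil, err
		}
		items, next, err := fetch(ctx, cursor)
		if err != nil {
			return nil, fmt.Errorf("fetch page %q: %w", cursor, err)
		}
		all = append(all, items...)
		if next == "" {
			return all, nil
		}
		cursor = next
	}
}

// fakeVersions is a hypothetical two-page source standing in for Versions.List.
func fakeVersions(_ context.Context, cursor string) ([]string, string, error) {
	switch cursor {
	case "":
		return []string{"v1", "v2"}, "page-2", nil
	case "page-2":
		return []string{"v3"}, "", nil
	}
	return nil, "", fmt.Errorf("unknown cursor %q", cursor)
}

func main() {
	versions, err := collectAll(context.Background(), fakeVersions)
	if err != nil {
		panic(err)
	}
	fmt.Println(versions) // prints [v1 v2 v3]
}
```

Collecting every page into memory suits short histories; for long listings, processing each page as it arrives keeps memory use bounded.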

### Sessions

Params Types:

- <a href="https://pkg.go.dev/github.com/anthropics/anthropic-sdk-go/v2">anthropic</a>.<a href="https://pkg.go.dev/github.com/anthropics/anthropic-sdk-go/v2#BetaManagedAgentsBedrockAgentWithOverridesParams">BetaManagedAgentsBedrockAgentWithOverridesParams</a>
- <a href="https://pkg.go.dev/github.com/anthropics/anthropic-sdk-go/v2">anthropic</a>.<a href="https://pkg.go.dev/github.com/anthropics/anthropic-sdk-go/v2#BetaManagedAgentsBedrockDeltaType">BetaManagedAgentsBedrockDeltaType</a>
- <a href="https://pkg.go.dev/github.com/anthropics/anthropic-sdk-go/v2">anthropic</a>.<a href="https://pkg.go.dev/github.com/anthropics/anthropic-sdk-go/v2#BetaManagedAgentsBedrockSessionAgentUpdateParam">BetaManagedAgentsBedrockSessionAgentUpdateParam</a>
- <a href="https://pkg.go.dev/github.com/anthropics/anthropic-sdk-go/v2">anthropic</a>.<a href="https://pkg.go.dev/github.com/anthropics/anthropic-sdk-go/v2#BetaManagedAgentsBedrockSessionInitialEventParamsUnion">BetaManagedAgentsBedrockSessionInitialEventParamsUnion</a>
- <a href="https://pkg.go.dev/github.com/anthropics/anthropic-sdk-go/v2">anthropic</a>.<a href="https://pkg.go.dev/github.com/anthropics/anthropic-sdk-go/v2#BetaManagedAgentsBedrockSessionResourceParamsUnion">BetaManagedAgentsBedrockSessionResourceParamsUnion</a>
- <a href="https://pkg.go.dev/github.com/anthropics/anthropic-sdk-go/v2">anthropic</a>.<a href="https://pkg.go.dev/github.com/anthropics/anthropic-sdk-go/v2#BetaManagedAgentsS3MountResourceParams">BetaManagedAgentsS3MountResourceParams</a>
- <a href="https://pkg.go.dev/github.com/anthropics/anthropic-sdk-go/v2">anthropic</a>.<a href="https://pkg.go.dev/github.com/anthropics/anthropic-sdk-go/v2#BetaManagedAgentsS3ObjectResourceParams">BetaManagedAgentsS3ObjectResourceParams</a>
- <a href="https://pkg.go.dev/github.com/anthropics/anthropic-sdk-go/v2">anthropic</a>.<a href="https://pkg.go.dev/github.com/anthropics/anthropic-sdk-go/v2#BetaManagedAgentsSandboxPathResourceParams">BetaManagedAgentsSandboxPathResourceParams</a>

Response Types:

- <a href="https://pkg.go.dev/github.com/anthropics/anthropic-sdk-go/v2">anthropic</a>.<a href="https://pkg.go.dev/github.com/anthropics/anthropic-sdk-go/v2#BetaManagedAgentsBedrockMemoryStoreResource">BetaManagedAgentsBedrockMemoryStoreResource</a>
- <a href="https://pkg.go.dev/github.com/anthropics/anthropic-sdk-go/v2">anthropic</a>.<a href="https://pkg.go.dev/github.com/anthropics/anthropic-sdk-go/v2#BetaManagedAgentsBedrockSession">BetaManagedAgentsBedrockSession</a>
- <a href="https://pkg.go.dev/github.com/anthropics/anthropic-sdk-go/v2">anthropic</a>.<a href="https://pkg.go.dev/github.com/anthropics/anthropic-sdk-go/v2#BetaManagedAgentsBedrockSessionAgent">BetaManagedAgentsBedrockSessionAgent</a>
- <a href="https://pkg.go.dev/github.com/anthropics/anthropic-sdk-go/v2">anthropic</a>.<a href="https://pkg.go.dev/github.com/anthropics/anthropic-sdk-go/v2#BetaManagedAgentsBedrockSessionListItem">BetaManagedAgentsBedrockSessionListItem</a>
- <a href="https://pkg.go.dev/github.com/anthropics/anthropic-sdk-go/v2">anthropic</a>.<a href="https://pkg.go.dev/github.com/anthropics/anthropic-sdk-go/v2#BetaManagedAgentsBedrockSessionListItemAgent">BetaManagedAgentsBedrockSessionListItemAgent</a>
- <a href="https://pkg.go.dev/github.com/anthropics/anthropic-sdk-go/v2">anthropic</a>.<a href="https://pkg.go.dev/github.com/anthropics/anthropic-sdk-go/v2#BetaManagedAgentsBedrockSessionListItemMemoryStoreResource">BetaManagedAgentsBedrockSessionListItemMemoryStoreResource</a>
- <a href="https://pkg.go.dev/github.com/anthropics/anthropic-sdk-go/v2">anthropic</a>.<a href="https://pkg.go.dev/github.com/anthropics/anthropic-sdk-go/v2#BetaManagedAgentsBedrockSessionListItemResourceUnion">BetaManagedAgentsBedrockSessionListItemResourceUnion</a>
- <a href="https://pkg.go.dev/github.com/anthropics/anthropic-sdk-go/v2">anthropic</a>.<a href="https://pkg.go.dev/github.com/anthropics/anthropic-sdk-go/v2#BetaManagedAgentsBedrockSessionListItemUsage">BetaManagedAgentsBedrockSessionListItemUsage</a>
- <a href="https://pkg.go.dev/github.com/anthropics/anthropic-sdk-go/v2">anthropic</a>.<a href="https://pkg.go.dev/github.com/anthropics/anthropic-sdk-go/v2#BetaManagedAgentsBedrockSessionMultiagentUnion">BetaManagedAgentsBedrockSessionMultiagentUnion</a>
- <a href="https://pkg.go.dev/github.com/anthropics/anthropic-sdk-go/v2">anthropic</a>.<a href="https://pkg.go.dev/github.com/anthropics/anthropic-sdk-go/v2#BetaManagedAgentsBedrockSessionMultiagentCoordinator">BetaManagedAgentsBedrockSessionMultiagentCoordinator</a>
- <a href="https://pkg.go.dev/github.com/anthropics/anthropic-sdk-go/v2">anthropic</a>.<a href="https://pkg.go.dev/github.com/anthropics/anthropic-sdk-go/v2#BetaManagedAgentsBedrockSessionResourceUnion">BetaManagedAgentsBedrockSessionResourceUnion</a>
- <a href="https://pkg.go.dev/github.com/anthropics/anthropic-sdk-go/v2">anthropic</a>.<a href="https://pkg.go.dev/github.com/anthropics/anthropic-sdk-go/v2#BetaManagedAgentsBedrockSessionRosterEntryUnion">BetaManagedAgentsBedrockSessionRosterEntryUnion</a>
- <a href="https://pkg.go.dev/github.com/anthropics/anthropic-sdk-go/v2">anthropic</a>.<a href="https://pkg.go.dev/github.com/anthropics/anthropic-sdk-go/v2#BetaManagedAgentsBedrockSessionThreadAgent">BetaManagedAgentsBedrockSessionThreadAgent</a>
- <a href="https://pkg.go.dev/github.com/anthropics/anthropic-sdk-go/v2">anthropic</a>.<a href="https://pkg.go.dev/github.com/anthropics/anthropic-sdk-go/v2#BetaManagedAgentsBedrockSessionUpdatedEvent">BetaManagedAgentsBedrockSessionUpdatedEvent</a>
- <a href="https://pkg.go.dev/github.com/anthropics/anthropic-sdk-go/v2">anthropic</a>.<a href="https://pkg.go.dev/github.com/anthropics/anthropic-sdk-go/v2#BetaManagedAgentsBedrockSystemMessageEvent">BetaManagedAgentsBedrockSystemMessageEvent</a>
- <a href="https://pkg.go.dev/github.com/anthropics/anthropic-sdk-go/v2">anthropic</a>.<a href="https://pkg.go.dev/github.com/anthropics/anthropic-sdk-go/v2#BetaManagedAgentsS3MountResource">BetaManagedAgentsS3MountResource</a>
- <a href="https://pkg.go.dev/github.com/anthropics/anthropic-sdk-go/v2">anthropic</a>.<a href="https://pkg.go.dev/github.com/anthropics/anthropic-sdk-go/v2#BetaManagedAgentsS3ObjectResource">BetaManagedAgentsS3ObjectResource</a>
- <a href="https://pkg.go.dev/github.com/anthropics/anthropic-sdk-go/v2">anthropic</a>.<a href="https://pkg.go.dev/github.com/anthropics/anthropic-sdk-go/v2#BetaManagedAgentsSandboxPathResource">BetaManagedAgentsSandboxPathResource</a>

Methods:

- <code title="post /v1/sessions">client.Beta.Bedrock.Sessions.<a href="https://pkg.go.dev/github.com/anthropics/anthropic-sdk-go/v2#BetaBedrockSessionService.New">New</a>(ctx <a href="https://pkg.go.dev/context">context</a>.<a href="https://pkg.go.dev/context#Context">Context</a>, params <a href="https://pkg.go.dev/github.com/anthropics/anthropic-sdk-go/v2">anthropic</a>.<a href="https://pkg.go.dev/github.com/anthropics/anthropic-sdk-go/v2#BetaBedrockSessionNewParams">BetaBedrockSessionNewParams</a>) (\*<a href="https://pkg.go.dev/github.com/anthropics/anthropic-sdk-go/v2">anthropic</a>.<a href="https://pkg.go.dev/github.com/anthropics/anthropic-sdk-go/v2#BetaManagedAgentsBedrockSession">BetaManagedAgentsBedrockSession</a>, <a href="https://pkg.go.dev/builtin#error">error</a>)</code>
- <code title="get /v1/sessions/{session_id}">client.Beta.Bedrock.Sessions.<a href="https://pkg.go.dev/github.com/anthropics/anthropic-sdk-go/v2#BetaBedrockSessionService.Get">Get</a>(ctx <a href="https://pkg.go.dev/context">context</a>.<a href="https://pkg.go.dev/context#Context">Context</a>, sessionID <a href="https://pkg.go.dev/builtin#string">string</a>, query <a href="https://pkg.go.dev/github.com/anthropics/anthropic-sdk-go/v2">anthropic</a>.<a href="https://pkg.go.dev/github.com/anthropics/anthropic-sdk-go/v2#BetaBedrockSessionGetParams">BetaBedrockSessionGetParams</a>) (\*<a href="https://pkg.go.dev/github.com/anthropics/anthropic-sdk-go/v2">anthropic</a>.<a href="https://pkg.go.dev/github.com/anthropics/anthropic-sdk-go/v2#BetaManagedAgentsBedrockSession">BetaManagedAgentsBedrockSession</a>, <a href="https://pkg.go.dev/builtin#error">error</a>)</code>
- <code title="post /v1/sessions/{session_id}">client.Beta.Bedrock.Sessions.<a href="https://pkg.go.dev/github.com/anthropics/anthropic-sdk-go/v2#BetaBedrockSessionService.Update">Update</a>(ctx <a href="https://pkg.go.dev/context">context</a>.<a href="https://pkg.go.dev/context#Context">Context</a>, sessionID <a href="https://pkg.go.dev/builtin#string">string</a>, params <a href="https://pkg.go.dev/github.com/anthropics/anthropic-sdk-go/v2">anthropic</a>.<a href="https://pkg.go.dev/github.com/anthropics/anthropic-sdk-go/v2#BetaBedrockSessionUpdateParams">BetaBedrockSessionUpdateParams</a>) (\*<a href="https://pkg.go.dev/github.com/anthropics/anthropic-sdk-go/v2">anthropic</a>.<a href="https://pkg.go.dev/github.com/anthropics/anthropic-sdk-go/v2#BetaManagedAgentsBedrockSession">BetaManagedAgentsBedrockSession</a>, <a href="https://pkg.go.dev/builtin#error">error</a>)</code>
- <code title="get /v1/sessions">client.Beta.Bedrock.Sessions.<a href="https://pkg.go.dev/github.com/anthropics/anthropic-sdk-go/v2#BetaBedrockSessionService.List">List</a>(ctx <a href="https://pkg.go.dev/context">context</a>.<a href="https://pkg.go.dev/context#Context">Context</a>, params <a href="https://pkg.go.dev/github.com/anthropics/anthropic-sdk-go/v2">anthropic</a>.<a href="https://pkg.go.dev/github.com/anthropics/anthropic-sdk-go/v2#BetaBedrockSessionListParams">BetaBedrockSessionListParams</a>) (\*<a href="https://pkg.go.dev/github.com/anthropics/anthropic-sdk-go/v2/packages/pagination">pagination</a>.<a href="https://pkg.go.dev/github.com/anthropics/anthropic-sdk-go/v2/packages/pagination#BidirectionalPageCursor">BidirectionalPageCursor</a>[<a href="https://pkg.go.dev/github.com/anthropics/anthropic-sdk-go/v2">anthropic</a>.<a href="https://pkg.go.dev/github.com/anthropics/anthropic-sdk-go/v2#BetaManagedAgentsBedrockSessionListItem">BetaManagedAgentsBedrockSessionListItem</a>], <a href="https://pkg.go.dev/builtin#error">error</a>)</code>
- <code title="delete /v1/sessions/{session_id}">client.Beta.Bedrock.Sessions.<a href="https://pkg.go.dev/github.com/anthropics/anthropic-sdk-go/v2#BetaBedrockSessionService.Delete">Delete</a>(ctx <a href="https://pkg.go.dev/context">context</a>.<a href="https://pkg.go.dev/context#Context">Context</a>, sessionID <a href="https://pkg.go.dev/builtin#string">string</a>, body <a href="https://pkg.go.dev/github.com/anthropics/anthropic-sdk-go/v2">anthropic</a>.<a href="https://pkg.go.dev/github.com/anthropics/anthropic-sdk-go/v2#BetaBedrockSessionDeleteParams">BetaBedrockSessionDeleteParams</a>) (\*<a href="https://pkg.go.dev/github.com/anthropics/anthropic-sdk-go/v2">anthropic</a>.<a href="https://pkg.go.dev/github.com/anthropics/anthropic-sdk-go/v2#BetaManagedAgentsDeletedSession">BetaManagedAgentsDeletedSession</a>, <a href="https://pkg.go.dev/builtin#error">error</a>)</code>
- <code title="post /v1/sessions/{session_id}/archive">client.Beta.Bedrock.Sessions.<a href="https://pkg.go.dev/github.com/anthropics/anthropic-sdk-go/v2#BetaBedrockSessionService.Archive">Archive</a>(ctx <a href="https://pkg.go.dev/context">context</a>.<a href="https://pkg.go.dev/context#Context">Context</a>, sessionID <a href="https://pkg.go.dev/builtin#string">string</a>, body <a href="https://pkg.go.dev/github.com/anthropics/anthropic-sdk-go/v2">anthropic</a>.<a href="https://pkg.go.dev/github.com/anthropics/anthropic-sdk-go/v2#BetaBedrockSessionArchiveParams">BetaBedrockSessionArchiveParams</a>) (\*<a href="https://pkg.go.dev/github.com/anthropics/anthropic-sdk-go/v2">anthropic</a>.<a href="https://pkg.go.dev/github.com/anthropics/anthropic-sdk-go/v2#BetaManagedAgentsBedrockSession">BetaManagedAgentsBedrockSession</a>, <a href="https://pkg.go.dev/builtin#error">error</a>)</code>

#### Events

Params Types:

- <a href="https://pkg.go.dev/github.com/anthropics/anthropic-sdk-go/v2">anthropic</a>.<a href="https://pkg.go.dev/github.com/anthropics/anthropic-sdk-go/v2#BetaManagedAgentsBedrockDocumentBlockParam">BetaManagedAgentsBedrockDocumentBlockParam</a>
- <a href="https://pkg.go.dev/github.com/anthropics/anthropic-sdk-go/v2">anthropic</a>.<a href="https://pkg.go.dev/github.com/anthropics/anthropic-sdk-go/v2#BetaManagedAgentsBedrockDocumentSourceUnionParam">BetaManagedAgentsBedrockDocumentSourceUnionParam</a>
- <a href="https://pkg.go.dev/github.com/anthropics/anthropic-sdk-go/v2">anthropic</a>.<a href="https://pkg.go.dev/github.com/anthropics/anthropic-sdk-go/v2#BetaManagedAgentsBedrockEventParamsUnion">BetaManagedAgentsBedrockEventParamsUnion</a>
- <a href="https://pkg.go.dev/github.com/anthropics/anthropic-sdk-go/v2">anthropic</a>.<a href="https://pkg.go.dev/github.com/anthropics/anthropic-sdk-go/v2#BetaManagedAgentsBedrockImageBlockParam">BetaManagedAgentsBedrockImageBlockParam</a>
- <a href="https://pkg.go.dev/github.com/anthropics/anthropic-sdk-go/v2">anthropic</a>.<a href="https://pkg.go.dev/github.com/anthropics/anthropic-sdk-go/v2#BetaManagedAgentsBedrockImageSourceUnionParam">BetaManagedAgentsBedrockImageSourceUnionParam</a>
- <a href="https://pkg.go.dev/github.com/anthropics/anthropic-sdk-go/v2">anthropic</a>.<a href="https://pkg.go.dev/github.com/anthropics/anthropic-sdk-go/v2#BetaManagedAgentsBedrockMCPElicitationAcceptParam">BetaManagedAgentsBedrockMCPElicitationAcceptParam</a>
- <a href="https://pkg.go.dev/github.com/anthropics/anthropic-sdk-go/v2">anthropic</a>.<a href="https://pkg.go.dev/github.com/anthropics/anthropic-sdk-go/v2#BetaManagedAgentsBedrockMCPElicitationCancelParam">BetaManagedAgentsBedrockMCPElicitationCancelParam</a>
- <a href="https://pkg.go.dev/github.com/anthropics/anthropic-sdk-go/v2">anthropic</a>.<a href="https://pkg.go.dev/github.com/anthropics/anthropic-sdk-go/v2#BetaManagedAgentsBedrockMCPElicitationDeclineParam">BetaManagedAgentsBedrockMCPElicitationDeclineParam</a>
- <a href="https://pkg.go.dev/github.com/anthropics/anthropic-sdk-go/v2">anthropic</a>.<a href="https://pkg.go.dev/github.com/anthropics/anthropic-sdk-go/v2#BetaManagedAgentsBedrockMCPElicitationResponseUnionParam">BetaManagedAgentsBedrockMCPElicitationResponseUnionParam</a>
- <a href="https://pkg.go.dev/github.com/anthropics/anthropic-sdk-go/v2">anthropic</a>.<a href="https://pkg.go.dev/github.com/anthropics/anthropic-sdk-go/v2#BetaManagedAgentsBedrockSessionEventType">BetaManagedAgentsBedrockSessionEventType</a>
- <a href="https://pkg.go.dev/github.com/anthropics/anthropic-sdk-go/v2">anthropic</a>.<a href="https://pkg.go.dev/github.com/anthropics/anthropic-sdk-go/v2#BetaManagedAgentsBedrockUserContentBlockUnionParam">BetaManagedAgentsBedrockUserContentBlockUnionParam</a>
- <a href="https://pkg.go.dev/github.com/anthropics/anthropic-sdk-go/v2">anthropic</a>.<a href="https://pkg.go.dev/github.com/anthropics/anthropic-sdk-go/v2#BetaManagedAgentsBedrockUserMCPElicitationResponseEventParams">BetaManagedAgentsBedrockUserMCPElicitationResponseEventParams</a>
- <a href="https://pkg.go.dev/github.com/anthropics/anthropic-sdk-go/v2">anthropic</a>.<a href="https://pkg.go.dev/github.com/anthropics/anthropic-sdk-go/v2#BetaManagedAgentsBedrockUserMessageEventParams">BetaManagedAgentsBedrockUserMessageEventParams</a>

Response Types:

- <a href="https://pkg.go.dev/github.com/anthropics/anthropic-sdk-go/v2">anthropic</a>.<a href="https://pkg.go.dev/github.com/anthropics/anthropic-sdk-go/v2#BetaManagedAgentsBedrockAgentMCPElicitationEvent">BetaManagedAgentsBedrockAgentMCPElicitationEvent</a>
- <a href="https://pkg.go.dev/github.com/anthropics/anthropic-sdk-go/v2">anthropic</a>.<a href="https://pkg.go.dev/github.com/anthropics/anthropic-sdk-go/v2#BetaManagedAgentsBedrockAgentMCPToolResultEvent">BetaManagedAgentsBedrockAgentMCPToolResultEvent</a>
- <a href="https://pkg.go.dev/github.com/anthropics/anthropic-sdk-go/v2">anthropic</a>.<a href="https://pkg.go.dev/github.com/anthropics/anthropic-sdk-go/v2#BetaManagedAgentsBedrockAgentToolResultEvent">BetaManagedAgentsBedrockAgentToolResultEvent</a>
- <a href="https://pkg.go.dev/github.com/anthropics/anthropic-sdk-go/v2">anthropic</a>.<a href="https://pkg.go.dev/github.com/anthropics/anthropic-sdk-go/v2#BetaManagedAgentsBedrockInputEventUnion">BetaManagedAgentsBedrockInputEventUnion</a>
- <a href="https://pkg.go.dev/github.com/anthropics/anthropic-sdk-go/v2">anthropic</a>.<a href="https://pkg.go.dev/github.com/anthropics/anthropic-sdk-go/v2#BetaManagedAgentsBedrockMCPElicitationAccept">BetaManagedAgentsBedrockMCPElicitationAccept</a>
- <a href="https://pkg.go.dev/github.com/anthropics/anthropic-sdk-go/v2">anthropic</a>.<a href="https://pkg.go.dev/github.com/anthropics/anthropic-sdk-go/v2#BetaManagedAgentsBedrockMCPElicitationCancel">BetaManagedAgentsBedrockMCPElicitationCancel</a>
- <a href="https://pkg.go.dev/github.com/anthropics/anthropic-sdk-go/v2">anthropic</a>.<a href="https://pkg.go.dev/github.com/anthropics/anthropic-sdk-go/v2#BetaManagedAgentsBedrockMCPElicitationDecline">BetaManagedAgentsBedrockMCPElicitationDecline</a>
- <a href="https://pkg.go.dev/github.com/anthropics/anthropic-sdk-go/v2">anthropic</a>.<a href="https://pkg.go.dev/github.com/anthropics/anthropic-sdk-go/v2#BetaManagedAgentsBedrockMCPElicitationRequestUnion">BetaManagedAgentsBedrockMCPElicitationRequestUnion</a>
- <a href="https://pkg.go.dev/github.com/anthropics/anthropic-sdk-go/v2">anthropic</a>.<a href="https://pkg.go.dev/github.com/anthropics/anthropic-sdk-go/v2#BetaManagedAgentsBedrockMCPElicitationResponseUnion">BetaManagedAgentsBedrockMCPElicitationResponseUnion</a>
- <a href="https://pkg.go.dev/github.com/anthropics/anthropic-sdk-go/v2">anthropic</a>.<a href="https://pkg.go.dev/github.com/anthropics/anthropic-sdk-go/v2#BetaManagedAgentsBedrockMCPElicitationURLRequest">BetaManagedAgentsBedrockMCPElicitationURLRequest</a>
- <a href="https://pkg.go.dev/github.com/anthropics/anthropic-sdk-go/v2">anthropic</a>.<a href="https://pkg.go.dev/github.com/anthropics/anthropic-sdk-go/v2#BetaManagedAgentsBedrockSessionErrorEvent">BetaManagedAgentsBedrockSessionErrorEvent</a>
- <a href="https://pkg.go.dev/github.com/anthropics/anthropic-sdk-go/v2">anthropic</a>.<a href="https://pkg.go.dev/github.com/anthropics/anthropic-sdk-go/v2#BetaManagedAgentsBedrockSessionEventUnion">BetaManagedAgentsBedrockSessionEventUnion</a>
- <a href="https://pkg.go.dev/github.com/anthropics/anthropic-sdk-go/v2">anthropic</a>.<a href="https://pkg.go.dev/github.com/anthropics/anthropic-sdk-go/v2#BetaManagedAgentsBedrockUserCustomToolResultEvent">BetaManagedAgentsBedrockUserCustomToolResultEvent</a>
- <a href="https://pkg.go.dev/github.com/anthropics/anthropic-sdk-go/v2">anthropic</a>.<a href="https://pkg.go.dev/github.com/anthropics/anthropic-sdk-go/v2#BetaManagedAgentsBedrockUserDefineOutcomeEvent">BetaManagedAgentsBedrockUserDefineOutcomeEvent</a>
- <a href="https://pkg.go.dev/github.com/anthropics/anthropic-sdk-go/v2">anthropic</a>.<a href="https://pkg.go.dev/github.com/anthropics/anthropic-sdk-go/v2#BetaManagedAgentsBedrockUserInterruptEvent">BetaManagedAgentsBedrockUserInterruptEvent</a>
- <a href="https://pkg.go.dev/github.com/anthropics/anthropic-sdk-go/v2">anthropic</a>.<a href="https://pkg.go.dev/github.com/anthropics/anthropic-sdk-go/v2#BetaManagedAgentsBedrockUserMCPElicitationResponseEvent">BetaManagedAgentsBedrockUserMCPElicitationResponseEvent</a>
- <a href="https://pkg.go.dev/github.com/anthropics/anthropic-sdk-go/v2">anthropic</a>.<a href="https://pkg.go.dev/github.com/anthropics/anthropic-sdk-go/v2#BetaManagedAgentsBedrockUserMessageEvent">BetaManagedAgentsBedrockUserMessageEvent</a>
- <a href="https://pkg.go.dev/github.com/anthropics/anthropic-sdk-go/v2">anthropic</a>.<a href="https://pkg.go.dev/github.com/anthropics/anthropic-sdk-go/v2#BetaManagedAgentsBedrockUserToolConfirmationEvent">BetaManagedAgentsBedrockUserToolConfirmationEvent</a>
- <a href="https://pkg.go.dev/github.com/anthropics/anthropic-sdk-go/v2">anthropic</a>.<a href="https://pkg.go.dev/github.com/anthropics/anthropic-sdk-go/v2#BetaManagedAgentsMountPathConflictErrorObject">BetaManagedAgentsMountPathConflictErrorObject</a>
- <a href="https://pkg.go.dev/github.com/anthropics/anthropic-sdk-go/v2">anthropic</a>.<a href="https://pkg.go.dev/github.com/anthropics/anthropic-sdk-go/v2#BetaManagedAgentsS3AccessDeniedErrorObject">BetaManagedAgentsS3AccessDeniedErrorObject</a>
- <a href="https://pkg.go.dev/github.com/anthropics/anthropic-sdk-go/v2">anthropic</a>.<a href="https://pkg.go.dev/github.com/anthropics/anthropic-sdk-go/v2#BetaManagedAgentsS3CopyErrorObject">BetaManagedAgentsS3CopyErrorObject</a>
- <a href="https://pkg.go.dev/github.com/anthropics/anthropic-sdk-go/v2">anthropic</a>.<a href="https://pkg.go.dev/github.com/anthropics/anthropic-sdk-go/v2#BetaManagedAgentsS3MountErrorObject">BetaManagedAgentsS3MountErrorObject</a>
- <a href="https://pkg.go.dev/github.com/anthropics/anthropic-sdk-go/v2">anthropic</a>.<a href="https://pkg.go.dev/github.com/anthropics/anthropic-sdk-go/v2#BetaManagedAgentsS3NotFoundErrorObject">BetaManagedAgentsS3NotFoundErrorObject</a>
- <a href="https://pkg.go.dev/github.com/anthropics/anthropic-sdk-go/v2">anthropic</a>.<a href="https://pkg.go.dev/github.com/anthropics/anthropic-sdk-go/v2#BetaManagedAgentsSendBedrockSessionEvents">BetaManagedAgentsSendBedrockSessionEvents</a>
- <a href="https://pkg.go.dev/github.com/anthropics/anthropic-sdk-go/v2">anthropic</a>.<a href="https://pkg.go.dev/github.com/anthropics/anthropic-sdk-go/v2#BetaManagedAgentsStreamBedrockSessionEventsUnion">BetaManagedAgentsStreamBedrockSessionEventsUnion</a>
- <a href="https://pkg.go.dev/github.com/anthropics/anthropic-sdk-go/v2">anthropic</a>.<a href="https://pkg.go.dev/github.com/anthropics/anthropic-sdk-go/v2#BetaManagedAgentsWorkingDirectoryErrorObject">BetaManagedAgentsWorkingDirectoryErrorObject</a>

Methods:

- <code title="get /v1/sessions/{session_id}/events">client.Beta.Bedrock.Sessions.Events.<a href="https://pkg.go.dev/github.com/anthropics/anthropic-sdk-go/v2#BetaBedrockSessionEventService.List">List</a>(ctx <a href="https://pkg.go.dev/context">context</a>.<a href="https://pkg.go.dev/context#Context">Context</a>, sessionID <a href="https://pkg.go.dev/builtin#string">string</a>, params <a href="https://pkg.go.dev/github.com/anthropics/anthropic-sdk-go/v2">anthropic</a>.<a href="https://pkg.go.dev/github.com/anthropics/anthropic-sdk-go/v2#BetaBedrockSessionEventListParams">BetaBedrockSessionEventListParams</a>) (\*<a href="https://pkg.go.dev/github.com/anthropics/anthropic-sdk-go/v2/packages/pagination">pagination</a>.<a href="https://pkg.go.dev/github.com/anthropics/anthropic-sdk-go/v2/packages/pagination#PageCursor">PageCursor</a>[<a href="https://pkg.go.dev/github.com/anthropics/anthropic-sdk-go/v2">anthropic</a>.<a href="https://pkg.go.dev/github.com/anthropics/anthropic-sdk-go/v2#BetaManagedAgentsBedrockSessionEventUnion">BetaManagedAgentsBedrockSessionEventUnion</a>], <a href="https://pkg.go.dev/builtin#error">error</a>)</code>
- <code title="post /v1/sessions/{session_id}/events">client.Beta.Bedrock.Sessions.Events.<a href="https://pkg.go.dev/github.com/anthropics/anthropic-sdk-go/v2#BetaBedrockSessionEventService.Send">Send</a>(ctx <a href="https://pkg.go.dev/context">context</a>.<a href="https://pkg.go.dev/context#Context">Context</a>, sessionID <a href="https://pkg.go.dev/builtin#string">string</a>, params <a href="https://pkg.go.dev/github.com/anthropics/anthropic-sdk-go/v2">anthropic</a>.<a href="https://pkg.go.dev/github.com/anthropics/anthropic-sdk-go/v2#BetaBedrockSessionEventSendParams">BetaBedrockSessionEventSendParams</a>) (\*<a href="https://pkg.go.dev/github.com/anthropics/anthropic-sdk-go/v2">anthropic</a>.<a href="https://pkg.go.dev/github.com/anthropics/anthropic-sdk-go/v2#BetaManagedAgentsSendBedrockSessionEvents">BetaManagedAgentsSendBedrockSessionEvents</a>, <a href="https://pkg.go.dev/builtin#error">error</a>)</code>
- <code title="get /v1/sessions/{session_id}/events/stream">client.Beta.Bedrock.Sessions.Events.<a href="https://pkg.go.dev/github.com/anthropics/anthropic-sdk-go/v2#BetaBedrockSessionEventService.StreamEvents">StreamEvents</a>(ctx <a href="https://pkg.go.dev/context">context</a>.<a href="https://pkg.go.dev/context#Context">Context</a>, sessionID <a href="https://pkg.go.dev/builtin#string">string</a>, params <a href="https://pkg.go.dev/github.com/anthropics/anthropic-sdk-go/v2">anthropic</a>.<a href="https://pkg.go.dev/github.com/anthropics/anthropic-sdk-go/v2#BetaBedrockSessionEventStreamParams">BetaBedrockSessionEventStreamParams</a>) \*<a href="https://pkg.go.dev/github.com/anthropics/anthropic-sdk-go/v2/packages/ssestream">ssestream</a>.<a href="https://pkg.go.dev/github.com/anthropics/anthropic-sdk-go/v2/packages/ssestream#Stream">Stream</a>[<a href="https://pkg.go.dev/github.com/anthropics/anthropic-sdk-go/v2">anthropic</a>.<a href="https://pkg.go.dev/github.com/anthropics/anthropic-sdk-go/v2#BetaManagedAgentsStreamBedrockSessionEventsUnion">BetaManagedAgentsStreamBedrockSessionEventsUnion</a>]</code>
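
Unlike `List` and `Send`, `StreamEvents` returns a stream and no `error`, so failures presumably surface through the stream itself. A minimal consumer might look like the sketch below, assuming `ssestream.Stream` exposes `Next`, `Current`, `Err`, and `Close`. The `eventStream` interface, `drain`, and `fakeStream` are hypothetical stand-ins that let the example run without the SDK.

```go
package main

import "fmt"

// eventStream is hypothetical. Assumption: *ssestream.Stream[T] has these methods.
type eventStream[T any] interface {
	Next() bool
	Current() T
	Err() error
	Close() error
}

// drain passes each event to handle, always closes the stream,
// and returns the first error it encounters.
func drain[T any](s eventStream[T], handle func(T) error) (err error) {
	defer func() {
		if cerr := s.Close(); err == nil {
			err = cerr
		}
	}()
	for s.Next() {
		if herr := handle(s.Current()); herr != nil {
			return fmt.Errorf("handle event: %w", herr)
		}
	}
	// Next returns false on both completion and failure, so check Err.
	return s.Err()
}

// fakeStream is a hypothetical in-memory stream used only for illustration.
type fakeStream struct {
	events []string
	pos    int
	closed bool
}

func (f *fakeStream) Next() bool      { f.pos++; return f.pos <= len(f.events) }
func (f *fakeStream) Current() string { return f.events[f.pos-1] }
func (f *fakeStream) Err() error      { return nil }
func (f *fakeStream) Close() error    { f.closed = true; return nil }

func main() {
	stream := &fakeStream{events: []string{"first", "second"}}
	err := drain[string](stream, func(e string) error {
		fmt.Println(e)
		return nil
	})
	if err != nil {
		panic(err)
	}
}
```

If the assumption holds, `T` would be `anthropic.BetaManagedAgentsStreamBedrockSessionEventsUnion` when draining the value returned by `StreamEvents`.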

#### Threads

Response Types:

- <a href="https://pkg.go.dev/github.com/anthropics/anthropic-sdk-go/v2">anthropic</a>.<a href="https://pkg.go.dev/github.com/anthropics/anthropic-sdk-go/v2#BetaManagedAgentsBedrockSessionThread">BetaManagedAgentsBedrockSessionThread</a>
- <a href="https://pkg.go.dev/github.com/anthropics/anthropic-sdk-go/v2">anthropic</a>.<a href="https://pkg.go.dev/github.com/anthropics/anthropic-sdk-go/v2#BetaManagedAgentsBedrockSessionThreadAgentEntryUnion">BetaManagedAgentsBedrockSessionThreadAgentEntryUnion</a>
- <a href="https://pkg.go.dev/github.com/anthropics/anthropic-sdk-go/v2">anthropic</a>.<a href="https://pkg.go.dev/github.com/anthropics/anthropic-sdk-go/v2#BetaManagedAgentsStreamBedrockSessionThreadEventsUnion">BetaManagedAgentsStreamBedrockSessionThreadEventsUnion</a>

Methods:

- <code title="get /v1/sessions/{session_id}/threads/{thread_id}">client.Beta.Bedrock.Sessions.Threads.<a href="https://pkg.go.dev/github.com/anthropics/anthropic-sdk-go/v2#BetaBedrockSessionThreadService.Get">Get</a>(ctx <a href="https://pkg.go.dev/context">context</a>.<a href="https://pkg.go.dev/context#Context">Context</a>, threadID <a href="https://pkg.go.dev/builtin#string">string</a>, params <a href="https://pkg.go.dev/github.com/anthropics/anthropic-sdk-go/v2">anthropic</a>.<a href="https://pkg.go.dev/github.com/anthropics/anthropic-sdk-go/v2#BetaBedrockSessionThreadGetParams">BetaBedrockSessionThreadGetParams</a>) (\*<a href="https://pkg.go.dev/github.com/anthropics/anthropic-sdk-go/v2">anthropic</a>.<a href="https://pkg.go.dev/github.com/anthropics/anthropic-sdk-go/v2#BetaManagedAgentsBedrockSessionThread">BetaManagedAgentsBedrockSessionThread</a>, <a href="https://pkg.go.dev/builtin#error">error</a>)</code>
- <code title="get /v1/sessions/{session_id}/threads">client.Beta.Bedrock.Sessions.Threads.<a href="https://pkg.go.dev/github.com/anthropics/anthropic-sdk-go/v2#BetaBedrockSessionThreadService.List">List</a>(ctx <a href="https://pkg.go.dev/context">context</a>.<a href="https://pkg.go.dev/context#Context">Context</a>, sessionID <a href="https://pkg.go.dev/builtin#string">string</a>, params <a href="https://pkg.go.dev/github.com/anthropics/anthropic-sdk-go/v2">anthropic</a>.<a href="https://pkg.go.dev/github.com/anthropics/anthropic-sdk-go/v2#BetaBedrockSessionThreadListParams">BetaBedrockSessionThreadListParams</a>) (\*<a href="https://pkg.go.dev/github.com/anthropics/anthropic-sdk-go/v2/packages/pagination">pagination</a>.<a href="https://pkg.go.dev/github.com/anthropics/anthropic-sdk-go/v2/packages/pagination#PageCursor">PageCursor</a>[<a href="https://pkg.go.dev/github.com/anthropics/anthropic-sdk-go/v2">anthropic</a>.<a href="https://pkg.go.dev/github.com/anthropics/anthropic-sdk-go/v2#BetaManagedAgentsBedrockSessionThread">BetaManagedAgentsBedrockSessionThread</a>], <a href="https://pkg.go.dev/builtin#error">error</a>)</code>
- <code title="post /v1/sessions/{session_id}/threads/{thread_id}/archive">client.Beta.Bedrock.Sessions.Threads.<a href="https://pkg.go.dev/github.com/anthropics/anthropic-sdk-go/v2#BetaBedrockSessionThreadService.Archive">Archive</a>(ctx <a href="https://pkg.go.dev/context">context</a>.<a href="https://pkg.go.dev/context#Context">Context</a>, threadID <a href="https://pkg.go.dev/builtin#string">string</a>, params <a href="https://pkg.go.dev/github.com/anthropics/anthropic-sdk-go/v2">anthropic</a>.<a href="https://pkg.go.dev/github.com/anthropics/anthropic-sdk-go/v2#BetaBedrockSessionThreadArchiveParams">BetaBedrockSessionThreadArchiveParams</a>) (\*<a href="https://pkg.go.dev/github.com/anthropics/anthropic-sdk-go/v2">anthropic</a>.<a href="https://pkg.go.dev/github.com/anthropics/anthropic-sdk-go/v2#BetaManagedAgentsBedrockSessionThread">BetaManagedAgentsBedrockSessionThread</a>, <a href="https://pkg.go.dev/builtin#error">error</a>)</code>
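
The `Get` and `Archive` routes contain both `{session_id}` and `{thread_id}`, yet the signatures take only `threadID` positionally, so the session ID presumably travels in the params struct. The sketch below shows how the two IDs could map onto those routes. The `threadParams` type, its `SessionID` field, the helper functions, and the sample IDs are hypothetical.

```go
package main

import (
	"fmt"
	"net/url"
)

// threadParams is hypothetical. Assumption: the SDK's params structs
// carry the parent session ID in a field like this one.
type threadParams struct {
	SessionID string
}

// threadPath builds /v1/sessions/{session_id}/threads/{thread_id}.
func threadPath(threadID string, p threadParams) (string, error) {
	if p.SessionID == "" || threadID == "" {
		return "", fmt.Errorf("session ID and thread ID are both required")
	}
	// Escape each ID so it stays a single path segment.
	return fmt.Sprintf("/v1/sessions/%s/threads/%s",
		url.PathEscape(p.SessionID), url.PathEscape(threadID)), nil
}

// archivePath appends the /archive action to the thread route.
func archivePath(threadID string, p threadParams) (string, error) {
	base, err := threadPath(threadID, p)
	if err != nil {
		return "", err
	}
	return base + "/archive", nil
}

func main() {
	path, err := archivePath("thread-1", threadParams{SessionID: "session-1"})
	if err != nil {
		panic(err)
	}
	fmt.Println(path) // prints /v1/sessions/session-1/threads/thread-1/archive
}
```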

##### Events

Methods:

- <code title="get /v1/sessions/{session_id}/threads/{thread_id}/events">client.Beta.Bedrock.Sessions.Threads.Events.<a href="https://pkg.go.dev/github.com/anthropics/anthropic-sdk-go/v2#BetaBedrockSessionThreadEventService.List">List</a>(ctx <a href="https://pkg.go.dev/context">context</a>.<a href="https://pkg.go.dev/context#Context">Context</a>, threadID <a href="https://pkg.go.dev/builtin#string">string</a>, params <a href="https://pkg.go.dev/github.com/anthropics/anthropic-sdk-go/v2">anthropic</a>.<a href="https://pkg.go.dev/github.com/anthropics/anthropic-sdk-go/v2#BetaBedrockSessionThreadEventListParams">BetaBedrockSessionThreadEventListParams</a>) (\*<a href="https://pkg.go.dev/github.com/anthropics/anthropic-sdk-go/v2/packages/pagination">pagination</a>.<a href="https://pkg.go.dev/github.com/anthropics/anthropic-sdk-go/v2/packages/pagination#PageCursor">PageCursor</a>[<a href="https://pkg.go.dev/github.com/anthropics/anthropic-sdk-go/v2">anthropic</a>.<a href="https://pkg.go.dev/github.com/anthropics/anthropic-sdk-go/v2#BetaManagedAgentsBedrockSessionEventUnion">BetaManagedAgentsBedrockSessionEventUnion</a>], <a href="https://pkg.go.dev/builtin#error">error</a>)</code>
- <code title="get /v1/sessions/{session_id}/threads/{thread_id}/stream">client.Beta.Bedrock.Sessions.Threads.Events.<a href="https://pkg.go.dev/github.com/anthropics/anthropic-sdk-go/v2#BetaBedrockSessionThreadEventService.StreamEvents">StreamEvents</a>(ctx <a href="https://pkg.go.dev/context">context</a>.<a href="https://pkg.go.dev/context#Context">Context</a>, threadID <a href="https://pkg.go.dev/builtin#string">string</a>, params <a href="https://pkg.go.dev/github.com/anthropics/anthropic-sdk-go/v2">anthropic</a>.<a href="https://pkg.go.dev/github.com/anthropics/anthropic-sdk-go/v2#BetaBedrockSessionThreadEventStreamParams">BetaBedrockSessionThreadEventStreamParams</a>) \*<a href="https://pkg.go.dev/github.com/anthropics/anthropic-sdk-go/v2/packages/ssestream">ssestream</a>.<a href="https://pkg.go.dev/github.com/anthropics/anthropic-sdk-go/v2/packages/ssestream#Stream">Stream</a>[<a href="https://pkg.go.dev/github.com/anthropics/anthropic-sdk-go/v2">anthropic</a>.<a href="https://pkg.go.dev/github.com/anthropics/anthropic-sdk-go/v2#BetaManagedAgentsStreamBedrockSessionThreadEventsUnion">BetaManagedAgentsStreamBedrockSessionThreadEventsUnion</a>]</code>
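
The `ssestream` return type suggests that the thread `/stream` route responds with server-sent events. As a rough picture of the framing involved, the sketch below splits an SSE body into frames using only the standard library. It is not the SDK's decoder: `frame`, `readFrames`, and the sample event names and payloads are hypothetical, and the `id` and `retry` fields are ignored.

```go
package main

import (
	"bufio"
	"fmt"
	"io"
	"strings"
)

// frame is a hypothetical holder for one server-sent event.
type frame struct {
	Event string
	Data  string
}

// readFrames splits an SSE body into frames. A blank line ends a frame,
// and multiple data lines are joined with newlines. bufio.Scanner's
// default buffer limits each line to about 64 KiB.
func readFrames(r io.Reader) ([]frame, error) {
	var frames []frame
	var event string
	var data []string
	sc := bufio.NewScanner(r)
	for sc.Scan() {
		line := sc.Text()
		if line == "" {
			if len(data) > 0 {
				frames = append(frames, frame{Event: event, Data: strings.Join(data, "\n")})
			}
			event, data = "", nil
			continue
		}
		// Comment lines start with ":" and yield an empty name, which is skipped.
		name, value, _ := strings.Cut(line, ":")
		value = strings.TrimPrefix(value, " ")
		switch name {
		case "event":
			event = value
		case "data":
			data = append(data, value)
		}
	}
	if err := sc.Err(); err != nil {
		return frames, fmt.Errorf("read stream: %w", err)
	}
	return frames, nil
}

func main() {
	// Assumption: the event name and payload below are invented sample data.
	body := ": keep-alive\n\nevent: example\ndata: {\"n\":1}\n\n"
	frames, err := readFrames(strings.NewReader(body))
	if err != nil {
		panic(err)
	}
	for _, f := range frames {
		fmt.Println(f.Event, f.Data) // prints example {"n":1}
	}
}
```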

### MemoryStores

Params Types:

- <a href="https://pkg.go.dev/github.com/anthropics/anthropic-sdk-go/v2">anthropic</a>.<a href="https://pkg.go.dev/github.com/anthropics/anthropic-sdk-go/v2#BetaManagedAgentsManagedMemoryStoreBackendParam">BetaManagedAgentsManagedMemoryStoreBackendParam</a>
- <a href="https://pkg.go.dev/github.com/anthropics/anthropic-sdk-go/v2">anthropic</a>.<a href="https://pkg.go.dev/github.com/anthropics/anthropic-sdk-go/v2#BetaManagedAgentsMemoryStoreBackendUnionParam">BetaManagedAgentsMemoryStoreBackendUnionParam</a>

Response Types:

- <a href="https://pkg.go.dev/github.com/anthropics/anthropic-sdk-go/v2">anthropic</a>.<a href="https://pkg.go.dev/github.com/anthropics/anthropic-sdk-go/v2#BetaManagedAgentsBedrockMemoryStore">BetaManagedAgentsBedrockMemoryStore</a>
- <a href="https://pkg.go.dev/github.com/anthropics/anthropic-sdk-go/v2">anthropic</a>.<a href="https://pkg.go.dev/github.com/anthropics/anthropic-sdk-go/v2#BetaManagedAgentsBedrockMemoryStoreListItem">BetaManagedAgentsBedrockMemoryStoreListItem</a>
- <a href="https://pkg.go.dev/github.com/anthropics/anthropic-sdk-go/v2">anthropic</a>.<a href="https://pkg.go.dev/github.com/anthropics/anthropic-sdk-go/v2#BetaManagedAgentsManagedMemoryStoreBackend">BetaManagedAgentsManagedMemoryStoreBackend</a>
- <a href="https://pkg.go.dev/github.com/anthropics/anthropic-sdk-go/v2">anthropic</a>.<a href="https://pkg.go.dev/github.com/anthropics/anthropic-sdk-go/v2#BetaManagedAgentsMemoryStoreBackendUnion">BetaManagedAgentsMemoryStoreBackendUnion</a>

Methods:

- <code title="post /v1/memory_stores">client.Beta.Bedrock.MemoryStores.<a href="https://pkg.go.dev/github.com/anthropics/anthropic-sdk-go/v2#BetaBedrockMemoryStoreService.New">New</a>(ctx <a href="https://pkg.go.dev/context">context</a>.<a href="https://pkg.go.dev/context#Context">Context</a>, params <a href="https://pkg.go.dev/github.com/anthropics/anthropic-sdk-go/v2">anthropic</a>.<a href="https://pkg.go.dev/github.com/anthropics/anthropic-sdk-go/v2#BetaBedrockMemoryStoreNewParams">BetaBedrockMemoryStoreNewParams</a>) (\*<a href="https://pkg.go.dev/github.com/anthropics/anthropic-sdk-go/v2">anthropic</a>.<a href="https://pkg.go.dev/github.com/anthropics/anthropic-sdk-go/v2#BetaManagedAgentsBedrockMemoryStore">BetaManagedAgentsBedrockMemoryStore</a>, <a href="https://pkg.go.dev/builtin#error">error</a>)</code>
- <code title="get /v1/memory_stores/{memory_store_id}">client.Beta.Bedrock.MemoryStores.<a href="https://pkg.go.dev/github.com/anthropics/anthropic-sdk-go/v2#BetaBedrockMemoryStoreService.Get">Get</a>(ctx <a href="https://pkg.go.dev/context">context</a>.<a href="https://pkg.go.dev/context#Context">Context</a>, memoryStoreID <a href="https://pkg.go.dev/builtin#string">string</a>, query <a href="https://pkg.go.dev/github.com/anthropics/anthropic-sdk-go/v2">anthropic</a>.<a href="https://pkg.go.dev/github.com/anthropics/anthropic-sdk-go/v2#BetaBedrockMemoryStoreGetParams">BetaBedrockMemoryStoreGetParams</a>) (\*<a href="https://pkg.go.dev/github.com/anthropics/anthropic-sdk-go/v2">anthropic</a>.<a href="https://pkg.go.dev/github.com/anthropics/anthropic-sdk-go/v2#BetaManagedAgentsBedrockMemoryStore">BetaManagedAgentsBedrockMemoryStore</a>, <a href="https://pkg.go.dev/builtin#error">error</a>)</code>
- <code title="post /v1/memory_stores/{memory_store_id}">client.Beta.Bedrock.MemoryStores.<a href="https://pkg.go.dev/github.com/anthropics/anthropic-sdk-go/v2#BetaBedrockMemoryStoreService.Update">Update</a>(ctx <a href="https://pkg.go.dev/context">context</a>.<a href="https://pkg.go.dev/context#Context">Context</a>, memoryStoreID <a href="https://pkg.go.dev/builtin#string">string</a>, params <a href="https://pkg.go.dev/github.com/anthropics/anthropic-sdk-go/v2">anthropic</a>.<a href="https://pkg.go.dev/github.com/anthropics/anthropic-sdk-go/v2#BetaBedrockMemoryStoreUpdateParams">BetaBedrockMemoryStoreUpdateParams</a>) (\*<a href="https://pkg.go.dev/github.com/anthropics/anthropic-sdk-go/v2">anthropic</a>.<a href="https://pkg.go.dev/github.com/anthropics/anthropic-sdk-go/v2#BetaManagedAgentsBedrockMemoryStore">BetaManagedAgentsBedrockMemoryStore</a>, <a href="https://pkg.go.dev/builtin#error">error</a>)</code>
- <code title="get /v1/memory_stores">client.Beta.Bedrock.MemoryStores.<a href="https://pkg.go.dev/github.com/anthropics/anthropic-sdk-go/v2#BetaBedrockMemoryStoreService.List">List</a>(ctx <a href="https://pkg.go.dev/context">context</a>.<a href="https://pkg.go.dev/context#Context">Context</a>, params <a href="https://pkg.go.dev/github.com/anthropics/anthropic-sdk-go/v2">anthropic</a>.<a href="https://pkg.go.dev/github.com/anthropics/anthropic-sdk-go/v2#BetaBedrockMemoryStoreListParams">BetaBedrockMemoryStoreListParams</a>) (\*<a href="https://pkg.go.dev/github.com/anthropics/anthropic-sdk-go/v2/packages/pagination">pagination</a>.<a href="https://pkg.go.dev/github.com/anthropics/anthropic-sdk-go/v2/packages/pagination#PageCursor">PageCursor</a>[<a href="https://pkg.go.dev/github.com/anthropics/anthropic-sdk-go/v2">anthropic</a>.<a href="https://pkg.go.dev/github.com/anthropics/anthropic-sdk-go/v2#BetaManagedAgentsBedrockMemoryStoreListItem">BetaManagedAgentsBedrockMemoryStoreListItem</a>], <a href="https://pkg.go.dev/builtin#error">error</a>)</code>
- <code title="delete /v1/memory_stores/{memory_store_id}">client.Beta.Bedrock.MemoryStores.<a href="https://pkg.go.dev/github.com/anthropics/anthropic-sdk-go/v2#BetaBedrockMemoryStoreService.Delete">Delete</a>(ctx <a href="https://pkg.go.dev/context">context</a>.<a href="https://pkg.go.dev/context#Context">Context</a>, memoryStoreID <a href="https://pkg.go.dev/builtin#string">string</a>, body <a href="https://pkg.go.dev/github.com/anthropics/anthropic-sdk-go/v2">anthropic</a>.<a href="https://pkg.go.dev/github.com/anthropics/anthropic-sdk-go/v2#BetaBedrockMemoryStoreDeleteParams">BetaBedrockMemoryStoreDeleteParams</a>) (\*<a href="https://pkg.go.dev/github.com/anthropics/anthropic-sdk-go/v2">anthropic</a>.<a href="https://pkg.go.dev/github.com/anthropics/anthropic-sdk-go/v2#BetaManagedAgentsDeletedMemoryStore">BetaManagedAgentsDeletedMemoryStore</a>, <a href="https://pkg.go.dev/builtin#error">error</a>)</code>
- <code title="post /v1/memory_stores/{memory_store_id}/archive">client.Beta.Bedrock.MemoryStores.<a href="https://pkg.go.dev/github.com/anthropics/anthropic-sdk-go/v2#BetaBedrockMemoryStoreService.Archive">Archive</a>(ctx <a href="https://pkg.go.dev/context">context</a>.<a href="https://pkg.go.dev/context#Context">Context</a>, memoryStoreID <a href="https://pkg.go.dev/builtin#string">string</a>, body <a href="https://pkg.go.dev/github.com/anthropics/anthropic-sdk-go/v2">anthropic</a>.<a href="https://pkg.go.dev/github.com/anthropics/anthropic-sdk-go/v2#BetaBedrockMemoryStoreArchiveParams">BetaBedrockMemoryStoreArchiveParams</a>) (\*<a href="https://pkg.go.dev/github.com/anthropics/anthropic-sdk-go/v2">anthropic</a>.<a href="https://pkg.go.dev/github.com/anthropics/anthropic-sdk-go/v2#BetaManagedAgentsBedrockMemoryStore">BetaManagedAgentsBedrockMemoryStore</a>, <a href="https://pkg.go.dev/builtin#error">error</a>)</code>
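
`List` returns a single `pagination.PageCursor` page rather than every memory store. One way to gather all items is sketched below, assuming a page exposes a `Data` slice and a `GetNextPage` method that returns `nil` after the last page. The `page` type, `collectAll`, and the sample IDs are hypothetical stand-ins.

```go
package main

import "fmt"

// page is hypothetical. Assumption: pagination.PageCursor[T] offers
// a Data field and a GetNextPage method with similar behavior.
type page[T any] struct {
	Data []T
	next *page[T]
}

// GetNextPage returns the following page, or nil when none remains.
func (p *page[T]) GetNextPage() (*page[T], error) { return p.next, nil }

// collectAll walks every page starting at first and concatenates the items.
func collectAll[T any](first *page[T]) ([]T, error) {
	var items []T
	for p := first; p != nil; {
		items = append(items, p.Data...)
		next, err := p.GetNextPage()
		if err != nil {
			// Return what was gathered so far alongside the error.
			return items, fmt.Errorf("fetch next page: %w", err)
		}
		p = next
	}
	return items, nil
}

func main() {
	second := &page[string]{Data: []string{"store-3"}}
	first := &page[string]{Data: []string{"store-1", "store-2"}, next: second}
	stores, err := collectAll(first)
	if err != nil {
		panic(err)
	}
	fmt.Println(stores) // prints [store-1 store-2 store-3]
}
```

Collecting everything keeps the example short; for large listings, handling each page inside the loop avoids holding all items in memory.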

#### Memories

Methods:

- <code title="post /v1/memory_stores/{memory_store_id}/memories">client.Beta.Bedrock.MemoryStores.Memories.<a href="https://pkg.go.dev/github.com/anthropics/anthropic-sdk-go/v2#BetaBedrockMemoryStoreMemoryService.New">New</a>(ctx <a href="https://pkg.go.dev/context">context</a>.<a href="https://pkg.go.dev/context#Context">Context</a>, memoryStoreID <a href="https://pkg.go.dev/builtin#string">string</a>, params <a href="https://pkg.go.dev/github.com/anthropics/anthropic-sdk-go/v2">anthropic</a>.<a href="https://pkg.go.dev/github.com/anthropics/anthropic-sdk-go/v2#BetaBedrockMemoryStoreMemoryNewParams">BetaBedrockMemoryStoreMemoryNewParams</a>) (\*<a href="https://pkg.go.dev/github.com/anthropics/anthropic-sdk-go/v2">anthropic</a>.<a href="https://pkg.go.dev/github.com/anthropics/anthropic-sdk-go/v2#BetaManagedAgentsMemory">BetaManagedAgentsMemory</a>, <a href="https://pkg.go.dev/builtin#error">error</a>)</code>
- <code title="get /v1/memory_stores/{memory_store_id}/memories/{memory_id}">client.Beta.Bedrock.MemoryStores.Memories.<a href="https://pkg.go.dev/github.com/anthropics/anthropic-sdk-go/v2#BetaBedrockMemoryStoreMemoryService.Get">Get</a>(ctx <a href="https://pkg.go.dev/context">context</a>.<a href="https://pkg.go.dev/context#Context">Context</a>, memoryID <a href="https://pkg.go.dev/builtin#string">string</a>, params <a href="https://pkg.go.dev/github.com/anthropics/anthropic-sdk-go/v2">anthropic</a>.<a href="https://pkg.go.dev/github.com/anthropics/anthropic-sdk-go/v2#BetaBedrockMemoryStoreMemoryGetParams">BetaBedrockMemoryStoreMemoryGetParams</a>) (\*<a href="https://pkg.go.dev/github.com/anthropics/anthropic-sdk-go/v2">anthropic</a>.<a href="https://pkg.go.dev/github.com/anthropics/anthropic-sdk-go/v2#BetaManagedAgentsMemory">BetaManagedAgentsMemory</a>, <a href="https://pkg.go.dev/builtin#error">error</a>)</code>
- <code title="post /v1/memory_stores/{memory_store_id}/memories/{memory_id}">client.Beta.Bedrock.MemoryStores.Memories.<a href="https://pkg.go.dev/github.com/anthropics/anthropic-sdk-go/v2#BetaBedrockMemoryStoreMemoryService.Update">Update</a>(ctx <a href="https://pkg.go.dev/context">context</a>.<a href="https://pkg.go.dev/context#Context">Context</a>, memoryID <a href="https://pkg.go.dev/builtin#string">string</a>, params <a href="https://pkg.go.dev/github.com/anthropics/anthropic-sdk-go/v2">anthropic</a>.<a href="https://pkg.go.dev/github.com/anthropics/anthropic-sdk-go/v2#BetaBedrockMemoryStoreMemoryUpdateParams">BetaBedrockMemoryStoreMemoryUpdateParams</a>) (\*<a href="https://pkg.go.dev/github.com/anthropics/anthropic-sdk-go/v2">anthropic</a>.<a href="https://pkg.go.dev/github.com/anthropics/anthropic-sdk-go/v2#BetaManagedAgentsMemory">BetaManagedAgentsMemory</a>, <a href="https://pkg.go.dev/builtin#error">error</a>)</code>
- <code title="get /v1/memory_stores/{memory_store_id}/memories">client.Beta.Bedrock.MemoryStores.Memories.<a href="https://pkg.go.dev/github.com/anthropics/anthropic-sdk-go/v2#BetaBedrockMemoryStoreMemoryService.List">List</a>(ctx <a href="https://pkg.go.dev/context">context</a>.<a href="https://pkg.go.dev/context#Context">Context</a>, memoryStoreID <a href="https://pkg.go.dev/builtin#string">string</a>, params <a href="https://pkg.go.dev/github.com/anthropics/anthropic-sdk-go/v2">anthropic</a>.<a href="https://pkg.go.dev/github.com/anthropics/anthropic-sdk-go/v2#BetaBedrockMemoryStoreMemoryListParams">BetaBedrockMemoryStoreMemoryListParams</a>) (\*<a href="https://pkg.go.dev/github.com/anthropics/anthropic-sdk-go/v2/packages/pagination">pagination</a>.<a href="https://pkg.go.dev/github.com/anthropics/anthropic-sdk-go/v2/packages/pagination#PageCursor">PageCursor</a>[<a href="https://pkg.go.dev/github.com/anthropics/anthropic-sdk-go/v2">anthropic</a>.<a href="https://pkg.go.dev/github.com/anthropics/anthropic-sdk-go/v2#BetaManagedAgentsMemoryListItemUnion">BetaManagedAgentsMemoryListItemUnion</a>], <a href="https://pkg.go.dev/builtin#error">error</a>)</code>
- <code title="delete /v1/memory_stores/{memory_store_id}/memories/{memory_id}">client.Beta.Bedrock.MemoryStores.Memories.<a href="https://pkg.go.dev/github.com/anthropics/anthropic-sdk-go/v2#BetaBedrockMemoryStoreMemoryService.Delete">Delete</a>(ctx <a href="https://pkg.go.dev/context">context</a>.<a href="https://pkg.go.dev/context#Context">Context</a>, memoryID <a href="https://pkg.go.dev/builtin#string">string</a>, params <a href="https://pkg.go.dev/github.com/anthropics/anthropic-sdk-go/v2">anthropic</a>.<a href="https://pkg.go.dev/github.com/anthropics/anthropic-sdk-go/v2#BetaBedrockMemoryStoreMemoryDeleteParams">BetaBedrockMemoryStoreMemoryDeleteParams</a>) (\*<a href="https://pkg.go.dev/github.com/anthropics/anthropic-sdk-go/v2">anthropic</a>.<a href="https://pkg.go.dev/github.com/anthropics/anthropic-sdk-go/v2#BetaManagedAgentsDeletedMemory">BetaManagedAgentsDeletedMemory</a>, <a href="https://pkg.go.dev/builtin#error">error</a>)</code>
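
These five methods share two routes: the collection (`New`, `List`) and a single memory (`Get`, `Update`, `Delete`), with `Update` using `POST`. The sketch below restates that mapping in code. The verbs and paths come from the list above, while `memoryRoute` and the sample IDs are hypothetical.

```go
package main

import (
	"fmt"
	"net/http"
	"net/url"
)

// memoryRoute is a hypothetical helper that returns the HTTP verb and path
// for a Memories method. memoryID is ignored for New and List.
func memoryRoute(op, storeID, memoryID string) (method, path string, err error) {
	collection := "/v1/memory_stores/" + url.PathEscape(storeID) + "/memories"
	item := collection + "/" + url.PathEscape(memoryID)
	switch op {
	case "New":
		return http.MethodPost, collection, nil
	case "List":
		return http.MethodGet, collection, nil
	case "Get":
		return http.MethodGet, item, nil
	case "Update":
		return http.MethodPost, item, nil
	case "Delete":
		return http.MethodDelete, item, nil
	default:
		return "", "", fmt.Errorf("unknown operation %q", op)
	}
}

func main() {
	method, path, err := memoryRoute("Update", "store-1", "memory-1")
	if err != nil {
		panic(err)
	}
	fmt.Println(method, path) // prints POST /v1/memory_stores/store-1/memories/memory-1
}
```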

#### MemoryVersions

Response Types:

- <a href="https://pkg.go.dev/github.com/anthropics/anthropic-sdk-go/v2">anthropic</a>.<a href="https://pkg.go.dev/github.com/anthropics/anthropic-sdk-go/v2#BetaManagedAgentsBedrockMemoryActorUnion">BetaManagedAgentsBedrockMemoryActorUnion</a>
- <a href="https://pkg.go.dev/github.com/anthropics/anthropic-sdk-go/v2">anthropic</a>.<a href="https://pkg.go.dev/github.com/anthropics/anthropic-sdk-go/v2#BetaManagedAgentsBedrockMemoryVersion">BetaManagedAgentsBedrockMemoryVersion</a>
- <a href="https://pkg.go.dev/github.com/anthropics/anthropic-sdk-go/v2">anthropic</a>.<a href="https://pkg.go.dev/github.com/anthropics/anthropic-sdk-go/v2#BetaManagedAgentsBedrockSessionActor">BetaManagedAgentsBedrockSessionActor</a>

Methods:

- <code title="get /v1/memory_stores/{memory_store_id}/memory_versions/{memory_version_id}">client.Beta.Bedrock.MemoryStores.MemoryVersions.<a href="https://pkg.go.dev/github.com/anthropics/anthropic-sdk-go/v2#BetaBedrockMemoryStoreMemoryVersionService.Get">Get</a>(ctx <a href="https://pkg.go.dev/context">context</a>.<a href="https://pkg.go.dev/context#Context">Context</a>, memoryVersionID <a href="https://pkg.go.dev/builtin#string">string</a>, params <a href="https://pkg.go.dev/github.com/anthropics/anthropic-sdk-go/v2">anthropic</a>.<a href="https://pkg.go.dev/github.com/anthropics/anthropic-sdk-go/v2#BetaBedrockMemoryStoreMemoryVersionGetParams">BetaBedrockMemoryStoreMemoryVersionGetParams</a>) (\*<a href="https://pkg.go.dev/github.com/anthropics/anthropic-sdk-go/v2">anthropic</a>.<a href="https://pkg.go.dev/github.com/anthropics/anthropic-sdk-go/v2#BetaManagedAgentsBedrockMemoryVersion">BetaManagedAgentsBedrockMemoryVersion</a>, <a href="https://pkg.go.dev/builtin#error">error</a>)</code>
- <code title="get /v1/memory_stores/{memory_store_id}/memory_versions">client.Beta.Bedrock.MemoryStores.MemoryVersions.<a href="https://pkg.go.dev/github.com/anthropics/anthropic-sdk-go/v2#BetaBedrockMemoryStoreMemoryVersionService.List">List</a>(ctx <a href="https://pkg.go.dev/context">context</a>.<a href="https://pkg.go.dev/context#Context">Context</a>, memoryStoreID <a href="https://pkg.go.dev/builtin#string">string</a>, params <a href="https://pkg.go.dev/github.com/anthropics/anthropic-sdk-go/v2">anthropic</a>.<a href="https://pkg.go.dev/github.com/anthropics/anthropic-sdk-go/v2#BetaBedrockMemoryStoreMemoryVersionListParams">BetaBedrockMemoryStoreMemoryVersionListParams</a>) (\*<a href="https://pkg.go.dev/github.com/anthropics/anthropic-sdk-go/v2/packages/pagination">pagination</a>.<a href="https://pkg.go.dev/github.com/anthropics/anthropic-sdk-go/v2/packages/pagination#PageCursor">PageCursor</a>[<a href="https://pkg.go.dev/github.com/anthropics/anthropic-sdk-go/v2">anthropic</a>.<a href="https://pkg.go.dev/github.com/anthropics/anthropic-sdk-go/v2#BetaManagedAgentsBedrockMemoryVersion">BetaManagedAgentsBedrockMemoryVersion</a>], <a href="https://pkg.go.dev/builtin#error">error</a>)</code>
- <code title="post /v1/memory_stores/{memory_store_id}/memory_versions/{memory_version_id}/redact">client.Beta.Bedrock.MemoryStores.MemoryVersions.<a href="https://pkg.go.dev/github.com/anthropics/anthropic-sdk-go/v2#BetaBedrockMemoryStoreMemoryVersionService.Redact">Redact</a>(ctx <a href="https://pkg.go.dev/context">context</a>.<a href="https://pkg.go.dev/context#Context">Context</a>, memoryVersionID <a href="https://pkg.go.dev/builtin#string">string</a>, params <a href="https://pkg.go.dev/github.com/anthropics/anthropic-sdk-go/v2">anthropic</a>.<a href="https://pkg.go.dev/github.com/anthropics/anthropic-sdk-go/v2#BetaBedrockMemoryStoreMemoryVersionRedactParams">BetaBedrockMemoryStoreMemoryVersionRedactParams</a>) (\*<a href="https://pkg.go.dev/github.com/anthropics/anthropic-sdk-go/v2">anthropic</a>.<a href="https://pkg.go.dev/github.com/anthropics/anthropic-sdk-go/v2#BetaManagedAgentsBedrockMemoryVersion">BetaManagedAgentsBedrockMemoryVersion</a>, <a href="https://pkg.go.dev/builtin#error">error</a>)</code>
