# Message Threads

A message thread (beta) keeps the conversation on the server, so each request sends only the new messages instead of the whole history. `client.Beta.Messages.NewThread(...)` accepts the same parameters as `New` and makes no request until the first turn.

```go
// client and ctx come from your own setup code. NewThread makes no request.
thread := client.Beta.Messages.NewThread(anthropic.BetaMessageThreadCreateParams{
	Model:     anthropic.ModelClaudeSonnet5_6,
	MaxTokens: 1024,
	System:    []anthropic.BetaTextBlockParam{{Text: "You are a concise assistant."}},
})

first, err := thread.Send(ctx, anthropic.BetaMessageThreadSendParams{
	Messages: []anthropic.BetaMessageParam{anthropic.NewBetaUserMessage(anthropic.NewBetaTextBlock("What is a goroutine?"))},
})
if err != nil {
	panic(err)
}
fmt.Printf("%+v\n", first)

// The second turn sends only the new message; the server holds the rest.
second, err := thread.Send(ctx, anthropic.BetaMessageThreadSendParams{
	Messages: []anthropic.BetaMessageParam{anthropic.NewBetaUserMessage(anthropic.NewBetaTextBlock("And in one sentence?"))},
})
if err != nil {
	panic(err)
}
fmt.Printf("%+v\n", second)
```

`thread.NewToolRunner(tools)` runs the [tool loop](./tools.md) over this thread.

With the `resumption-2026-10-08` beta and `Resumption` enabled, a `Send` with no messages resumes a turn that stopped early. If a runner from `thread.NewToolRunner` stopped on such a turn, create a new runner to continue it. With [`betaresumption.WithResumes` or `ResumeIf`](./examples/auto-resume) on the client, the thread resumes on its own. Middleware runs again on each resume, and a resume must keep most request fields the same, so the API rejects most body edits that differ per request, such as a timestamp in `System`.
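
A minimal sketch of why a per-request edit breaks a resume. The `request`, `server` and `middleware` types are hypothetical stand-ins rather than SDK types, and the toy server assumes that every new turn stops early and that only `System` is compared.

```go
package main

import (
	"errors"
	"fmt"
)

// request is a hypothetical stand-in for a request body.
type request struct {
	System   string
	Messages []string
}

// middleware edits the body. It runs once per request, resumes included.
type middleware func(*request)

var errChanged = errors.New("resume changed the request body")

// server is a toy model of the API, not its real behavior.
type server struct {
	stopped bool   // the last turn stopped early
	system  string // System as sent by the turn that stopped
}

func (s *server) handle(r request) error {
	if len(r.Messages) == 0 && s.stopped {
		// No messages after an early stop means this is a resume.
		if r.System != s.system {
			return errChanged
		}
		s.stopped = false
		return nil
	}
	// Assumption: every new turn stops early.
	s.stopped, s.system = true, r.System
	return nil
}

// sendThenResume sends one message, then resumes with no messages.
func sendThenResume(mw middleware) error {
	s := &server{}
	for _, msgs := range [][]string{{"hello"}, nil} {
		r := request{System: "Be concise.", Messages: msgs}
		mw(&r)
		if err := s.handle(r); err != nil {
			return err
		}
	}
	return nil
}

// perRequestStamp appends a value that changes on every request.
func perRequestStamp() middleware {
	tick := 0
	return func(r *request) {
		tick++ // stands in for reading the clock
		r.System += fmt.Sprintf(" t=%d", tick)
	}
}

// fixedStamp appends a value chosen once, so a resume matches.
func fixedStamp(stamp int) middleware {
	return func(r *request) { r.System += fmt.Sprintf(" t=%d", stamp) }
}

func main() {
	fmt.Println(sendThenResume(perRequestStamp())) // resume changed the request body
	fmt.Println(sendThenResume(fixedStamp(1)))     // <nil>
}
```

Computing the value once, outside the middleware, keeps the body identical across resumes.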

The slices, maps and pointers you pass aren't copied, so later edits to them can reach later requests, including automatic resumes. Give each user their own thread and their own values. `Fork` and `NewToolRunner` share the thread's `MCPServers` slice.
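
A small sketch of the aliasing hazard and one way around it. The `mcpServer` and `thread` types, the `forUser` helper and the URL are hypothetical; only the `MCPServers` name comes from the text.

```go
package main

import "fmt"

// mcpServer and thread are hypothetical stand-ins for the SDK types.
type mcpServer struct{ URL, Auth string }

type thread struct{ MCPServers []mcpServer }

// newThread keeps the slice it is given without copying it.
func newThread(servers []mcpServer) *thread {
	return &thread{MCPServers: servers}
}

// forUser returns a per-user copy of base with auth set on every server.
func forUser(base []mcpServer, auth string) []mcpServer {
	out := make([]mcpServer, len(base))
	copy(out, base)
	for i := range out {
		out[i].Auth = auth
	}
	return out
}

// sharedAuth reuses one slice for two users.
func sharedAuth() string {
	base := []mcpServer{{URL: "https://mcp.example.com", Auth: "alice"}}
	alice := newThread(base)
	base[0].Auth = "bob" // meant for Bob, but Alice's thread sees it too
	_ = newThread(base)
	return alice.MCPServers[0].Auth
}

// copiedAuth gives each user their own slice.
func copiedAuth() string {
	base := []mcpServer{{URL: "https://mcp.example.com"}}
	alice := newThread(forUser(base, "alice"))
	_ = newThread(forUser(base, "bob"))
	return alice.MCPServers[0].Auth
}

func main() {
	fmt.Println(sharedAuth()) // bob
	fmt.Println(copiedAuth()) // alice
}
```

`copy` is shallow, so elements that hold their own slices, maps or pointers need those copied as well.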

If you use a tool runner or might resume by hand, set credentials and MCP servers on the thread when you create it, not per call. A resume reuses the params of the call that stopped, credentials included, but only for that one request. Pass per-call values again after any failed call or broken stream, and whenever you pass a token or disable resumption.
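
A rough model of how long each kind of credential lasts, assuming a turn that stops early, a resume that fails and then one retry. The `thread` type and its methods are hypothetical and only track which credential each request would carry.

```go
package main

import "fmt"

// thread is a hypothetical model, not the SDK type.
type thread struct {
	cred    string // set when the thread is created
	carried string // per-call value of the call that stopped
}

// send models a call that stops early and returns the credential it used.
func (t *thread) send(perCall string) string {
	t.carried = perCall
	if perCall != "" {
		return perCall
	}
	return t.cred
}

// resume reuses the stopped call's value for one request, then drops it.
func (t *thread) resume() string {
	used := t.cred
	if t.carried != "" {
		used = t.carried
	}
	t.carried = ""
	return used
}

// credsUsed lists the credential on the send, the resume and the retry.
func credsUsed(onThread, perCall string) []string {
	t := &thread{cred: onThread}
	sent := t.send(perCall)
	resumed := t.resume() // assumption: this request fails
	retried := t.resume() // tried again without passing the value
	return []string{sent, resumed, retried}
}

func main() {
	fmt.Printf("%q\n", credsUsed("", "key")) // ["key" "key" ""]
	fmt.Printf("%q\n", credsUsed("key", "")) // ["key" "key" "key"]
}
```

In this model the per-call value is gone by the retry, while the value set on the thread reaches every request.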

To change a param that a resume would reuse, replace each one separately: pass it to the call that resumes, or give it a different value in `thread.Params` or a runner's `Params`. Assigning the value the field already holds, even the zero value, does not replace it, and neither does `option.WithHeader`. A resume does not reuse `FallbackCreditToken` or request options, so pass an option such as `option.WithAPIKey` again. A resume must keep most request fields the same, including its model, user profile, workspace and set of MCP servers.
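
The replacement rule for a single param can be sketched as one function. `resolve` and its arguments are hypothetical, and the sketch covers a param that is replaced in at most one of the two ways.

```go
package main

import "fmt"

// resolve is a hypothetical model of which value a resume sends for one param.
//
// perCall is the value passed to the resuming call (nil if none), heldAtStop
// and heldNow are the Params value when the turn stopped and now, and stopped
// is the value used by the call that stopped.
func resolve(perCall *string, heldAtStop, heldNow, stopped string) string {
	switch {
	case perCall != nil:
		return *perCall // passed to the call that resumes
	case heldNow != heldAtStop:
		return heldNow // Params was given a different value
	default:
		return stopped // Params is unchanged, so the old value is reused
	}
}

func main() {
	passed := "call-b"
	fmt.Println(resolve(&passed, "", "", "call-a"))     // call-b
	fmt.Println(resolve(nil, "", "thread-c", "call-a")) // thread-c
	fmt.Println(resolve(nil, "", "", "call-a"))         // call-a
}
```

The last case is the pitfall: assigning `""` to a field that was already `""` looks like clearing it, but the stopped call's value is still sent.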

A tool runner that resumes a turn also runs that turn's earlier tool calls, even ones an earlier runner stopped at with `break`. Those calls are not in the message the runner returns. To choose which calls run, finish the turn with `Send` instead, then answer the calls in `thread.Messages()` yourself.
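
One way to answer calls by hand, as a sketch: find the calls in the history that have no result yet, run the ones you allow and decline the rest. The `message`, `block` and `result` types and the tool names are hypothetical simplifications of what `thread.Messages()` returns, and the sketch assumes every call needs an answer.

```go
package main

import "fmt"

// block, message and result are hypothetical stand-ins for SDK types.
type block struct{ Type, ID, Name string }

type message struct{ Content []block }

type result struct {
	ID, Output string
	IsError    bool
}

// pendingCalls returns the tool calls that have no matching result yet.
func pendingCalls(history []message) []block {
	answered := map[string]bool{}
	for _, m := range history {
		for _, b := range m.Content {
			if b.Type == "tool_result" {
				answered[b.ID] = true
			}
		}
	}
	var pending []block
	for _, m := range history {
		for _, b := range m.Content {
			if b.Type == "tool_use" && !answered[b.ID] {
				pending = append(pending, b)
			}
		}
	}
	return pending
}

// answer runs allowed calls and returns an error result for the others.
func answer(history []message, allowed map[string]bool) []result {
	var results []result
	for _, call := range pendingCalls(history) {
		if !allowed[call.Name] {
			results = append(results, result{call.ID, "declined", true})
			continue
		}
		// Placeholder for running the real tool.
		results = append(results, result{call.ID, "ran " + call.Name, false})
	}
	return results
}

// sampleHistory has one answered call and two pending calls.
func sampleHistory() []message {
	return []message{
		{Content: []block{{"tool_use", "1", "read_file"}}},
		{Content: []block{{"tool_result", "1", ""}}},
		{Content: []block{{"tool_use", "2", "delete_file"}, {"tool_use", "3", "read_file"}}},
	}
}

func main() {
	for _, r := range answer(sampleHistory(), map[string]bool{"read_file": true}) {
		fmt.Println(r)
	}
	// {2 declined true}
	// {3 ran read_file false}
}
```

The results would then go back to the thread as the messages of the next `Send`.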

If `Send` or `SendStreaming` fails and `thread.Messages()` is longer than it was before the call, the thread kept your message. Call `Send` with no messages to try again, because sending the message again would repeat it. If the history did not grow, make the same call again.
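
A minimal sketch of that retry check, limited to one retry. The `sender` interface and `flakyThread` are hypothetical and use plain strings where the SDK uses message params.

```go
package main

import (
	"errors"
	"fmt"
)

// sender is a hypothetical, simplified view of a thread.
type sender interface {
	Send(msgs []string) error
	Messages() []string
}

// sendWithRetry tries once more after a failure without repeating a message.
func sendWithRetry(t sender, msgs []string) error {
	before := len(t.Messages())
	if err := t.Send(msgs); err == nil {
		return nil
	}
	if len(t.Messages()) > before {
		return t.Send(nil) // the thread kept the message
	}
	return t.Send(msgs) // nothing was kept, so repeat the call
}

// flakyThread fails its first Send, optionally keeping the messages.
type flakyThread struct {
	keepOnFail bool
	failed     bool
	history    []string
}

func (f *flakyThread) Messages() []string { return f.history }

func (f *flakyThread) Send(msgs []string) error {
	if !f.failed {
		f.failed = true
		if f.keepOnFail {
			f.history = append(f.history, msgs...)
		}
		return errors.New("connection reset")
	}
	f.history = append(f.history, msgs...)
	f.history = append(f.history, "reply")
	return nil
}

func main() {
	for _, keep := range []bool{true, false} {
		t := &flakyThread{keepOnFail: keep}
		if err := sendWithRetry(t, []string{"hi"}); err != nil {
			panic(err)
		}
		fmt.Println(t.Messages()) // [hi reply] in both cases
	}
}
```

Real code would also check whether the error is worth retrying and pass any per-call values again.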

After an automatic resume fails or you leave its stream, trying again starts the call over, so output is billed again and tools can run again. The thread keeps that call's container, plus its `System` and `Tools` if that call created the thread. If the call started the container, clear `thread.Params.Container` before you try again, or, if the container has `Skills`, set it to just those. Pass the call's other params and request options again. If you set a token on the thread, set it again to repeat a `Send` that had messages, and clear it if you replace the history.
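
The container step might look like this sketch. The `container` and `params` types, the `ID` field, the sample values and `resetContainer` are hypothetical; only `Container` and `Skills` come from the text, and the caller is assumed to know whether the failed call started the container.

```go
package main

import "fmt"

// container and params are hypothetical stand-ins for the SDK types.
type container struct {
	ID     string
	Skills []string
}

type params struct{ Container *container }

// resetContainer prepares p for a retry after a failed automatic resume.
func resetContainer(p *params, callStartedIt bool) {
	if !callStartedIt || p.Container == nil {
		return // leave a container from an earlier call alone
	}
	if len(p.Container.Skills) == 0 {
		p.Container = nil // nothing to keep, so clear it
		return
	}
	// Keep only the skills and drop everything else.
	p.Container = &container{Skills: p.Container.Skills}
}

func main() {
	plain := &params{Container: &container{ID: "c1"}}
	resetContainer(plain, true)
	fmt.Printf("%+v\n", plain.Container) // <nil>

	skilled := &params{Container: &container{ID: "c2", Skills: []string{"pdf"}}}
	resetContainer(skilled, true)
	fmt.Printf("%+v\n", skilled.Container) // &{ID: Skills:[pdf]}

	earlier := &params{Container: &container{ID: "c3"}}
	resetContainer(earlier, false)
	fmt.Printf("%+v\n", earlier.Container) // &{ID:c3 Skills:[]}
}
```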

See [examples/message-threads](./examples/message-threads).
