# Tool Helpers

The SDK provides helpers for defining tools and for running the conversation loop between Claude and your tools until Claude produces a final response.

## Defining Tools

Use the `toolrunner` package to create a `BetaTool` that combines the tool definition with its execution handler. There are three ways to create tools:

- `NewBetaToolFromJSONSchema` - Automatically generates schema from a struct with `jsonschema` tags (recommended)
- `NewBetaToolFromBytes` - Creates a tool from JSON schema bytes
- `NewBetaTool` - Creates a tool from an explicit `BetaToolInputSchemaParam`

The generic type parameter is automatically inferred from your handler function's signature, so you don't need to specify it explicitly.

### Automatic Schema Generation from Structs (Recommended)

The easiest approach is `NewBetaToolFromJSONSchema`, which generates the schema from the `jsonschema` tags on your input struct:

```go
type GetWeatherInput struct {
	City  string `json:"city" jsonschema:"required,description=The city name"`
	Units string `json:"units,omitempty" jsonschema:"enum=celsius,enum=fahrenheit,description=Temperature units"`
}

weatherTool, err := toolrunner.NewBetaToolFromJSONSchema(
	"get_weather",
	"Get current weather for a city",
	func(ctx context.Context, input GetWeatherInput) (anthropic.BetaToolResultBlockParamContentUnion, error) {
		return anthropic.BetaToolResultBlockParamContentUnion{
			OfText: &anthropic.BetaTextBlockParam{
				Text: fmt.Sprintf("Weather in %s: 72°F, sunny", input.City),
			},
		}, nil
	},
)
if err != nil {
	log.Fatal(err)
}
```
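
To show roughly how these tags map to a JSON schema, here is a simplified sketch using `reflect`. `schemaFor` is a hypothetical helper, not the SDK's generator: it assumes every field is a string, handles only the `required`, `enum`, and `description` keys, and the SDK's real output may contain additional keys.

```go
package main

import (
	"encoding/json"
	"fmt"
	"reflect"
	"strings"
)

type GetWeatherInput struct {
	City  string `json:"city" jsonschema:"required,description=The city name"`
	Units string `json:"units,omitempty" jsonschema:"enum=celsius,enum=fahrenheit,description=Temperature units"`
}

// schemaFor is a hypothetical helper that builds a schema from struct tags.
func schemaFor(v any) map[string]any {
	props := map[string]any{}
	required := []string{}
	t := reflect.TypeOf(v)
	for i := 0; i < t.NumField(); i++ {
		f := t.Field(i)
		// The property name is the part of the json tag before the first comma.
		name, _, _ := strings.Cut(f.Tag.Get("json"), ",")
		prop := map[string]any{"type": "string"} // Assumption: string fields only.
		var enum []string
		// Simplification: a comma inside a description would be split here.
		for _, part := range strings.Split(f.Tag.Get("jsonschema"), ",") {
			key, value, _ := strings.Cut(part, "=")
			switch key {
			case "required":
				required = append(required, name)
			case "enum":
				enum = append(enum, value)
			case "description":
				prop["description"] = value
			}
		}
		if len(enum) > 0 {
			prop["enum"] = enum
		}
		props[name] = prop
	}
	return map[string]any{"type": "object", "properties": props, "required": required}
}

func main() {
	out, err := json.MarshalIndent(schemaFor(GetWeatherInput{}), "", "  ")
	if err != nil {
		panic(err)
	}
	fmt.Println(string(out))
}
```

In this sketch, `city` lands in `required` and `units` gets a two-value `enum`.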

### Using JSON Bytes

You can provide the schema as JSON bytes using `NewBetaToolFromBytes`:

```go
type GetWeatherInput struct {
	City string `json:"city"`
}

weatherTool, err := toolrunner.NewBetaToolFromBytes(
	"get_weather",
	"Get current weather for a city",
	[]byte(`{
		"type": "object",
		"properties": {
			"city": {"type": "string", "description": "The city name"}
		},
		"required": ["city"]
	}`),
	func(ctx context.Context, input GetWeatherInput) (anthropic.BetaToolResultBlockParamContentUnion, error) {
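		return anthropic.BetaToolResultBlockParamContentUnion{
			OfText: &anthropic.BetaTextBlockParam{
				Text: fmt.Sprintf("Weather in %s: 72°F, sunny", input.City),
			},
		}, nil
	},
)
if err != nil {
	log.Fatal(err)
}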
```

### Using an Explicit Schema

For full control, use `NewBetaTool` with a `BetaToolInputSchemaParam` directly:

```go
weatherTool := toolrunner.NewBetaTool(
	"get_weather",
	"Get current weather for a city",
	anthropic.BetaToolInputSchemaParam{
		Properties: map[string]any{
			"city": map[string]any{
				"type":        "string",
				"description": "The city name",
			},
		},
	},
	handler, // A handler function with the same shape as in the other constructors
)
```

### Raw JSON Input

If you prefer to handle JSON parsing yourself, use `json.RawMessage` or `[]byte` as the input type:

```go
rawTool, err := toolrunner.NewBetaToolFromBytes(
	"process_data",
	"Process raw JSON data",
	schemaBytes,
	func(ctx context.Context, input json.RawMessage) (anthropic.BetaToolResultBlockParamContentUnion, error) {
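		// Parse the JSON yourself and return any decode error
		var data map[string]any
		if err := json.Unmarshal(input, &data); err != nil {
			return anthropic.BetaToolResultBlockParamContentUnion{}, fmt.Errorf("invalid input: %w", err)
		}
		return anthropic.BetaToolResultBlockParamContentUnion{
			OfText: &anthropic.BetaTextBlockParam{Text: fmt.Sprintf("Received %d fields", len(data))},
		}, nil
	},
)
if err != nil {
	log.Fatal(err)
}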
```

## Tool Runner

The `BetaToolRunner` automatically handles the conversation loop between Claude and your tools. On each iteration, it:

1. Sends the current messages to Claude
2. If the response's `StopReason` is `tool_use`, executes the requested tools in parallel and adds the results to the conversation
3. If the `StopReason` is `pause_turn` or `compaction`, sends the turn back unchanged so the server can resume it
4. Repeats until Claude stops for any other reason (e.g. `end_turn`, `max_tokens`), returning that final message without running tools
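
The steps above can be sketched as a plain loop. This is a simplified model under stated assumptions, not the SDK's implementation: `message`, `runLoop`, and `scripted` are hypothetical, the model is replaced by a fixed list of replies, and tools run sequentially here rather than in parallel.

```go
package main

import (
	"fmt"
	"strings"
)

// message is a hypothetical, flattened stand-in for the SDK's message types.
type message struct {
	Role       string
	Text       string
	StopReason string
	ToolCalls  []string
}

// runLoop sends the history until the stop reason ends the conversation.
func runLoop(history []message, send func([]message) message, runTool func(string) string) []message {
	for {
		reply := send(history)
		history = append(history, reply)
		switch reply.StopReason {
		case "tool_use":
			// Simplification: the tools run one after another.
			var results []string
			for _, name := range reply.ToolCalls {
				results = append(results, runTool(name))
			}
			history = append(history, message{Role: "user", Text: strings.Join(results, "; ")})
		case "pause_turn", "compaction":
			// Add nothing: the next request carries the turn back unchanged.
		default:
			return history // end_turn, max_tokens, and so on
		}
	}
}

// scripted returns a fake model that plays back replies in order.
func scripted(replies ...message) func([]message) message {
	i := 0
	return func([]message) message {
		reply := replies[i]
		i++
		return reply
	}
}

func demo() []message {
	model := scripted(
		message{Role: "assistant", StopReason: "tool_use", ToolCalls: []string{"get_weather"}},
		message{Role: "assistant", StopReason: "pause_turn"},
		message{Role: "assistant", StopReason: "end_turn", Text: "It is sunny."},
	)
	start := []message{{Role: "user", Text: "What's the weather in Tokyo?"}}
	return runLoop(start, model, func(name string) string { return name + ": sunny" })
}

func main() {
	history := demo()
	fmt.Println(len(history), history[len(history)-1].Text) // 5 It is sunny.
}
```

Only the `tool_use` branch adds a user message; the paused turn is followed directly by the next request.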

### Basic Usage

```go
tools := []anthropic.BetaTool{weatherTool}

runner := client.Beta.Messages.NewToolRunner(tools, anthropic.BetaToolRunnerParams{
	BetaMessageNewParams: anthropic.BetaMessageNewParams{
		Model:     anthropic.ModelClaudeSonnet5_6,
		MaxTokens: 1024,
		Messages: []anthropic.BetaMessageParam{
			anthropic.NewBetaUserMessage(anthropic.NewBetaTextBlock("What's the weather in Tokyo?")),
		},
	},
})

// Run the entire conversation to completion
message, err := runner.RunToCompletion(context.Background())
if err != nil {
	log.Fatal(err)
}
fmt.Println("stop reason:", message.StopReason)
```

### Iterating Over Messages

Use `All()` to iterate over each message in the conversation:

```go
for message, err := range runner.All(ctx) {
	if err != nil {
		log.Fatal(err)
	}
	for _, block := range message.Content {
		switch b := block.AsAny().(type) {
		case anthropic.BetaTextBlock:
			fmt.Println("[assistant]:", b.Text)
		case anthropic.BetaToolUseBlock:
			fmt.Printf("[tool call]: %s(%v)\n", b.Name, b.Input)
		}
	}
}
```

### Step-by-Step Iteration

For more control, use `NextMessage()` to advance one turn at a time:

```go
for {
	message, err := runner.NextMessage(ctx)
	if err != nil {
		log.Fatal(err)
	}
	if message == nil {
		break // Conversation complete
	}
	// Process the message...
}
```

### Streaming

To stream responses, create a `BetaToolRunnerStreaming` with `NewToolRunnerStreaming()`:

```go
runner := client.Beta.Messages.NewToolRunnerStreaming(tools, anthropic.BetaToolRunnerParams{
	BetaMessageNewParams: anthropic.BetaMessageNewParams{
		Model:     anthropic.ModelClaudeSonnet5_6,
		MaxTokens: 1024,
		Messages: []anthropic.BetaMessageParam{
			anthropic.NewBetaUserMessage(anthropic.NewBetaTextBlock("What's the weather in Tokyo?")),
		},
	},
})

for eventsIterator := range runner.AllStreaming(ctx) {
	for event, err := range eventsIterator {
		if err != nil {
			log.Fatal(err)
		}
		switch e := event.AsAny().(type) {
		case anthropic.BetaRawContentBlockDeltaEvent:
			switch delta := e.Delta.AsAny().(type) {
			case anthropic.BetaTextDelta:
				fmt.Print(delta.Text)
			}
		}
	}
}
```

Or use `NextStreaming()` for step-by-step streaming:

```go
for !runner.IsCompleted() {
	for event, err := range runner.NextStreaming(ctx) {
		if err != nil {
			log.Fatal(err)
		}
		fmt.Printf("%T\n", event.AsAny()) // Handle the event; this prints its type
	}
}
```

## Configuration

### Max Iterations

Set `MaxIterations` to cap the number of API calls and prevent runaway loops. When it is 0 (the default), there is no limit and the runner continues until the model's stop reason ends the loop:

```go
runner := client.Beta.Messages.NewToolRunner(tools, anthropic.BetaToolRunnerParams{
	// ...
	MaxIterations: 10, // Stop after 10 API calls (0 = no limit)
})
```
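
A minimal sketch of how such a cap interacts with the stop reason follows. `runWithLimit` is a hypothetical function, not SDK code, and each call to `step` stands in for one API call that returns only a stop reason.

```go
package main

import "fmt"

// runWithLimit is hypothetical. It returns how many calls were made and the
// last stop reason seen. A maxIterations of 0 means no limit.
func runWithLimit(maxIterations int, step func() string) (calls int, stop string) {
	for maxIterations == 0 || calls < maxIterations {
		stop = step()
		calls++
		if stop != "tool_use" && stop != "pause_turn" && stop != "compaction" {
			break // The stop reason ended the loop.
		}
	}
	return calls, stop
}

// endsAfter returns a fake model that requests tools until its nth call.
func endsAfter(n int) func() string {
	count := 0
	return func() string {
		count++
		if count >= n {
			return "end_turn"
		}
		return "tool_use"
	}
}

func main() {
	fmt.Println(runWithLimit(10, endsAfter(50))) // 10 tool_use
	fmt.Println(runWithLimit(0, endsAfter(3)))   // 3 end_turn
}
```

In this model, a final stop reason of `tool_use` means the cap, not the model, ended the run.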

### Modifying Parameters Mid-Conversation

The `Params` field is exported, so you can modify parameters directly:

```go
// Update maximum tokens
runner.Params.MaxTokens = 2048

// Update maximum iterations
runner.Params.MaxIterations = 10

// Add messages to the conversation (direct field access)
runner.Params.Messages = append(runner.Params.Messages, anthropic.NewBetaUserMessage(
	anthropic.NewBetaTextBlock("Now check the weather in London too"),
))

// Or, instead of appending directly, use the convenience method
runner.AppendMessages(anthropic.NewBetaUserMessage(
	anthropic.NewBetaTextBlock("Now check the weather in London too"),
))
```

### Message Threads

The tool runner keeps its conversation in a [message thread](./threads.md) by default. To send the whole history with every request instead, set `DisableThread` when you create the runner:

```go
runner := client.Beta.Messages.NewToolRunner(tools, anthropic.BetaToolRunnerParams{
	BetaMessageNewParams: params,
	DisableThread:        true,
})
```

`System` and `Tools` cannot change during a run unless `DisableThread` is set.

### Compacting the Conversation

With the `compact-2026-09-04` beta, you decide when a conversation is compacted: a request with the `Compaction` param returns a single `compaction` block, which then replaces the messages it summarizes. In a tool runner, call `CompactBeforeNextTurn()` and the runner sends that request and replaces the messages for you:

```go
runner := client.Beta.Messages.NewToolRunner(tools, anthropic.BetaToolRunnerParams{
	BetaMessageNewParams: anthropic.BetaMessageNewParams{
		Model:     anthropic.ModelClaudeSonnet5_6,
		MaxTokens: 1024,
		Betas:     []anthropic.AnthropicBeta{anthropic.AnthropicBetaCompact2026_09_04},
		Messages: []anthropic.BetaMessageParam{
			anthropic.NewBetaUserMessage(anthropic.NewBetaTextBlock("Find every page that mentions rate limits.")),
		},
	},
})

for message, err := range runner.All(ctx) {
	if err != nil {
		log.Fatal(err)
	}
	if message.Usage.InputTokens > 100_000 {
		runner.CompactBeforeNextTurn(anthropic.BetaCompactionConfigUnionParam{})
	}
}
```

The call only schedules the compaction. Once the current turn has finished, including any tool calls, the runner requests a summary, replaces its message history with the compaction response the API returns, and continues. A turn that was paused (`pause_turn`) is resumed and finished first.

If the current turn is the last one, the runner compacts and then stops, so the last message of the run is the compaction response. If you call `CompactBeforeNextTurn()` before the first turn, the compaction is the first request (unless the runner starts by resuming a stopped turn).

The compaction response is returned like any other message and doesn't count towards `MaxIterations`. Its `StopReason` is `compaction` and the summary is in its first content block. Its top-level `Usage.InputTokens` and `Usage.OutputTokens` are 0; the cost of the compaction is reported in `Usage.Iterations`. Calling `CompactBeforeNextTurn()` while handling that message does nothing, so a threshold like the one above doesn't compact twice. With the streaming runner, read the message from `runner.LastMessage()` once the turn's events have been consumed.

`CompactBeforeNextTurn()` takes the same config as the `Compaction` field of `BetaMessageNewParams`, and the zero value means `{"type": "summarize"}`. For example, to give your own summarization instructions:

```go
runner.CompactBeforeNextTurn(anthropic.BetaCompactionConfigUnionParam{
	OfSummarize: &anthropic.BetaSummarizeCompactionParam{
		Instructions: anthropic.String("Keep the page URLs found so far."),
	},
})
```

A few things to know:

- Calling `CompactBeforeNextTurn()` again before the compaction runs replaces the pending one.
- The runner doesn't add the beta for you, so pass it in `Betas`.
- The API doesn't accept some params together with `Compaction`, so the runner leaves them out of the compaction request and sends them again afterwards. These are `ContextManagement`, `StopSequences`, a `ToolChoice` that forces tool use (`any` or `tool`), and the output format (`OutputConfig.Format` or `OutputFormat`, and the `OutputConfig.Format` of each entry in `Fallbacks`).
- While `ContextManagement` has a compaction edit (`compact_20260112`), the compaction is not sent: the next `NextMessage()` or `NextStreaming()` call returns an error and the pending compaction is dropped.
- With the streaming runner, don't replace or append to `Params.Messages` while the compaction response is streaming, because that response is about to replace them. If you do, the stream ends with an error and your messages are kept. Other params can still be changed.
- If the API returns no summary, the runner prints a warning to stderr and keeps the history as it is.
- If the run ends on a turn that was cut short with tool calls that never ran (`max_tokens`, for example), the pending compaction is skipped with a warning printed to stderr. With the resumption beta, the same goes for a turn whose last complete block is thinking or a server tool's call or result. It is also skipped if the run stops at `MaxIterations` or you stop iterating.
- The `Compaction` param itself can't be set in the runner's `Params`, because every request in the loop would compact again: the next `NextMessage()` or `NextStreaming()` call clears it and returns an error.
- If the compaction request itself fails, the error is returned and the compaction is not retried. If you continue the run and still want to compact, call `CompactBeforeNextTurn()` again.
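
The rule about which params are left out of the compaction request can be sketched as a copy-and-clear step. `requestParams`, `fallback`, and `compactionRequest` are hypothetical, flattened stand-ins for the SDK's types, and only the fields discussed above are modeled.

```go
package main

import (
	"errors"
	"fmt"
)

// fallback and requestParams are hypothetical simplifications of the SDK types.
type fallback struct {
	Model        string
	OutputFormat string
}

type requestParams struct {
	ContextEdits  []string // Stands in for ContextManagement.
	StopSequences []string
	ToolChoice    string
	OutputFormat  string
	Fallbacks     []fallback
	Compaction    string
}

// compactionRequest builds a one-off request and leaves p unchanged.
func compactionRequest(p requestParams) (requestParams, error) {
	for _, edit := range p.ContextEdits {
		if edit == "compact_20260112" {
			return requestParams{}, errors.New("context management already has a compaction edit")
		}
	}
	req := p // Shallow copy.
	req.ContextEdits = nil
	req.StopSequences = nil
	req.OutputFormat = ""
	if req.ToolChoice == "any" || req.ToolChoice == "tool" {
		req.ToolChoice = "" // Only a choice that forces tool use is dropped.
	}
	// Build a new slice so clearing formats does not modify p.Fallbacks.
	req.Fallbacks = make([]fallback, len(p.Fallbacks))
	for i, f := range p.Fallbacks {
		f.OutputFormat = ""
		req.Fallbacks[i] = f
	}
	req.Compaction = "summarize"
	return req, nil
}

func sampleParams() requestParams {
	return requestParams{
		StopSequences: []string{"END"},
		ToolChoice:    "any",
		OutputFormat:  "json",
		Fallbacks:     []fallback{{Model: "example-model", OutputFormat: "json"}},
	}
}

func main() {
	params := sampleParams()
	req, err := compactionRequest(params)
	fmt.Printf("%+v %v\n", req, err)
	fmt.Printf("%+v\n", params) // Unchanged, ready for the following request.
}
```

Working on a copy means the original params are still intact for the request after the compaction.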

### Changing Tools Mid-Conversation

On a message thread, `runner.Params.Tools` cannot be changed between turns; without a thread, changing it invalidates the prompt cache for the whole conversation. `AddTools`, `AddToolParams`, `RemoveTools` and `RemoveToolsByNames` change the model's tools while keeping the cache: they leave `Params.Tools` as it is and tell the model about the change in a `role: "system"` message. Requests must include the `inline-tools-2026-09-15` beta, which the runner does not add for you.

```go
runner := client.Beta.Messages.NewToolRunner([]anthropic.BetaTool{readFileTool}, anthropic.BetaToolRunnerParams{
	BetaMessageNewParams: anthropic.BetaMessageNewParams{
		// ...
		Betas: []anthropic.AnthropicBeta{anthropic.AnthropicBetaInlineTools2026_09_15},
	},
})

for message, err := range runner.All(ctx) {
	if err != nil {
		log.Fatal(err)
	}
	// ...
	if db.JustConnected() {
		runner.AddTools(dbQueryTool)
	}
	if db.JustDisconnected() {
		runner.RemoveTools(dbQueryTool)
		// or, by name: runner.RemoveToolsByNames("db_query")
	}
	if wantsWebSearch(message) {
		runner.AddToolParams(anthropic.BetaToolUnionParam{
			OfWebSearchTool20250305: &anthropic.BetaWebSearchTool20250305Param{MaxUses: anthropic.Int(3)},
		})
	}
}
```

- `AddTools` sends each tool's full definition to the model with the next request. The runner starts using the tool immediately, in place of any earlier tool of the same name: a call the model has already made in the message you're handling runs the new one.
- `AddToolParams` sends a definition exactly as given, for server tools such as web search. The runner never runs a client tool added this way: a call to it gets the same "not found" error result as a call to an unknown tool, and the runner immediately stops using any tool it previously ran under that name.
- `RemoveTools` and `RemoveToolsByNames` take effect in the runner immediately. A call to a removed tool, including one in the message you were just handed, gets the "not found" error result; a call that has already started is not interrupted. The tool stays removed until you pass it to `AddTools` again. Removing a server tool only tells the model.
- The changes you make while handling one message are sent together, in the order you made them, as a single system message right after that turn's tool results (or after your first message, if you make them before the first request).
- After a `pause_turn` message, which the runner sends back unchanged so the API resumes the turn, pending changes are sent one request later, because the API does not accept a tool change directly after a paused turn. They also wait if the runner starts by resuming a stopped turn.
- A compaction requested with `CompactBeforeNextTurn` carries pending changes, unless it follows the final message. Changes you make after the final message are never sent.
- If the conversation starts from a `compaction` block made elsewhere whose `tool_changes` removes a tool you also pass to the runner, the API applies the removal for the model but the runner does not refuse the tool locally; call `RemoveTools` for it.
- In the rare case where a compaction response comes back without `tool_changes` even though the summarized messages added or removed tools, the model goes back to the tools in `Params.Tools` and the runner does not detect it. Call `AddTools` or `RemoveTools` again after that compaction if you need the change restored.

### Inspecting State

```go
// Get most recent assistant message
lastMsg := runner.LastMessage()

// Get full conversation history (returns a copy)
messages := runner.Messages()

// Check iteration count
count := runner.IterationCount()

// Check if completed
if runner.IsCompleted() {
	// ...
}
```

## Error Handling

Tool execution errors are automatically converted to error results and sent back to Claude, allowing it to recover or try a different approach:

```go
func handler(ctx context.Context, input MyInput) (anthropic.BetaToolResultBlockParamContentUnion, error) {
	if input.City == "" {
		return anthropic.BetaToolResultBlockParamContentUnion{}, errors.New("city is required")
	}
	// ...
}
```

The error message is sent to Claude as a tool result with `is_error: true`.

## Parallel Tool Execution

When Claude requests multiple tool calls in a single message, the runner executes them in parallel using an `errgroup`. As a result:

- Independent calls run concurrently instead of waiting for each other
- Context cancellation reaches the running tools
- Results are returned in the same order as the tool calls

## Managed-Agents Sessions

The same `anthropic.BetaTool` shape works for managed-agents sessions. Two helpers cover the self-hosted side:

- `client.Beta.Sessions.Events.NewToolRunner(ctx, sessionID, anthropic.SessionToolRunnerOptions{...})` runs the matching tool for each call the session is waiting on, posts the result, and yields each dispatched call. Use it directly to observe each call, and `defer runner.Close()`. It sends no heartbeats for the work item; the worker does.
- `environments.NewEnvironmentWorker(client, environments.EnvironmentWorkerOptions{...})` (in `github.com/anthropics/anthropic-sdk-go/v2/lib/environments`) is the full worker: `worker.Run(ctx)` polls the environment for work and, for each session, sets up the workdir and skills, runs your tools, and keeps the work item alive until the session is done. `worker.HandleItem(ctx, environments.HandleItemOptions{...})` does the same for one item you've already claimed.

Empty `HandleItemOptions` fields fall back to `ANTHROPIC_WORK_ID`, `ANTHROPIC_ENVIRONMENT_ID`, `ANTHROPIC_SESSION_ID` and `ANTHROPIC_ENVIRONMENT_KEY`, which `ant beta:worker poll --on-work` sets.

If you iterate `environments.WorkPoller` yourself, turn `AutoStop` off and pass the item: `worker.HandleItem(ctx, environments.HandleItemOptions{WorkID: work.ID, EnvironmentID: work.EnvironmentID, SessionID: work.Data.ID, EnvironmentKey: environmentKey, WorkSecret: work.Secret})`.

To take over from a process that already sent heartbeats for the item, pass the last `last_heartbeat` it got as `ExpectedLastHeartbeat`.
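
The environment-variable fallback amounts to "use the field if set, otherwise read the variable". A minimal sketch, where `itemOptions` and `withEnvFallback` are hypothetical and the field-to-variable pairing is assumed from the names:

```go
package main

import (
	"fmt"
	"os"
)

// itemOptions is a hypothetical subset of HandleItemOptions.
type itemOptions struct {
	WorkID         string
	EnvironmentID  string
	SessionID      string
	EnvironmentKey string
}

// withEnvFallback fills only the empty fields from getenv.
func withEnvFallback(o itemOptions, getenv func(string) string) itemOptions {
	fill := func(field *string, name string) {
		if *field == "" {
			*field = getenv(name)
		}
	}
	// Assumption: each field maps to the variable with the matching name.
	fill(&o.WorkID, "ANTHROPIC_WORK_ID")
	fill(&o.EnvironmentID, "ANTHROPIC_ENVIRONMENT_ID")
	fill(&o.SessionID, "ANTHROPIC_SESSION_ID")
	fill(&o.EnvironmentKey, "ANTHROPIC_ENVIRONMENT_KEY")
	return o
}

func main() {
	// The explicit WorkID wins; the other fields come from the environment.
	opts := withEnvFallback(itemOptions{WorkID: "work_example"}, os.Getenv)
	fmt.Println(opts.WorkID) // work_example
}
```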

The standard `agent_toolset_20260401` tools (`bash`, `read`, `write`, `edit`, `glob`, `grep`), the workdir/skills `AgentToolContext`, and the skill-download helper live in `github.com/anthropics/anthropic-sdk-go/v2/tools/agenttoolset`. `agenttoolset.BetaAgentToolset20260401(env)` returns the tools as a plain `[]anthropic.BetaTool` you can filter or extend. The file tools are confined to the workdir (symlink-aware) and are safe without a sandbox; `bash` is unrestricted and should run inside one.

**Calls run one at a time by default.** Pass a higher `MaxConcurrentCalls` (negative for no limit) to run the calls of different session threads concurrently; your tools must then be safe for concurrent use. An interrupt or the 325-second limit can cancel a call, so honor `ctx` in your tools.

## Examples

See the [examples](./examples) directory for complete working examples:

- [examples/tool-runner](./examples/tool-runner) - Basic tool runner usage
- [examples/tool-runner-streaming](./examples/tool-runner-streaming) - Streaming with tool runner
- [examples/message-threads](./examples/message-threads) - A conversation on a message thread
- [examples/managed-agents-self-hosted-sandbox-worker](./examples/managed-agents-self-hosted-sandbox-worker) - Self-hosted environment worker
